# CLAUDE.md

Guidance for Claude Code and other coding agents working in this repository.

## Security hardening for GitHub Actions

Workflow jobs in this repository that call Claude run with three protections.
Keep them when you add or edit a workflow.

1. **Egress-firewall runner.** The job has `runs-on: ubuntu-24.04-firewall`,
   a GitHub-hosted runner that filters the job's outbound network traffic. Do
   not move a job that calls Claude to another runner.
2. **Network allow list.** `.github/egress-firewall.yaml` lists the hosts
   those jobs may reach, in addition to any that GitHub's firewall allows by
   default. Keep `mode: enforce`: it makes the firewall block every other host.
   Follow the instructions in that file's header when you add a host.
3. **Auto permission mode.** Every step that runs the Claude Code action
   (`uses: anthropics/claude-code-action`, or a local action with a
   `claude_args` input) passes `--permission-mode auto` in `claude_args`. In
   this mode, a tool call that needs permission and is not covered by the
   allowed tools runs only if Claude Code's safety review approves it. Allow
   only the tools the job needs, and keep any `--disallowedTools` list a step
   already has. Use `claude-opus-4-6` or a newer model: on an older one, Claude
   Code falls back to its default permission mode.
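
A minimal sketch of a job that keeps protections 1 and 3. The job name, prompt,
tool lists, and action version tags are assumptions for illustration, and the
authentication inputs are left out; take real values from an existing workflow.

```yaml
# Hypothetical job: name, prompt, tool lists, and version tags are assumptions.
jobs:
  review:
    runs-on: ubuntu-24.04-firewall # protection 1: egress-firewall runner
    steps:
      - uses: actions/checkout@v4
      - uses: anthropics/claude-code-action@v1
        with:
          # Authentication inputs omitted.
          prompt: Review the changes in this pull request.
          # Protection 3: auto mode, a new enough model, and narrow tool lists.
          claude_args: |
            --permission-mode auto
            --model claude-opus-4-6
            --allowedTools "Read,Grep,Glob"
            --disallowedTools "WebFetch,WebSearch"
```

Protection 2 does not appear in the job because the allow list lives in
`.github/egress-firewall.yaml`.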

`claude.yml` answers `@claude` mentions. For those runs the Claude Code action
sets `--permission-mode acceptEdits` itself. The `--permission-mode auto` in the
workflow's `claude_args` comes later in the arguments, so it overrides that
value.
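
The override can be sketched as follows. This is not a copy of `claude.yml`:
the trigger, the `if:` condition, the job name, and the version tags are
assumptions, and the authentication inputs are left out.

```yaml
# Hypothetical mention workflow: trigger, condition, and tags are assumptions.
on:
  issue_comment:
    types: [created]

jobs:
  claude:
    # Run only when the comment mentions @claude.
    if: contains(github.event.comment.body, '@claude')
    runs-on: ubuntu-24.04-firewall
    steps:
      - uses: actions/checkout@v4
      - uses: anthropics/claude-code-action@v1
        with:
          # Authentication inputs omitted.
          # The action sets --permission-mode acceptEdits first; this later
          # value replaces it.
          claude_args: |
            --permission-mode auto
            --model claude-opus-4-6
```

Removing the `--permission-mode auto` line would leave the run in
`acceptEdits`.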

`.github/workflows/workflow-hardening.yml` fails when a job that runs the Claude
Code action or mentions `ANTHROPIC_FEDERATION_RULE_ID` breaks protection 1 or 3.
It also fails when the allow list is missing, is empty, does not set
`mode: enforce`, or names a host containing `*`. It cannot detect a job that
calls Claude another way, so check new workflows by hand too. If a job cannot
meet protection 1 or 3, add the job and the reason to the matching exemption
table in
`.github/scripts/check_workflow_hardening.py`. A job in `EXEMPT_FROM_AUTO_MODE`
must set no permission mode at all. Do not skip or weaken the check.
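
To show where the check's coverage ends, here is a sketch of two jobs to avoid.
The job names, the version tag, and `scripts/ask_claude.py` are hypothetical,
and neither job is assumed to be in an exemption table.

```yaml
# Counter-examples, do not copy. All names and paths here are hypothetical.
jobs:
  caught-by-check:
    runs-on: ubuntu-latest # breaks protection 1
    steps:
      - uses: anthropics/claude-code-action@v1
        with:
          claude_args: --permission-mode acceptEdits # breaks protection 3

  missed-by-check:
    runs-on: ubuntu-latest # breaks protection 1
    steps:
      - uses: actions/checkout@v4
      # Assumed to call Claude without the action and without mentioning the
      # federation rule variable in the workflow.
      - run: python scripts/ask_claude.py
```

The first job should fail the check. The second would likely pass it unnoticed,
which is why the manual review matters.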

Keep each workflow's `permissions:` block minimal, and never print tokens or
environment variables in workflow logs.
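
A minimal sketch of both rules, assuming a job that only reads the repository.
The job name, the `EXAMPLE_TOKEN` secret, and `scripts/use_token.sh` are
hypothetical; a real job should list only the scopes it actually uses.

```yaml
# Hypothetical job: name, secret, and script are assumptions.
permissions:
  contents: read # scopes not listed here are set to none

jobs:
  example:
    runs-on: ubuntu-24.04-firewall
    steps:
      - uses: actions/checkout@v4
      # Pass the secret through env. Avoid echo, env, printenv, or set -x
      # here, since they can write values to the log.
      - run: ./scripts/use_token.sh
        env:
          EXAMPLE_TOKEN: ${{ secrets.EXAMPLE_TOKEN }}
```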
