# Claude Code

![](https://img.shields.io/badge/Node.js-18%2B-brightgreen?style=flat-square) [![npm]](https://www.npmjs.com/package/@anthropic-ai/claude-code)

[npm]: https://img.shields.io/npm/v/@anthropic-ai/claude-code.svg?style=flat-square

Claude Code is an agentic coding tool that lives in your terminal, understands your codebase, and helps you code faster by executing routine tasks, explaining complex code, and handling git workflows, all through natural language commands. Use it in your terminal or IDE, or tag @claude on GitHub.

**Learn more in the [official documentation](https://code.claude.com/docs/en/overview)**.

<img src="./demo.gif" alt="Claude Code demo" />

## Get started

> [!NOTE]
> Installation via npm is deprecated. Use one of the recommended methods below.

For more installation options, uninstall steps, and troubleshooting, see the [setup documentation](https://code.claude.com/docs/en/setup).

1. Install Claude Code:

    **macOS/Linux (Recommended):**
    ```bash
    curl -fsSL https://claude.ai/install.sh | bash
    ```

    **Homebrew (macOS/Linux):**
    ```bash
    brew install --cask claude-code
    ```

    **Windows (Recommended):**
    ```powershell
    irm https://claude.ai/install.ps1 | iex
    ```

    **WinGet (Windows):**
    ```powershell
    winget install Anthropic.ClaudeCode
    ```

    **npm (Deprecated):**
    ```bash
    npm install -g @anthropic-ai/claude-code
    ```

2. Navigate to your project directory and run `claude`.
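
The two steps above can be combined into a small shell helper. This is a minimal sketch, not an official script: the function names `recommended_install` and `start_claude` are hypothetical, and it assumes that `uname -s` reports `Darwin` on macOS, `Linux` on Linux, and a `MINGW`, `MSYS`, or `CYGWIN` prefix in Unix-like shells on Windows.

```bash
# Hypothetical helper: print the recommended install command for an OS name.
# Assumption: the argument is the output of `uname -s`.
recommended_install() {
  case "$1" in
    Darwin|Linux)
      echo 'curl -fsSL https://claude.ai/install.sh | bash'
      ;;
    MINGW*|MSYS*|CYGWIN*)
      # This command is meant to be run in PowerShell, not in this shell.
      echo 'irm https://claude.ai/install.ps1 | iex'
      ;;
    *)
      echo "Unrecognized OS: $1" >&2
      return 1
      ;;
  esac
}

# Hypothetical helper: run `claude` from the given project directory.
start_claude() {
  if ! command -v claude >/dev/null 2>&1; then
    # Step 1 has not been done yet, so print the install command and stop.
    echo "claude was not found on PATH. Install it with:" >&2
    recommended_install "$(uname -s)" >&2
    return 1
  fi
  # Step 2: use a subshell so the caller's working directory is unchanged.
  (cd "$1" && claude)
}
```

After sourcing these functions, run `start_claude ~/my-project` (a placeholder path). The sketch prints the install command instead of running it, so you can review it first.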

## Plugins

Anthropic's Claude Code plugins are developed in the [claude-plugins-official](https://github.com/anthropics/claude-plugins-official) repository. For more information, see the [plugins directory](./plugins/README.md).

## Reporting bugs

We welcome your feedback. Use the `/bug` command to report issues directly within Claude Code, or file a [GitHub issue](https://github.com/anthropics/claude-code/issues).

## Connect on Discord

Join the [Claude Developers Discord](https://anthropic.com/discord) to connect with other developers using Claude Code. Get help, share feedback, and discuss your projects with the community.

## Data collection, usage, and retention

When you use Claude Code, we collect feedback, which includes usage data (such as code acceptances or rejections), associated conversation data, and user feedback submitted via the `/bug` command.

### How we use your data

See our [data usage policies](https://code.claude.com/docs/en/data-usage).

### Privacy safeguards

We have implemented several safeguards to protect your data, including limited retention periods for sensitive information, restricted access to user session data, and clear policies against using feedback for model training.

For full details, please review our [Commercial Terms of Service](https://www.anthropic.com/legal/commercial-terms) and [Privacy Policy](https://www.anthropic.com/legal/privacy).
