# Security Policy

Thank you for helping us keep Claude Code secure!

## Reporting Security Issues

The security of our systems and user data is Anthropic's top priority. We appreciate the work of security researchers who act in good faith to identify and report potential vulnerabilities.

Our security program is managed on HackerOne. Please report any validated vulnerability in Claude Code through the HackerOne [submission form](https://hackerone.com/4f1f16ba-10d3-4d09-9ecc-c721aad90f24/embedded_submissions/new).

## Anthropic Bug Bounty

Our Bug Bounty Program Guidelines are defined on our [HackerOne program page](https://hackerone.com/anthropic).
